---
title: MCP tunnels
url: https://platform.claude.com/docs/en/agents-and-tools/mcp-tunnels/overview
description: Use MCP servers inside your private network with Claude Platform or Claude Enterprise.
---

What if you want Claude to search an internal knowledge base, but its [Model Context Protocol (MCP)](https://modelcontextprotocol.io) server is private? An MCP tunnel gives Claude a path to that server. The tunnel’s connections start inside your network and go outbound, so you don’t need to add inbound firewall rules.
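
To see why an outbound connection is enough, here’s a minimal sketch of the general reverse-tunnel pattern. It isn’t how MCP tunnels are implemented. The names `private_server`, `run_connector`, and `relay_requests` are hypothetical, and the newline-delimited messages and loopback address are assumptions that keep the example on one machine. It also leaves out encryption and authentication.

```python
import socket
import threading


def private_server(request: bytes) -> bytes:
    """Hypothetical stand-in for a server with no public endpoint."""
    return b"result for " + request


def run_connector(relay_addr: tuple[str, int]) -> None:
    """Hypothetical private-side process: it dials out and never listens."""
    with socket.create_connection(relay_addr) as conn, conn.makefile("rb") as reader:
        # Assumption: one request per line. The loop ends when the relay disconnects.
        for line in reader:
            conn.sendall(private_server(line.rstrip(b"\n")) + b"\n")


def relay_requests(requests: list[bytes]) -> list[bytes]:
    """Hypothetical outside relay: the only side with a listening port."""
    # Assumption: loopback stands in for the internet. Port 0 picks a free port.
    with socket.create_server(("127.0.0.1", 0)) as relay:
        connector = threading.Thread(target=run_connector, args=(relay.getsockname(),))
        connector.start()
        tunnel, _ = relay.accept()  # The private side opened this connection.
        replies = []
        with tunnel, tunnel.makefile("rb") as reader:
            for request in requests:
                # Requests travel back over the connection that's already open.
                tunnel.sendall(request + b"\n")
                replies.append(reader.readline().rstrip(b"\n"))
        connector.join()
    return replies


print(relay_requests([b"search: vpn policy"]))
# prints [b'result for search: vpn policy']
```

Only the relay accepts a connection. A TCP connection carries data both ways once it’s open, so the relay can send requests in without ever dialing the private network.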

## When to use MCP tunnels

Use MCP tunnels when you:

* Need Claude to use an MCP server that can’t have a public endpoint
* Can’t allow inbound traffic from Anthropic’s [IP addresses](https://platform.claude.com/docs/en/api/ip-addresses)

If the server is already reachable from the internet, you don’t need a tunnel. Connect to it directly with the [Messages API MCP connector](https://platform.claude.com/docs/en/agents-and-tools/mcp-connector), the [Claude Managed Agents MCP connector](https://platform.claude.com/docs/en/managed-agents/mcp-connector), or a [custom connector in claude.ai](https://claude.com/docs/connectors/custom/add-unlisted#add-a-connector-by-url).
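
One way to read these criteria is as a short check, sketched here. It assumes that either constraint alone is enough reason to use a tunnel. The function `choose_connection`, its parameters, and the dictionary keys are hypothetical and aren’t part of any SDK.

```python
# Hypothetical keys for where you use the server, mapped to its direct connector.
DIRECT_CONNECTORS = {
    "messages_api": "Messages API MCP connector",
    "managed_agents": "Claude Managed Agents MCP connector",
    "claude_ai": "custom connector in claude.ai",
}


def choose_connection(
    surface: str, *, can_be_public: bool, allows_anthropic_ips: bool
) -> str:
    """Hypothetical helper that returns the connection type to set up."""
    # Assumption: either constraint alone rules out a direct connection.
    if not can_be_public or not allows_anthropic_ips:
        return "MCP tunnel"
    return DIRECT_CONNECTORS[surface]


print(choose_connection("claude_ai", can_be_public=False, allows_anthropic_ips=True))
# prints MCP tunnel
print(choose_connection("messages_api", can_be_public=True, allows_anthropic_ips=True))
# prints Messages API MCP connector
```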

## Choose Claude Platform or Claude Enterprise

Choose the product where you want to use the server. To use it in both, get access to MCP tunnels and set up a separate tunnel in each product.

MCP tunnels are available in Claude Enterprise. On Claude Platform, they’re in research preview.

<CardGroup cols={2}>
  <Card title="Claude Platform" icon="code" href="https://platform.claude.com/docs/en/agents-and-tools/mcp-tunnels/claude-platform/overview">
    For apps and agents that you build with the Messages API or Managed Agents. Request access to the research preview.
  </Card>

  <Card title="Claude Enterprise" icon="building" href="https://platform.claude.com/docs/en/agents-and-tools/mcp-tunnels/claude-enterprise/overview">
    For your organization’s members who work in claude.ai. Ask your Anthropic account team for access.
  </Card>
</CardGroup>
