---
title: MCP tunnels on Claude Platform
url: https://platform.claude.com/docs/en/agents-and-tools/mcp-tunnels/claude-platform/overview
description: Call your private MCP servers from Claude Managed Agents or the Messages API.
featureMetadata:
  status: research-preview
  betaHeader: mcp-client-2026-11-21
  zdr:
    eligibility: not-eligible
    note: Research preview. The Security model section of the MCP tunnels on Claude Platform page describes the data-flow boundary and subprocessor details.
  supportedModels:
    - claude-fable-5-2
    - claude-mythos-5-2
    - claude-fable-5-1
    - claude-mythos-5-1
    - claude-fable-5
    - claude-mythos-5
    - claude-mythos-preview
    - claude-opus-5-6
    - claude-opus-5-5
    - claude-opus-5
    - claude-sonnet-5-6
    - claude-sonnet-5-5
    - claude-sonnet-5
    - claude-haiku-5-5
    - claude-haiku-4-5-20251001
    - claude-opus-4-8
    - claude-opus-4-7
    - claude-opus-4-6
    - claude-sonnet-4-6
    - claude-opus-4-5-20251101
  supportedPlatforms:
    Claude API: research-preview
---

<Note>
  MCP tunnels on Claude Platform are in research preview. They are provided “as-is” without any uptime, support, or continuity commitment, and they depend on a third-party network provider (Cloudflare) that makes no availability commitment for the underlying transport. Anthropic may modify or discontinue MCP tunnels at any time.

  * [Request access](https://claude.com/form/mcp-tunnels)
</Note>

On Claude Platform, an [MCP tunnel](https://platform.claude.com/docs/en/agents-and-tools/mcp-tunnels/overview) connects a workspace to your private Model Context Protocol (MCP) servers. To use those servers from claude.ai, set up a separate [MCP tunnel in Claude Enterprise](https://platform.claude.com/docs/en/agents-and-tools/mcp-tunnels/claude-enterprise/overview). That tunnel has its own network requirements and security model.

## How it works

The [tunnel stack](https://platform.claude.com/docs/en/agents-and-tools/mcp-tunnels/concepts#components) consists of two components that run inside your network:

* **[cloudflared](https://platform.claude.com/docs/en/agents-and-tools/mcp-tunnels/concepts#components):** Cloudflare’s open-source tunnel connector. It initiates outbound-only connections to the [tunnel edge](https://platform.claude.com/docs/en/agents-and-tools/mcp-tunnels/concepts#components) and carries encrypted traffic from Anthropic to your proxy.
* **[Proxy](https://platform.claude.com/docs/en/agents-and-tools/mcp-tunnels/concepts#components):** Anthropic’s routing component. It terminates [inner TLS](https://platform.claude.com/docs/en/agents-and-tools/mcp-tunnels/concepts#components), validates that upstream IPs fall within an allowed range, and routes each request to the correct [upstream MCP server](https://platform.claude.com/docs/en/agents-and-tools/mcp-tunnels/concepts#components) based on hostname.

Each MCP server you expose gets a hostname under your tunnel domain (for example, `docs.<your-tunnel-domain>`). You attach these hostnames to an agent in the Claude Console, or pass them to the Messages API through the [MCP connector](https://platform.claude.com/docs/en/agents-and-tools/mcp-connector).
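
The proxy’s two routing duties (matching the hostname and checking the upstream IP against an allowed range) can be sketched in a few lines. This is a conceptual illustration, not the proxy’s implementation or its configuration format: the domain, route table, addresses, allowed range, and `route` function are all hypothetical.

```python
import ipaddress

# Hypothetical values for illustration; these are not proxy config fields.
TUNNEL_DOMAIN = "example.tunnel.anthropic.com"
ALLOWED_RANGES = [ipaddress.ip_network("10.0.0.0/8")]
ROUTES = {
    "docs": ("10.0.1.20", 8080),
    "echo": ("10.0.1.21", 9000),
    "legacy": ("203.0.113.5", 8080),  # outside the allowed range
}


def route(hostname: str) -> tuple[str, int]:
    """Return the upstream (IP, port) for a tunnel hostname, or raise."""
    host = hostname.lower()
    suffix = "." + TUNNEL_DOMAIN
    if not host.endswith(suffix):
        raise LookupError(f"{hostname} is not under the tunnel domain")

    # The subdomain selects the upstream MCP server.
    subdomain = host.removesuffix(suffix)
    if subdomain not in ROUTES:
        raise LookupError(f"no route for {subdomain}")

    # Refuse to forward to an upstream outside the allowed ranges.
    ip, port = ROUTES[subdomain]
    if not any(ipaddress.ip_address(ip) in net for net in ALLOWED_RANGES):
        raise PermissionError(f"{ip} is outside the allowed ranges")
    return ip, port


print(route("docs.example.tunnel.anthropic.com"))  # ('10.0.1.20', 8080)
```

Because the range check runs after the lookup, a mistaken route such as `legacy` is rejected instead of being forwarded.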

## Prerequisites

Before deploying, make sure you have:

* A deployment target: a Kubernetes cluster, or a VM with Docker and Docker Compose.

* A tunnel. Create one in the Claude Console (see [Create a tunnel](https://platform.claude.com/docs/en/agents-and-tools/mcp-tunnels/console#create-a-tunnel)) or through the API; the Helm chart’s setup hook can also create one for you during install.

* A way for your stack to authenticate to the Tunnels API. Choose one:

  * **[Programmatic access](https://platform.claude.com/docs/en/agents-and-tools/mcp-tunnels/concepts#credential-provisioning) (recommended).** Set up [Workload Identity Federation](https://platform.claude.com/docs/en/manage-claude/workload-identity-federation) when you create the tunnel. Your stack mints short-lived API tokens from your identity provider, fetches the tunnel token, and generates and registers a CA certificate automatically. This option requires permission to manage federation rules, a registered OIDC issuer, and a federation rule with the `workspace:manage_tunnels` scope.
  * **[Manual](https://platform.claude.com/docs/en/agents-and-tools/mcp-tunnels/concepts#credential-provisioning).** Supply static credentials yourself: the tunnel token from the Console and a server certificate signed by a CA you register there. See [Get the connection details](https://platform.claude.com/docs/en/agents-and-tools/mcp-tunnels/console#get-the-connection-details) and [Add a CA certificate](https://platform.claude.com/docs/en/agents-and-tools/mcp-tunnels/console#add-a-ca-certificate).

* One or more MCP servers running in your private network. See [Remote MCP servers](https://platform.claude.com/docs/en/agents-and-tools/remote-mcp-servers) for examples.

* Outbound connectivity as listed under [Network requirements](https://platform.claude.com/docs/en/agents-and-tools/mcp-tunnels/claude-platform/overview#network-requirements).
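
If you choose manual credentials, you can confirm locally that the server certificate is signed by the CA you plan to register. The following is a minimal sketch, assuming PEM files, OpenSSL 1.1.0 or later on the `PATH`, and a certificate that is meant to cover the hostname you test. The function names are hypothetical.

```python
import subprocess


def verify_command(ca_file: str, cert_file: str, hostname: str) -> list[str]:
    """Build the openssl command (hypothetical helper)."""
    return [
        "openssl", "verify",
        "-trusted", ca_file,           # trust only this CA, not the system store
        "-verify_hostname", hostname,  # assumption: the certificate covers this name
        cert_file,
    ]


def cert_chains_to_ca(ca_file: str, cert_file: str, hostname: str) -> bool:
    """Return True when openssl exits with status 0 (verification passed)."""
    command = verify_command(ca_file, cert_file, hostname)
    result = subprocess.run(command, capture_output=True, text=True)
    return result.returncode == 0
```

For example, call `cert_chains_to_ca("ca.pem", "server.pem", "docs.<your-tunnel-domain>")` with your own file names. The check covers the chain, validity dates, and hostname, not the full set of certificate requirements in the reference.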

### Network requirements

| Component | Destination | Port / protocol | Used during |
| ----- | ----- | ----- | ----- |
| Setup component | `api.anthropic.com` | 443 TCP | Provisioning and token rotation |
| cloudflared | Tunnel edge (`198.41.192.0/19`, `2606:4700:a0::/44`) | 7844 TCP and UDP | Runtime |
| Proxy | Your upstream MCP servers | As configured | Runtime |
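
One way to check these destinations before deploying is a short preflight run from the deployment host. This sketch uses the ranges and ports in the table; the function names and five-second timeout are assumptions, and you supply an edge IP address to test. It checks TCP only, so confirm UDP on port 7844 separately.

```python
import ipaddress
import socket

# Ranges and port from the network requirements table.
EDGE_RANGES = [
    ipaddress.ip_network("198.41.192.0/19"),
    ipaddress.ip_network("2606:4700:a0::/44"),
]
EDGE_PORT = 7844


def is_tunnel_edge(ip: str) -> bool:
    """Return True if the address falls inside a tunnel edge range."""
    address = ipaddress.ip_address(ip)
    return any(address in network for network in EDGE_RANGES)


def tcp_reachable(host: str, port: int, timeout: float = 5.0) -> bool:
    """Return True if a TCP connection opens in time (timeout is an assumption)."""
    try:
        with socket.create_connection((host, port), timeout=timeout):
            return True
    except OSError:
        return False


def preflight(edge_ip: str) -> dict[str, bool]:
    """Hypothetical helper: test the two outbound internet destinations."""
    if not is_tunnel_edge(edge_ip):
        raise ValueError(f"{edge_ip} is not in a tunnel edge range")
    return {
        "api.anthropic.com:443": tcp_reachable("api.anthropic.com", 443),
        f"{edge_ip}:{EDGE_PORT}": tcp_reachable(edge_ip, EDGE_PORT),
    }
```

You can reuse `tcp_reachable` from the proxy host to test each upstream MCP server on its configured port.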

## Security model

### Security layers

Three independent layers protect every request:

| Layer | Protects against |
| ----- | ----- |
| Outer mTLS between Anthropic and the transport provider, with IP validation | Unauthorized clients reaching the tunnel |
| Inner TLS from Anthropic’s back end to your proxy | Payload inspection by the transport provider or any network intermediary |
| OAuth on each MCP server | Unauthorized use of MCP tools by authenticated tunnel traffic |

The tunnel transport runs on Cloudflare’s network. Because the proxy terminates inner TLS using a certificate that only you hold, Cloudflare cannot read request or response payloads. Anthropic does not connect to a tunnel until a CA certificate is registered, so payloads are always encrypted when they cross Cloudflare’s network. Cloudflare does receive connection metadata; see [What the transport provider can observe](https://platform.claude.com/docs/en/agents-and-tools/mcp-tunnels/claude-platform/overview#what-the-transport-provider-can-observe).

### Shared responsibility model

| Anthropic handles | Your organization handles |
| ----- | ----- |
| Tunnel access control | All content and traffic that transits your tunnel, and compliance with applicable third-party acceptable-use policies (including Cloudflare’s) |
| Validating your CA certificate before connecting to your proxy | Adherence to the deployment guidance on these pages |
| Ensuring Claude only sends requests to tunnels owned by your organization | Securing tunnel tokens and TLS private keys |
|  | Managing the server certificate and renewing it before it expires |
|  | Configuring OAuth on each MCP server |
|  | Restricting network access for the proxy and MCP servers |
|  | Notifying Anthropic if you suspect a breach |
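
Renewing the server certificate on time is easier with a scheduled expiry check. Here is a minimal sketch, assuming you pass it the line printed by `openssl x509 -in server.pem -noout -enddate`; the file name, function names, and 30-day threshold are hypothetical.

```python
import ssl
import time
from typing import Optional

RENEW_BEFORE_DAYS = 30  # hypothetical threshold; match your renewal process


def days_until_expiry(enddate_line: str, now: Optional[float] = None) -> float:
    """Parse a line such as 'notAfter=Jan 11 00:00:00 2030 GMT'."""
    not_after = enddate_line.strip().removeprefix("notAfter=")
    expires = ssl.cert_time_to_seconds(not_after)  # seconds since the epoch, UTC
    current = time.time() if now is None else now
    return (expires - current) / 86400


def needs_renewal(enddate_line: str, now: Optional[float] = None) -> bool:
    """Return True once the certificate is inside the renewal window or expired."""
    return days_until_expiry(enddate_line, now) < RENEW_BEFORE_DAYS
```

The optional `now` argument lets you test the alert against a fixed date instead of the system clock.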

<Warning>
  If an attacker obtains your tunnel token **and** one of your TLS private keys, they could impersonate your proxy and read MCP request payloads. Treat both as high-value secrets. See [MCP tunnels security](https://platform.claude.com/docs/en/agents-and-tools/mcp-tunnels/security) for hardening guidance.
</Warning>

### What the transport provider can observe

Cloudflare provides the outbound transport. It cannot read MCP request or response payloads, but it does receive the following connection metadata:

* the egress IP address of the host running cloudflared
* a cloudflared host fingerprint
* connection timing and byte volume
* the `*.tunnel.anthropic.com` subdomain assigned to your tunnel

Anthropic’s agreement with Cloudflare restricts Cloudflare’s use of this telemetry. Cloudflare acts as a subprocessor for this research preview.

## Deploy a tunnel

If you’re new to MCP tunnels, start with the quickstart to get a working tunnel locally before configuring a production deployment.

<CardGroup cols={2}>
  <Card title="Quickstart" icon="rocket" href="https://platform.claude.com/docs/en/agents-and-tools/mcp-tunnels/quickstart">
    The shortest path to a working tunnel: Docker Compose with a sample MCP server.
  </Card>

  <Card title="Deploy with Helm" icon="stack" href="https://platform.claude.com/docs/en/agents-and-tools/mcp-tunnels/deploy-helm">
    Install on a Kubernetes cluster using the Anthropic Helm chart.
  </Card>

  <Card title="Deploy with Docker Compose" icon="cube" href="https://platform.claude.com/docs/en/agents-and-tools/mcp-tunnels/deploy-compose">
    Install on a VM using Docker Compose.
  </Card>
</CardGroup>

For your deployment, make two choices:

* **Deployment target**

  * **Helm** when deploying to Kubernetes
  * **Docker Compose** for a single host or local testing

* **Authentication for setup**

  * **Programmatic access** (through Workload Identity Federation) when you have an OIDC identity provider such as a Kubernetes cluster, cloud IAM, or SPIFFE
  * **Manual credentials** when you don’t, or when you’re testing

## Use the tunneled MCP servers

Once your tunnel is active (it has an active CA certificate and your tunnel stack is connected), the upstream MCP servers are reachable from Claude Managed Agents and the Messages API.

<Note>
  MCP tunnels created through the Console are not available as connectors in claude.ai.
</Note>

For both Managed Agents and the Messages API, the tunnel carries encrypted traffic to your MCP server but does not authenticate to it. If the upstream MCP server requires its own authentication (OAuth or a bearer token), supply it the same way you would for any other MCP server; that authentication is independent of the tunnel.

### Managed Agents (Console)

1. On the [Sessions](https://platform.claude.com/sessions) page (`platform.claude.com/sessions`) in the Claude Console, create a session and select **Create new agent** so you can edit the MCP server list.
2. Under **MCP servers**, click **MCP server** and open the dropdown menu. Tunnels in the session’s workspace that have at least one active certificate appear at the top of the list, above the public connector catalog.
3. Select the tunnel and supply the **Subdomain** that your proxy routes to a specific MCP server, and the **Path** the upstream MCP server expects. The **Resolves to** line shows the exact URL.

For the full procedure, see [Use the tunnel in an agent](https://platform.claude.com/docs/en/agents-and-tools/mcp-tunnels/console#use-the-tunnel-in-an-agent).

### Messages API

Pass the upstream MCP server’s tunnel URL in the `mcp_servers` array, as you would for any other remote MCP server. The request body and `anthropic-beta` header follow the standard [MCP connector](https://platform.claude.com/docs/en/agents-and-tools/mcp-connector) format; only the `url` is tunnel-specific. The examples in this section use the MCP connector’s `mcp-client-2025-11-20` beta. The [Tunnels API](https://platform.claude.com/docs/en/agents-and-tools/mcp-tunnels/reference#tunnels-api) uses a separate beta, `mcp-tunnels-2026-06-22`.

Make the request in the workspace where you created the tunnel. The request accepts any of these credentials:

* A CLI sign-in token for that workspace (see [Sign in with the CLI](https://platform.claude.com/docs/en/manage-claude/authentication#sign-in-with-the-cli) on the Authentication page)
* A Workload Identity Federation token for that workspace with the `workspace:inference` or `workspace:developer` scope
* A Developer API key scoped to that workspace
* A Developer API key scoped to the organization with the [`anthropic-workspace-id` header](https://platform.claude.com/docs/en/manage-claude/api-keys#select-a-workspace) set to that workspace

The `workspace:manage_tunnels` scope doesn’t grant access to the Messages API.
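
The credential you choose changes only the request headers. This sketch reuses the version and beta values from the cURL example in this section. It assumes that CLI sign-in and Workload Identity Federation tokens are sent as `Authorization: Bearer` (confirm this on the Authentication page), and `request_headers` is a hypothetical helper.

```python
from typing import Optional


def request_headers(
    *,
    api_key: Optional[str] = None,
    bearer_token: Optional[str] = None,
    workspace_id: Optional[str] = None,
) -> dict[str, str]:
    """Hypothetical helper: build Messages API headers for one credential."""
    if (api_key is None) == (bearer_token is None):
        raise ValueError("pass exactly one of api_key or bearer_token")

    headers = {
        "Content-Type": "application/json",
        "anthropic-version": "2026-10-21",
        "anthropic-beta": "mcp-client-2025-11-20",
    }
    if api_key is not None:
        headers["X-API-Key"] = api_key
    else:
        # Assumption: sign-in and federation tokens use the Bearer scheme.
        headers["Authorization"] = f"Bearer {bearer_token}"

    # An organization-scoped key must name the tunnel's workspace.
    if workspace_id is not None:
        headers["anthropic-workspace-id"] = workspace_id
    return headers
```

Pass `workspace_id` with an organization-scoped key; the other three credentials are already tied to the workspace.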

The URL’s host is `<subdomain>.<your-tunnel-domain>`. The path depends on your upstream MCP server, not the tunnel: FastMCP’s `streamable-http` transport serves at `/mcp`, and other servers might use `/` or a custom path (check the server’s documentation). The proxy forwards the path untouched.
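
Assembling the URL from its three parts might look like the following sketch. The `tunnel_url` helper and the example domain are hypothetical, and the `/mcp` default assumes a FastMCP `streamable-http` server.

```python
def tunnel_url(subdomain: str, tunnel_domain: str, path: str = "/mcp") -> str:
    """Hypothetical helper: join subdomain, tunnel domain, and upstream path."""
    # The proxy forwards the path untouched, so validate it without rewriting it.
    if not path.startswith("/"):
        raise ValueError("path must start with '/'")
    return f"https://{subdomain}.{tunnel_domain}{path}"


DOMAIN = "example.tunnel.anthropic.com"  # placeholder; use your tunnel domain

print(tunnel_url("echo", DOMAIN))       # https://echo.example.tunnel.anthropic.com/mcp
print(tunnel_url("docs", DOMAIN, "/"))  # https://docs.example.tunnel.anthropic.com/
```

The result goes in the `url` field of an `mcp_servers` entry.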

<CodeGroup>
  ```bash cURL
  curl https://api.anthropic.com/v1/messages \
    -H "Content-Type: application/json" \
    -H "X-API-Key: $ANTHROPIC_API_KEY" \
    -H "anthropic-version: 2026-10-21" \
    -H "anthropic-beta: mcp-client-2025-11-20" \
    -d '{
      "model": "claude-opus-5-6",
      "max_tokens": 1000,
      "messages": [{"role": "user", "content": "Use the hello tool to greet tunnel."}],
      "mcp_servers": [
        {
          "type": "url",
          "url": "https://echo.YOUR_TUNNEL_DOMAIN_HERE/mcp",
          "name": "echo"
        }
      ],
      "tools": [{"type": "mcp_toolset", "mcp_server_name": "echo"}]
    }'
  ```

  ```bash CLI
  ant beta:messages create --beta mcp-client-2025-11-20 <<'YAML'
  model: claude-opus-5-6
  max_tokens: 1000
  messages:
    - role: user
      content: Use the hello tool to greet tunnel.
  mcp_servers:
    - type: url
      url: https://echo.YOUR_TUNNEL_DOMAIN_HERE/mcp
      name: echo
  tools:
    - type: mcp_toolset
      mcp_server_name: echo
  YAML
  ```

  ```python Python
  import anthropic

  # Reads the API key from the ANTHROPIC_API_KEY environment variable.
  client = anthropic.Anthropic()

  response = client.beta.messages.create(
      model="claude-opus-5-6",
      max_tokens=1000,
      messages=[{"role": "user", "content": "Use the hello tool to greet tunnel."}],
      mcp_servers=[
          {
              "type": "url",
              "url": "https://echo.YOUR_TUNNEL_DOMAIN_HERE/mcp",
              "name": "echo",
          }
      ],
      tools=[{"type": "mcp_toolset", "mcp_server_name": "echo"}],
      betas=["mcp-client-2025-11-20"],
  )

  print(response)
  ```

  ```typescript TypeScript
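  import Anthropic from "@anthropic-ai/sdk";

  // Reads the API key from the ANTHROPIC_API_KEY environment variable.
  const anthropic = new Anthropic();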

  const response = await anthropic.beta.messages.create({
    model: "claude-opus-5-6",
    max_tokens: 1000,
    messages: [
      {
        role: "user",
        content: "Use the hello tool to greet tunnel."
      }
    ],
    mcp_servers: [
      {
        type: "url",
        url: "https://echo.YOUR_TUNNEL_DOMAIN_HERE/mcp",
        name: "echo"
      }
    ],
    tools: [
      {
        type: "mcp_toolset",
        mcp_server_name: "echo"
      }
    ],
    betas: ["mcp-client-2025-11-20"]
  });

  console.log(response);
  ```

  ```csharp C#
  using Anthropic;
  using Anthropic.Models.Beta.Messages;
  using Messages = Anthropic.Models.Messages;

  AnthropicClient client = new();

  var parameters = new MessageCreateParams
  {
      Model = Messages::Model.ClaudeOpus5_6,
      MaxTokens = 1000,
      Messages = new List<BetaMessageParam>
      {
          new BetaUserMessageParam { Content = "Use the hello tool to greet tunnel." }
      },
      McpServers = new List<BetaRequestMcpServerUrlDefinition>
      {
          new()
          {
              Url = "https://echo.YOUR_TUNNEL_DOMAIN_HERE/mcp",
              Name = "echo"
          }
      },
      Tools = new List<BetaToolUnion>
      {
          new BetaMcpToolset("echo")
      },
      Betas = ["mcp-client-2025-11-20"]
  };

  var message = await client.Beta.Messages.Create(parameters);
  Console.WriteLine(message);
  ```

  ```go Go
  package main

  import (
  	"context"
  	"fmt"
  	"log"

  	"github.com/anthropics/anthropic-sdk-go/v2"
  )

  func main() {
  	// Reads the API key from the ANTHROPIC_API_KEY environment variable.
  	client := anthropic.NewClient()

  	response, err := client.Beta.Messages.New(context.TODO(), anthropic.BetaMessageNewParams{
  		Model:     anthropic.ModelClaudeOpus5_6,
  		MaxTokens: 1000,
  		Messages: []anthropic.BetaMessageParam{
  			anthropic.NewBetaUserMessage(anthropic.NewBetaTextBlock("Use the hello tool to greet tunnel.")),
  		},
  		MCPServers: []anthropic.BetaRequestMCPServerURLDefinitionParam{
  			{
  				URL:  "https://echo.YOUR_TUNNEL_DOMAIN_HERE/mcp",
  				Name: "echo",
  			},
  		},
  		Tools: []anthropic.BetaToolUnionParam{
  			{OfMCPToolset: &anthropic.BetaMCPToolsetParam{
  				MCPServerName: "echo",
  			}},
  		},
  		Betas: []anthropic.AnthropicBeta{
  			anthropic.AnthropicBetaMCPClient2025_11_20,
  		},
  	})
  	if err != nil {
  		log.Fatal(err)
  	}
  	fmt.Println(response)
  }
  ```

  ```java Java
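  import com.anthropic.client.AnthropicClient;
  import com.anthropic.client.okhttp.AnthropicOkHttpClient;
  import com.anthropic.models.beta.messages.BetaMcpToolset;
  import com.anthropic.models.beta.messages.BetaMessage;
  import com.anthropic.models.beta.messages.BetaRequestMcpServerUrlDefinition;
  import com.anthropic.models.beta.messages.MessageCreateParams;
  import com.anthropic.models.messages.Model;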

  void main() {
      AnthropicClient client = AnthropicOkHttpClient.fromEnv();

      MessageCreateParams params = MessageCreateParams.builder()
          .model(Model.CLAUDE_OPUS_5_6)
          .maxTokens(1000L)
          .addUserMessage("Use the hello tool to greet tunnel.")
          .addMcpServer(BetaRequestMcpServerUrlDefinition.builder()
              .url("https://echo.YOUR_TUNNEL_DOMAIN_HERE/mcp")
              .name("echo")
              .build())
          .addTool(BetaMcpToolset.builder()
              .mcpServerName("echo")
              .build())
          .addBeta("mcp-client-2025-11-20")
          .build();

      BetaMessage response = client.beta().messages().create(params);
      IO.println(response);
  }
  ```

  ```php PHP
  <?php

  require_once __DIR__ . '/vendor/autoload.php';

  use Anthropic\Client;

  $client = new Client();

  $message = $client->beta->messages->create(
      maxTokens: 1000,
      messages: [
          ['role' => 'user', 'content' => 'Use the hello tool to greet tunnel.']
      ],
      model: 'claude-opus-5-6',
      mcpServers: [
          [
              'type' => 'url',
              'url' => 'https://echo.YOUR_TUNNEL_DOMAIN_HERE/mcp',
              'name' => 'echo',
          ],
      ],
      tools: [
          [
              'type' => 'mcp_toolset',
              'mcpServerName' => 'echo',
          ],
      ],
      betas: ['mcp-client-2025-11-20'],
  );

  echo $message;
  ```

  ```ruby Ruby
  require "anthropic"

  # Reads the API key from the ANTHROPIC_API_KEY environment variable.
  client = Anthropic::Client.new

  response = client.beta.messages.create(
    model: "claude-opus-5-6",
    max_tokens: 1000,
    messages: [
      { role: "user", content: "Use the hello tool to greet tunnel." }
    ],
    mcp_servers: [
      {
        type: "url",
        url: "https://echo.YOUR_TUNNEL_DOMAIN_HERE/mcp",
        name: "echo"
      }
    ],
    tools: [
      {
        type: "mcp_toolset",
        mcp_server_name: "echo"
      }
    ],
    betas: ["mcp-client-2025-11-20"]
  )

  puts response
  ```

  ```rust Rust
  // Runs inside an async function that returns a Result (uses `?` and `.await`).
  let client = Client::from_env()?;

  let server = BetaRequestMcpServerUrlDefinition::builder()
      .name("echo")
      .url("https://echo.YOUR_TUNNEL_DOMAIN_HERE/mcp")
      .build();
  let question = BetaMessageParam::user("Use the hello tool to greet tunnel.");
  let params = MessageCreateParams::builder()
      .model(Model::ClaudeOpus5_6)
      .max_tokens(1000)
      .messages([question])
      .add_mcp_server(server)
      .add_tool(BetaMcpToolset::new("echo"))
      .add_beta(AnthropicBeta::McpClient2025_11_20)
      .build();
  let response = client.beta().messages().create(params).await?;
  println!("{response:#?}");
  ```
</CodeGroup>

For authenticating to the upstream MCP server (`authorization_token`) and other `mcp_servers` options, see [MCP connector](https://platform.claude.com/docs/en/agents-and-tools/mcp-connector).
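
As a minimal sketch, assuming the upstream server accepts a token you already obtained, `authorization_token` can be added to the server entry as follows. The `tunneled_request` helper and the `UPSTREAM_MCP_TOKEN` environment variable are hypothetical; the other fields match the Python example in this section.

```python
import os
from typing import Any, Optional


def tunneled_request(
    url: str, name: str, prompt: str, token: Optional[str] = None
) -> dict[str, Any]:
    """Hypothetical helper: build arguments for client.beta.messages.create."""
    server: dict[str, str] = {"type": "url", "url": url, "name": name}
    # The token authenticates to the upstream MCP server, not to the tunnel.
    if token:
        server["authorization_token"] = token
    return {
        "model": "claude-opus-5-6",
        "max_tokens": 1000,
        "messages": [{"role": "user", "content": prompt}],
        "mcp_servers": [server],
        # The toolset refers to the server by the same name.
        "tools": [{"type": "mcp_toolset", "mcp_server_name": name}],
        "betas": ["mcp-client-2025-11-20"],
    }


params = tunneled_request(
    url="https://echo.YOUR_TUNNEL_DOMAIN_HERE/mcp",
    name="echo",
    prompt="Use the hello tool to greet tunnel.",
    token=os.environ.get("UPSTREAM_MCP_TOKEN"),  # hypothetical variable name
)
```

Send the request with `client.beta.messages.create(**params)`. Reading the token from the environment keeps it out of source control.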

## Next steps

<CardGroup cols={2}>
  <Card title="Security" icon="lock" href="https://platform.claude.com/docs/en/agents-and-tools/mcp-tunnels/security">
    Hardening guidance, credential rotation, and breach response.
  </Card>

  <Card title="Troubleshooting" icon="wrench" href="https://platform.claude.com/docs/en/agents-and-tools/mcp-tunnels/troubleshooting">
    Diagnose connectivity, TLS, and routing issues.
  </Card>

  <Card title="Reference" icon="book" href="https://platform.claude.com/docs/en/agents-and-tools/mcp-tunnels/reference">
    Proxy config fields, the Tunnels API, certificate requirements, and the setup component.
  </Card>

  <Card title="MCP connector" icon="link" href="https://platform.claude.com/docs/en/agents-and-tools/mcp-connector">
    Use tunneled servers from the Messages API.
  </Card>
</CardGroup>

## Availability

MCP tunnels are in research preview on every model.

### API support

#### Claude API

| API | Status | Models |
| ----- | ----- | ----- |
| [Messages API](https://platform.claude.com/docs/en/build-with-claude/working-with-messages) | Research preview | [All models](https://platform.claude.com/docs/en/models/overview) |
| [Managed Agents](https://platform.claude.com/docs/en/managed-agents/overview) | Research preview | All models |

### Required beta headers

[Beta headers overview](https://platform.claude.com/docs/en/api/beta-headers)

Beta headers allow you to access experimental features and new model capabilities before they become part of the standard API.

| Header | APIs |
| ----- | ----- |
| `mcp-client-2026-11-21` or `mcp-client-2026-09-15` or `mcp-client-2025-11-20` | [Messages API](https://platform.claude.com/docs/en/build-with-claude/working-with-messages) |

### Data handling

[Data handling overview](https://platform.claude.com/docs/en/manage-claude/api-and-data-retention#feature-eligibility)

| Item | Zero data retention | HIPAA |
| ----- | ----- | ----- |
| Status | Not eligible | Not eligible |
| Details | Research preview. The Security model section of the MCP tunnels on Claude Platform page describes the data-flow boundary and subprocessor details. | — |

Applicable endpoints:

* `/v1/tunnels`