---
title: MCP tunnels quickstart for Claude Platform
url: https://platform.claude.com/docs/en/agents-and-tools/mcp-tunnels/quickstart
description: Connect Claude to a private MCP server using a local Docker Compose deployment.
---

<Note>
  MCP tunnels on Claude Platform are in research preview. [Request access](https://claude.com/form/mcp-tunnels) to try them. For Claude Enterprise, see [MCP tunnels in Claude Enterprise](https://platform.claude.com/docs/en/agents-and-tools/mcp-tunnels/claude-enterprise/overview).
</Note>

This quickstart takes you from creating a tunnel to Claude calling a private MCP server through it. It uses Docker Compose with [manual](https://platform.claude.com/docs/en/agents-and-tools/mcp-tunnels/concepts#credential-provisioning) credential provisioning, which is the shortest path for local testing. For production deployments, see [Deploy with Helm](https://platform.claude.com/docs/en/agents-and-tools/mcp-tunnels/deploy-helm) or [Deploy with Docker Compose](https://platform.claude.com/docs/en/agents-and-tools/mcp-tunnels/deploy-compose).

## What you’ll build

You deploy a two-container [tunnel stack](https://platform.claude.com/docs/en/agents-and-tools/mcp-tunnels/concepts#components) (the [proxy](https://platform.claude.com/docs/en/agents-and-tools/mcp-tunnels/concepts#components) and [cloudflared](https://platform.claude.com/docs/en/agents-and-tools/mcp-tunnels/concepts#components)) with a sample MCP server alongside it. Once all three containers are running, Claude can reach the sample server at `https://echo.<your-tunnel-domain>/mcp` even though nothing is listening on a public port.
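
That URL has three parts: the route name (`echo`), your tunnel domain, and the path the MCP server serves (`mcp`). The following minimal sketch assembles them. The `tunnel_url` helper is hypothetical, and the domain is a sample value.

```bash
# Hypothetical helper: build the URL for a route from its three parts.
tunnel_url() {
  local route="$1" domain="$2" url_path="${3:-mcp}"   # the path defaults to "mcp"
  printf 'https://%s.%s/%s\n' "$route" "$domain" "$url_path"
}

tunnel_url echo abcd1234.tunnel.anthropic.com
# https://echo.abcd1234.tunnel.anthropic.com/mcp
```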

## What you need

* [Docker and Docker Compose](https://docs.docker.com/get-docker/) on a machine with outbound internet access.
* A role in the [Claude Console](https://platform.claude.com/) that can manage MCP tunnels. See the [Console guide prerequisites](https://platform.claude.com/docs/en/agents-and-tools/mcp-tunnels/console#prerequisites).
* [OpenSSL](https://openssl-library.org/source/) 1.1.1 or later. Preinstalled on macOS and most Linux distributions. On Windows, install it separately (the `openssl` binary must be on your `PATH`).
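
On macOS or Linux, a quick check like this sketch can confirm the local tools are ready. The `check_prereqs` helper is hypothetical. It assumes that support for the `-addext` option, which the certificate commands use and which arrived in OpenSSL 1.1.1, is a reasonable stand-in for the version requirement.

```bash
# Hypothetical helper: report missing local tools and return nonzero if any are missing.
check_prereqs() {
  local missing=0 req_help

  # Succeeds only if both Docker and its Compose plugin are installed.
  if ! docker compose version >/dev/null 2>&1; then
    echo "missing: Docker Compose"
    missing=1
  fi

  # Assumption: listing -addext in the help text means openssl is new enough.
  req_help=$(openssl req -help 2>&1 || true)
  case "$req_help" in
    *-addext*) ;;
    *) echo "missing: openssl with -addext support"; missing=1 ;;
  esac

  return "$missing"
}
```

Run `check_prereqs && echo ready`. It does not check your Console role or outbound network access.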

<Steps>
  <Step title="Create a tunnel">
    In the Claude Console, go to the [MCP tunnels](https://platform.claude.com/workspaces/default/resources/mcp-tunnels) page (`platform.claude.com/workspaces/default/resources/mcp-tunnels`). Each tunnel belongs to one workspace. Select the workspace you want in the workspace picker in the sidebar. Click **New tunnel** and give it a name. Leave **Set up programmatic access** off; this quickstart uses manual credential provisioning.

    After it’s created, open the tunnel. Copy two values from the **Connection** section:

    * **Domain** (looks like `abcd1234.tunnel.anthropic.com`)
    * **Token** (click the eye icon, then copy)
  </Step>

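  <Step title="Set up the deployment directory">
    Replace the placeholders with the values you copied. Run the remaining commands from this directory and in this shell session, because later steps read both environment variables.
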
    <Tabs>
      <Tab title="macOS / Linux">
        ```bash
        mkdir -p mcp-tunnel/{config,data}
        cd mcp-tunnel
        export TUNNEL_DOMAIN='YOUR_TUNNEL_DOMAIN_HERE'   # from step 1
        export TUNNEL_TOKEN='eyJ...'                     # from step 1
        ```
      </Tab>

      <Tab title="Windows (PowerShell)">
        ```powershell
        New-Item -ItemType Directory -Force -Path mcp-tunnel/config, mcp-tunnel/data | Out-Null
        Set-Location mcp-tunnel
        $env:TUNNEL_DOMAIN = "YOUR_TUNNEL_DOMAIN_HERE"   # from step 1
        $env:TUNNEL_TOKEN  = "eyJ..."                    # from step 1
        ```
      </Tab>
    </Tabs>
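
    The domain gets written into the certificate and the proxy config, so a leftover placeholder is cheaper to catch now. This macOS / Linux sketch uses a hypothetical `check_tunnel_env` helper and assumes tunnel domains end in `.tunnel.anthropic.com`, like the sample in step 1.

    ```bash
    # Hypothetical helper: catch unset or placeholder values before they reach any file.
    check_tunnel_env() {
      case "${TUNNEL_DOMAIN:-}" in
        *://*) echo "TUNNEL_DOMAIN should be a hostname, not a URL" >&2; return 1 ;;
        *.tunnel.anthropic.com) ;;   # assumption: suffix taken from the sample domain
        *) echo "TUNNEL_DOMAIN does not look like a tunnel domain" >&2; return 1 ;;
      esac
      case "${TUNNEL_TOKEN:-}" in
        ''|'eyJ...') echo "TUNNEL_TOKEN is unset or still the placeholder" >&2; return 1 ;;
      esac
      echo "environment looks ready"
    }
    ```

    Run `check_tunnel_env` after exporting the variables. It never prints the token and cannot tell whether the token is valid.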
  </Step>

  <Step title="Generate a CA and server certificate">
    The proxy terminates [inner TLS](https://platform.claude.com/docs/en/agents-and-tools/mcp-tunnels/concepts#components) using a certificate signed by a CA you control. Generate both:

    <Tabs>
      <Tab title="macOS / Linux">
        ```bash
        # Self-signed CA, valid for 10 years
        openssl req -x509 -newkey rsa:2048 -nodes \
          -keyout data/ca.key -out data/ca.crt \
          -days 3650 -subj "/CN=mcp-tunnel-ca" \
          -addext "basicConstraints=critical,CA:TRUE" \
          -addext "keyUsage=critical,keyCertSign,cRLSign" \
          -addext "subjectKeyIdentifier=hash"

        # Server certificate extensions; the wildcard covers route subdomains such as echo
        cat > data/tls.ext <<EOF
        subjectAltName = DNS:${TUNNEL_DOMAIN},DNS:*.${TUNNEL_DOMAIN}
        authorityKeyIdentifier = keyid,issuer
        extendedKeyUsage = serverAuth
        EOF

        # Server key and signing request, then a 90-day certificate signed by the CA
        openssl req -newkey rsa:2048 -nodes \
          -keyout data/tls.key -out /tmp/server.csr \
          -subj "/CN=${TUNNEL_DOMAIN}"
        openssl x509 -req -in /tmp/server.csr \
          -CA data/ca.crt -CAkey data/ca.key -CAcreateserial \
          -out data/tls.crt -days 90 -extfile data/tls.ext

        # Make the key world-readable so the proxy container can load it
        chmod 644 data/tls.key
        ```
      </Tab>

      <Tab title="Windows (PowerShell)">
        ```powershell
        # Self-signed CA, valid for 10 years
        openssl req -x509 -newkey rsa:2048 -nodes `
          -keyout data/ca.key -out data/ca.crt `
          -days 3650 -subj "/CN=mcp-tunnel-ca" `
          -addext "basicConstraints=critical,CA:TRUE" `
          -addext "keyUsage=critical,keyCertSign,cRLSign" `
          -addext "subjectKeyIdentifier=hash"

        # Server certificate extensions; the wildcard covers route subdomains such as echo
        @"
        subjectAltName = DNS:$env:TUNNEL_DOMAIN,DNS:*.$env:TUNNEL_DOMAIN
        authorityKeyIdentifier = keyid,issuer
        extendedKeyUsage = serverAuth
        "@ | Set-Content -NoNewline -Encoding ascii -Path data/tls.ext

        # Server key and signing request, then a 90-day certificate signed by the CA
        openssl req -newkey rsa:2048 -nodes `
          -keyout data/tls.key -out data/server.csr `
          -subj "/CN=$env:TUNNEL_DOMAIN"
        openssl x509 -req -in data/server.csr `
          -CA data/ca.crt -CAkey data/ca.key -CAcreateserial `
          -out data/tls.crt -days 90 -extfile data/tls.ext
        ```
      </Tab>
    </Tabs>
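
    Before you upload anything, you can sanity-check the generated files. This macOS / Linux sketch confirms the chain, the wildcard name, and the remaining validity. The `check_server_cert` helper and the seven-day threshold are illustrative assumptions.

    ```bash
    # Hypothetical helper: check the certificates in a directory (default: data).
    check_server_cert() {
      local dir="${1:-data}"

      # The server certificate must chain to the CA you upload to the Console.
      openssl verify -CAfile "$dir/ca.crt" "$dir/tls.crt" || return 1

      # The SAN list must include the wildcard that covers route subdomains.
      openssl x509 -in "$dir/tls.crt" -noout -text \
        | grep -F "DNS:*.${TUNNEL_DOMAIN}" || return 1

      # Fails if the certificate expires within 7 days (604800 seconds, an arbitrary threshold).
      openssl x509 -in "$dir/tls.crt" -noout -checkend 604800
    }
    ```

    Run `check_server_cert` from the `mcp-tunnel` directory. The last check stays useful later, since the server certificate is valid for only 90 days.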

    Back in the Console, on the tunnel detail page, click **Add certificate** and upload `data/ca.crt` (or paste its contents). The **Needs certificate** badge next to the tunnel’s name goes away.
  </Step>

  <Step title="Write the sample MCP server">
    This server exposes a single `hello` tool over Streamable HTTP on port 9000.

    <Tabs>
      <Tab title="macOS / Linux">
        ```bash
        cat > hello_server.py <<'EOF'
        from mcp.server import MCPServer

        mcp = MCPServer("hello-server")


        @mcp.tool()
        def hello(name: str = "world") -> str:
            """Say hello to someone."""
            return f"Hello, {name}!"


        if __name__ == "__main__":
            # Listen on all interfaces so the proxy container can reach this server.
            mcp.run(transport="streamable-http", host="0.0.0.0", port=9000, stateless_http=True)
        EOF
        ```
      </Tab>

      <Tab title="Windows (PowerShell)">
        ```powershell
        @'
        from mcp.server import MCPServer

        mcp = MCPServer("hello-server")


        @mcp.tool()
        def hello(name: str = "world") -> str:
            """Say hello to someone."""
            return f"Hello, {name}!"


        if __name__ == "__main__":
            # Listen on all interfaces so the proxy container can reach this server.
            mcp.run(transport="streamable-http", host="0.0.0.0", port=9000, stateless_http=True)
        '@ | Set-Content -NoNewline -Encoding ascii -Path hello_server.py
        ```
      </Tab>
    </Tabs>
  </Step>

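  <Step title="Write the proxy config and compose file">
    The proxy config routes the `echo` subdomain to the sample server. The compose file runs the proxy, cloudflared, and the sample server without publishing any ports.
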
    <Tabs>
      <Tab title="macOS / Linux">
        ```bash
        cat > config/mcp-proxy.yaml <<EOF
        listen_addr: ":8080"
        tunnel_domain: ${TUNNEL_DOMAIN}
        tls:
          cert_file: /data/tls.crt
          key_file: /data/tls.key
        routes:
          echo: http://hello-mcp:9000
        EOF

        cat > docker-compose.yaml <<'EOF'
        services:
          mcp-proxy:
            image: us-docker.pkg.dev/anthropic-public-registry/images/mcp-proxy@sha256:d243d30642d39857a0579e465cb3b9bf3ae7c1141e83143bb6856777a31467a5
            volumes:
              - ./config/mcp-proxy.yaml:/etc/mcp-gateway/config.yaml:ro
              - ./data:/data:ro
            restart: unless-stopped

          cloudflared:
            image: cloudflare/cloudflared@sha256:0e56c13c7058fcef9c4f0e7d83372f82330548dbf8f8b366f3d8b506526d93b2
            command: tunnel --no-autoupdate run --url http://localhost:8080
            environment:
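              - TUNNEL_TOKEN   # passed through from your shell
            # Share the proxy's network namespace so localhost:8080 reaches the proxy
            network_mode: "service:mcp-proxy"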
            restart: unless-stopped

          hello-mcp:
            image: python:3.13-slim
            working_dir: /app
            volumes:
              - ./hello_server.py:/app/hello_server.py:ro
            command: sh -c "pip install --quiet mcp && python hello_server.py"
            restart: unless-stopped
        EOF
        ```
      </Tab>

      <Tab title="Windows (PowerShell)">
        ```powershell
        @"
        listen_addr: ":8080"
        tunnel_domain: $env:TUNNEL_DOMAIN
        tls:
          cert_file: /data/tls.crt
          key_file: /data/tls.key
        routes:
          echo: http://hello-mcp:9000
        "@ | Set-Content -NoNewline -Encoding ascii -Path config/mcp-proxy.yaml

        @'
        services:
          mcp-proxy:
            image: us-docker.pkg.dev/anthropic-public-registry/images/mcp-proxy@sha256:d243d30642d39857a0579e465cb3b9bf3ae7c1141e83143bb6856777a31467a5
            volumes:
              - ./config/mcp-proxy.yaml:/etc/mcp-gateway/config.yaml:ro
              - ./data:/data:ro
            restart: unless-stopped

          cloudflared:
            image: cloudflare/cloudflared@sha256:0e56c13c7058fcef9c4f0e7d83372f82330548dbf8f8b366f3d8b506526d93b2
            command: tunnel --no-autoupdate run --url http://localhost:8080
            environment:
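              - TUNNEL_TOKEN   # passed through from your shell
            # Share the proxy's network namespace so localhost:8080 reaches the proxy
            network_mode: "service:mcp-proxy"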
            restart: unless-stopped

          hello-mcp:
            image: python:3.13-slim
            working_dir: /app
            volumes:
              - ./hello_server.py:/app/hello_server.py:ro
            command: sh -c "pip install --quiet mcp && python hello_server.py"
            restart: unless-stopped
        '@ | Set-Content -NoNewline -Encoding ascii -Path docker-compose.yaml
        ```
      </Tab>
    </Tabs>
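
    The domain is expanded into `config/mcp-proxy.yaml` when you write the file, while the token stays out of both files and is read from your shell when Compose runs. This macOS / Linux sketch, built around a hypothetical `check_stack_config` helper, checks both files before you start anything.

    ```bash
    # Hypothetical helper: run from the mcp-tunnel directory.
    check_stack_config() {
      # The proxy config must contain the expanded domain on its own line.
      if [ -z "${TUNNEL_DOMAIN:-}" ] \
        || ! grep -qxF "tunnel_domain: ${TUNNEL_DOMAIN}" config/mcp-proxy.yaml; then
        echo "config/mcp-proxy.yaml does not match TUNNEL_DOMAIN" >&2
        return 1
      fi

      # Validate the compose file; --quiet avoids printing the resolved token.
      docker compose config --quiet
    }
    ```

    `check_stack_config` prints nothing and returns zero when both checks pass.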
  </Step>

  <Step title="Start it">
    <Tabs>
      <Tab title="macOS / Linux">
        ```bash
        docker compose up -d
        docker compose logs mcp-proxy | grep "route configured"
        docker compose logs cloudflared | grep "Registered tunnel connection"
        ```
      </Tab>

      <Tab title="Windows (PowerShell)">
        ```powershell
        docker compose up -d
        docker compose logs mcp-proxy | Select-String "route configured"
        docker compose logs cloudflared | Select-String "Registered tunnel connection"
        ```
      </Tab>
    </Tabs>

    You should see one `route configured` line for `echo` and four `Registered tunnel connection` lines. The containers take a few seconds to start; rerun the log commands if they come back empty.
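
    To avoid rerunning the commands by hand, you could poll the logs until the expected lines appear. This is a minimal macOS / Linux sketch; the `wait_for_log` helper and its limit of roughly one minute are assumptions.

    ```bash
    # Hypothetical helper: wait until a service logs a string at least N times.
    wait_for_log() {
      local service="$1" pattern="$2" expected="$3" attempt=0 count=0

      # 30 attempts, 2 seconds apart (arbitrary limits).
      while [ "$attempt" -lt 30 ]; do
        # grep -c prints 0 and exits nonzero when nothing matches, hence "|| true".
        count=$(docker compose logs "$service" 2>/dev/null | grep -cF "$pattern" || true)
        if [ "$count" -ge "$expected" ]; then
          echo "$service: $count matching line(s)"
          return 0
        fi
        attempt=$((attempt + 1))
        sleep 2
      done

      echo "$service: timed out with $count of $expected matching line(s)" >&2
      return 1
    }
    ```

    For this stack, run `wait_for_log mcp-proxy "route configured" 1 && wait_for_log cloudflared "Registered tunnel connection" 4`.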
  </Step>

  <Step title="Call it from Claude">
    In the Console, go to the [Sessions](https://platform.claude.com/sessions) page (`platform.claude.com/sessions`) and click **Create session**. Then configure the session:

    * From the **Agent** dropdown menu, select **Create new agent**, give the agent a name, and keep the prefilled model.
    * Under **MCP servers**, click **MCP server**, select your tunnel, and set **Subdomain** to `echo` and **Path** to `mcp`. The sample server requires no authentication, so ignore **Connect** or **Needs vault** on the card.
    * Select an environment. If a warning says that the environment blocks MCP servers, see [Use the tunnel in an agent](https://platform.claude.com/docs/en/agents-and-tools/mcp-tunnels/console#use-the-tunnel-in-an-agent).

    Click **Create session**, then ask:

    > Use the hello tool to greet tunnel.

    You should see a call to the `hello` tool followed by its result, a greeting such as `Hello, tunnel!`.
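
    If the call fails, it can help to bypass the tunnel and call the sample server directly on the Docker network. This macOS / Linux sketch makes three assumptions: Compose named the network `mcp-tunnel_default` after the directory, the `curlimages/curl` image is available, and the stateless server accepts a `tools/call` request without a prior `initialize`. The `call_hello_locally` helper is hypothetical.

    ```bash
    # Hypothetical helper: send the same tool call straight to hello-mcp, skipping the tunnel.
    # Assumptions: the network name, the curl image, and no initialize handshake.
    call_hello_locally() {
      docker run --rm --network mcp-tunnel_default curlimages/curl -sS \
        -H 'Content-Type: application/json' \
        -H 'Accept: application/json, text/event-stream' \
        -d '{"jsonrpc":"2.0","id":1,"method":"tools/call","params":{"name":"hello","arguments":{"name":"tunnel"}}}' \
        http://hello-mcp:9000/mcp
    }
    ```

    Any JSON-RPC response from `call_hello_locally` suggests the server is up, so check the proxy and cloudflared logs next. A connection error points at the `hello-mcp` container instead.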
  </Step>
</Steps>

## Next steps

The tunnel now works end to end. To use your own MCP server, add it to `docker-compose.yaml` and start it with `docker compose up -d` (or run it on the same Docker network). Then add a route for it in `config/mcp-proxy.yaml` and restart the proxy (`docker compose restart mcp-proxy`).
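
On macOS or Linux, those steps might look like this sketch. The `add_route` helper is hypothetical, and it assumes `routes:` is still the last key in `config/mcp-proxy.yaml` and that the file ends with a newline.

```bash
# Hypothetical helper: add a subdomain route and reload the stack.
add_route() {
  local subdomain="$1" upstream="$2"

  # Assumption: "routes:" is the last key, so an indented line extends that map.
  printf '  %s: %s\n' "$subdomain" "$upstream" >> config/mcp-proxy.yaml || return 1

  # Start any newly added service, then restart the proxy so it rereads its config.
  docker compose up -d && docker compose restart mcp-proxy
}
```

For a hypothetical `wiki-mcp` service listening on port 8000, run `add_route wiki http://wiki-mcp:8000`, then use `wiki` as the **Subdomain** in the Console.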

For production deployments:

<CardGroup cols={2}>
  <Card title="Deploy with Docker Compose" icon="cube" href="https://platform.claude.com/docs/en/agents-and-tools/mcp-tunnels/deploy-compose">
    Hardened single-host deployment, with or without programmatic access.
  </Card>

  <Card title="Deploy with Helm" icon="stack" href="https://platform.claude.com/docs/en/agents-and-tools/mcp-tunnels/deploy-helm">
    Kubernetes deployment with automatic credential management.
  </Card>
</CardGroup>