---
title: Deploy MCP tunnels for Claude Platform with Docker Compose
url: https://platform.claude.com/docs/en/agents-and-tools/mcp-tunnels/deploy-compose
description: Install the MCP tunnel stack on a VM using Docker Compose.
---

<Note>
  MCP tunnels on Claude Platform are in research preview. [Request access](https://claude.com/form/mcp-tunnels) to try them. For Claude Enterprise, see [MCP tunnels in Claude Enterprise](https://platform.claude.com/docs/en/agents-and-tools/mcp-tunnels/claude-enterprise/overview).
</Note>

This guide deploys the [tunnel stack](https://platform.claude.com/docs/en/agents-and-tools/mcp-tunnels/concepts#components) as hardened containers on a single host. The same configuration can be replicated across multiple hosts for availability.

## Before you start

You need:

* **A tunnel.** With programmatic access, the [setup component](https://platform.claude.com/docs/en/agents-and-tools/mcp-tunnels/concepts#components) creates one for you when you don’t supply a tunnel ID. To attach to an existing tunnel instead, [create it in the Claude Console](https://platform.claude.com/docs/en/agents-and-tools/mcp-tunnels/console#create-a-tunnel) and record the tunnel ID (`tnl_...`). Manual provisioning always starts from a Console-created tunnel.

* **A way for the host to authenticate to the Tunnels API.**

  * **Programmatic access (recommended).** Turn on **Set up programmatic access** when creating the tunnel so the setup component can authenticate through Workload Identity Federation. If the setup component will create the tunnel for you, create the federation rule directly on the [Workload identity](https://platform.claude.com/keys/workload-identity) page in the Claude Console instead. Either way, record the federation rule ID (`fdrl_...`) and your organization ID.
  * **Manual.** Skip programmatic access. You’ll [get the tunnel token from the Console](https://platform.claude.com/docs/en/agents-and-tools/mcp-tunnels/console#get-the-connection-details), generate a CA and server certificate yourself, and [register the CA in the Console](https://platform.claude.com/docs/en/agents-and-tools/mcp-tunnels/console#add-a-ca-certificate).

* **A host with Docker and Docker Compose** installed. The manual flow also requires `openssl` (1.1.1 or later).

* **Outbound network connectivity** from the host to `api.anthropic.com` (443 TCP) and the [tunnel edge](https://platform.claude.com/docs/en/agents-and-tools/mcp-tunnels/concepts#components) (7844 TCP and UDP). See the full [network requirements](https://platform.claude.com/docs/en/agents-and-tools/mcp-tunnels/claude-platform/overview#network-requirements).

* **One or more MCP servers** running and reachable from the host on the addresses you’ll configure under `routes`. If you don’t have one yet, [use the sample server](https://platform.claude.com/docs/en/agents-and-tools/mcp-tunnels/deploy-compose#optional-use-a-sample-mcp-server).
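
The host and network requirements above can be spot-checked with a minimal sketch like the following. It assumes a Linux host with Bash and GNU coreutils, and the helper names (`version_at_least`, `tcp_open`, `preflight`) are hypothetical.

```bash
# Hypothetical helpers; not part of the tunnel stack.

# Succeeds when version $1 is greater than or equal to version $2.
version_at_least() {
  [ "$(printf '%s\n%s\n' "$2" "$1" | sort -V | head -n 1)" = "$2" ]
}

# Succeeds when a TCP connection to host $1, port $2 opens within 5 seconds.
tcp_open() {
  timeout 5 bash -c ': < "/dev/tcp/$1/$2"' _ "$1" "$2" 2>/dev/null
}

preflight() {
  rc=0
  docker compose version >/dev/null 2>&1 \
    || { echo "Docker Compose not found" >&2; rc=1; }
  ssl=$(openssl version 2>/dev/null | awk '{ print $2 }')
  version_at_least "${ssl:-0}" 1.1.1 \
    || { echo "openssl 1.1.1 or later not found (manual flow only)" >&2; rc=1; }
  tcp_open api.anthropic.com 443 \
    || { echo "cannot reach api.anthropic.com:443" >&2; rc=1; }
  return "$rc"
}
```

Run `preflight`; it prints one line per failed check. It doesn't probe the tunnel edge on 7844 TCP and UDP, so review that firewall rule separately.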

## Optional: Use a sample MCP server

If you don’t have an MCP server available for testing, use this minimal one:

```bash
mkdir -p mcp-tunnel
cat > mcp-tunnel/hello_server.py <<'EOF'
from mcp.server import MCPServer

mcp = MCPServer("hello-server")


@mcp.tool()
def hello(name: str = "world") -> str:
    """Say hello to someone."""
    return f"Hello, {name}!"


if __name__ == "__main__":
    mcp.run(transport="streamable-http", host="0.0.0.0", port=9000, stateless_http=True)
EOF
```

The Install steps that follow `cd` into `mcp-tunnel/`, show where to add the matching Compose service, and include an `echo` route that points to it.
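
To try the sample server before any tunnel is involved, you can send it a JSON-RPC `tools/call` request directly. This sketch assumes the server is running locally on port 9000, serves the `/mcp` path, and accepts a call without a prior `initialize` because it is stateless. The function names are hypothetical.

```bash
# Hypothetical helper: build the JSON-RPC body. $1 is inserted without
# JSON escaping, so pass a plain word.
hello_request() {
  printf '{"jsonrpc":"2.0","id":1,"method":"tools/call","params":{"name":"hello","arguments":{"name":"%s"}}}' "$1"
}

# Hypothetical helper: POST the request. Streamable HTTP clients list both
# content types in Accept. The default URL is an assumption for a local run.
call_hello() {
  curl -fsS "${2:-http://localhost:9000/mcp}" \
    -H 'Content-Type: application/json' \
    -H 'Accept: application/json, text/event-stream' \
    --data "$(hello_request "$1")"
}
```

Start the server with `pip install mcp && python mcp-tunnel/hello_server.py`, then run `call_hello tunnel` in a second shell and look for the greeting in the response.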

## Install

This guide provides one reference approach using Docker Compose. You are responsible for adapting it to meet your organization’s security requirements.

<Tabs>
  <Tab title="With programmatic access">
    This path requires the host to have an OIDC identity provider (such as a cloud VM metadata server or SPIFFE). If it doesn’t, use the **Without programmatic access** tab instead.

    The setup component uses Workload Identity Federation to fetch the tunnel token, generate a CA and server certificate, and register the CA with Anthropic.

    <Steps>
      <Step title="Prepare the deployment directory">
        ```bash
        mkdir -p mcp-tunnel/{config,data}
        cd mcp-tunnel
        sudo chown 65532:65532 data
        ```

        The containers run as the non-root UID `65532` and need write access to `data/`.
      </Step>

      <Step title="Write docker-compose.yaml">
        The compose file pins images by SHA-256 digest, runs every container as non-root with a read-only filesystem, drops all Linux capabilities, and disables privilege escalation.

        ```bash
        cat > docker-compose.yaml <<'EOF'
        services:
          setup:
            image: us-docker.pkg.dev/anthropic-public-registry/images/mcp-proxy@sha256:d243d30642d39857a0579e465cb3b9bf3ae7c1141e83143bb6856777a31467a5
            entrypoint: ["/setup"]
            command:
              - init
              - --api-url=https://api.anthropic.com
              - --output=dir:/data
              - --token-version=1
            environment:
              - TUNNEL_ID
              - ANTHROPIC_FEDERATION_RULE_ID
              - ANTHROPIC_ORGANIZATION_ID
              - ANTHROPIC_WORKSPACE_ID
              - ANTHROPIC_IDENTITY_TOKEN
            volumes:
              - ./data:/data
            user: "65532:65532"
            read_only: true
            security_opt:
              - no-new-privileges:true
            cap_drop:
              - ALL
            profiles: ["setup"]

          cloudflared:
            image: cloudflare/cloudflared@sha256:0e56c13c7058fcef9c4f0e7d83372f82330548dbf8f8b366f3d8b506526d93b2
            command: tunnel --no-autoupdate run --url http://localhost:8080
            environment:
              - TUNNEL_TOKEN
            # Share the proxy's netns so localhost:8080 reaches it.
            network_mode: "service:mcp-proxy"
            restart: unless-stopped
            user: "65532:65532"
            read_only: true
            security_opt:
              - no-new-privileges:true
            cap_drop:
              - ALL
            stop_grace_period: 30s
            logging:
              options:
                max-size: "10m"
                max-file: "3"

          mcp-proxy:
            image: us-docker.pkg.dev/anthropic-public-registry/images/mcp-proxy@sha256:d243d30642d39857a0579e465cb3b9bf3ae7c1141e83143bb6856777a31467a5
            volumes:
              - ./config/mcp-proxy.yaml:/etc/mcp-gateway/config.yaml:ro
              - ./data:/data:ro
            restart: unless-stopped
            user: "65532:65532"
            read_only: true
            security_opt:
              - no-new-privileges:true
            cap_drop:
              - ALL
            stop_grace_period: 30s
            logging:
              options:
                max-size: "10m"
                max-file: "3"
        EOF
        ```

        If you’re using the [sample MCP server](https://platform.claude.com/docs/en/agents-and-tools/mcp-tunnels/deploy-compose#optional-use-a-sample-mcp-server), append it as a service. Unlike the services above, it is neither digest-pinned nor hardened, so use it for testing only:

        ```bash
        cat >> docker-compose.yaml <<'EOF'

          hello-mcp:
            image: python:3.13-slim
            working_dir: /app
            volumes:
              - ./hello_server.py:/app/hello_server.py:ro
            command: sh -c "pip install --quiet mcp && python hello_server.py"
            restart: unless-stopped
        EOF
        ```
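
        As you add services of your own, it can help to confirm that the file still parses and that images stay pinned. One possible check, assuming Docker Compose v2 (the `unpinned_images` name is hypothetical):

        ```bash
        # Hypothetical helper: print every image that is not pinned by digest.
        # --profile setup includes the setup service, which is otherwise skipped.
        unpinned_images() {
          images=$(docker compose --profile setup config --images) || return 1
          printf '%s\n' "$images" | grep -v '@sha256:' || true
        }
        ```

        Run `unpinned_images` from `mcp-tunnel/`. It fails if the file doesn’t parse, and the sample server’s `python:3.13-slim` tag should be the only image it lists.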
      </Step>

      <Step title="Provision the tunnel">
        Set the identifiers. Leave `TUNNEL_ID` unset to have the setup component create a tunnel; set it to attach to an existing tunnel from the [Console](https://platform.claude.com/docs/en/agents-and-tools/mcp-tunnels/console#create-a-tunnel):

        ```bash
        # export TUNNEL_ID=tnl_...   # set to attach to an existing tunnel
        export ANTHROPIC_FEDERATION_RULE_ID=fdrl_...
        export ANTHROPIC_ORGANIZATION_ID=00000000-0000-0000-0000-000000000000
        ```

        If your federation rule is scoped to a workspace other than your organization’s default, also set `ANTHROPIC_WORKSPACE_ID=wrkspc_...`; the setup component uses the default workspace otherwise. An auto-created tunnel is created in that workspace.

        Set `ANTHROPIC_IDENTITY_TOKEN` to an OIDC JWT from this host’s identity provider. Follow the [WIF guide for your provider](https://platform.claude.com/docs/en/manage-claude/workload-identity-federation#identity-providers) to register the issuer, set the rule’s subject, and mint the token; the rule’s audience must match the audience you request when minting.
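
        As one illustration, the sketch below mints a token from the Google Compute Engine metadata server and decodes its claims so you can compare `aud` and `email` with the rule. The function names are hypothetical.

        ```bash
        # Hypothetical helper. Assumes a GCE VM with an attached service account.
        # $1 is the audience configured on your federation rule.
        # format=full makes the token carry the email claim.
        mint_gce_token() {
          curl -fsS -G -H 'Metadata-Flavor: Google' \
            --data-urlencode "audience=$1" \
            --data-urlencode "format=full" \
            http://metadata.google.internal/computeMetadata/v1/instance/service-accounts/default/identity
        }

        # Hypothetical helper: print the JWT payload. Does not verify the signature.
        jwt_claims() {
          # Convert base64url to base64, then restore the padding JWTs omit.
          payload=$(printf '%s' "$1" | cut -d. -f2 | tr '_-' '/+')
          case $(( ${#payload} % 4 )) in
            2) payload="${payload}==" ;;
            3) payload="${payload}=" ;;
          esac
          printf '%s' "$payload" | base64 -d
        }
        ```

        For example, run `export ANTHROPIC_IDENTITY_TOKEN=$(mint_gce_token YOUR_AUDIENCE)` followed by `jwt_claims "$ANTHROPIC_IDENTITY_TOKEN"`.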

        Run the setup component:

        ```bash
        docker compose run --rm setup
        ```

        `setup init` is idempotent over `data/`: re-running it reuses the tunnel ID and CA already stored there and never creates a second tunnel. A new CA is generated and registered only when `data/` is empty or `TUNNEL_ID` has changed; in that case the cap of two active certificates applies, so revoke one in the Console first if both slots are filled.

        If the command fails, see [Setup component authentication failures](https://platform.claude.com/docs/en/agents-and-tools/mcp-tunnels/troubleshooting#setup-component-authentication-failures).
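
        Before moving on, you can confirm that the files later steps read from `data/` exist. This minimal sketch checks only the four file names this guide references; the setup component may write others, and `check_setup_output` is a hypothetical name.

        ```bash
        # Hypothetical helper: report expected files that are missing or empty.
        # -s only stats each file, so read access to the contents isn't needed.
        check_setup_output() {
          dir=${1:-data}
          rc=0
          for f in tunnel-domain tunnel-token tls.crt tls.key; do
            if [ ! -s "$dir/$f" ]; then
              echo "missing or empty: $dir/$f" >&2
              rc=1
            fi
          done
          return "$rc"
        }
        ```

        Run `check_setup_output` from `mcp-tunnel/`; it prints nothing when all four files are present.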

        Retrieve your tunnel domain and export it for later steps:

        ```bash
        export TUNNEL_DOMAIN=$(sudo cat data/tunnel-domain)
        echo "$TUNNEL_DOMAIN"
        ```

        <Note>
          Workload Identity Federation tokens are short-lived (1 hour by default) and expire automatically; there is nothing to revoke after setup completes.
        </Note>
      </Step>

      <Step title="Write the proxy config">
        `tunnel_domain` is **required**: the [proxy](https://platform.claude.com/docs/en/agents-and-tools/mcp-tunnels/concepts#components) uses it to strip the domain suffix from incoming hostnames before looking up the subdomain in `routes`. `routes` is a flat map from subdomain to upstream URL, not a list.

        ```bash
        cat > config/mcp-proxy.yaml <<EOF
        listen_addr: ":8080"
        log_level: info
        shutdown_timeout: 30s
        tunnel_domain: ${TUNNEL_DOMAIN}
        tls:
          cert_file: /data/tls.crt
          key_file: /data/tls.key
        routes:
          echo: http://hello-mcp:9000
        EOF
        ```

        The `echo:` route targets the [sample MCP server](https://platform.claude.com/docs/en/agents-and-tools/mcp-tunnels/deploy-compose#optional-use-a-sample-mcp-server); replace it with (or add) your own routes. See the [proxy configuration](https://platform.claude.com/docs/en/agents-and-tools/mcp-tunnels/reference#proxy-configuration) reference for all available fields.
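
        Because `routes` is a flat map and the last key in this file, a new route is one more indented line. A minimal sketch, assuming you keep `routes` last (the `add_route` name is hypothetical):

        ```bash
        # Hypothetical helper. Assumes `routes:` is the last top-level key.
        # $1 = subdomain, $2 = upstream URL, $3 = config path (optional).
        add_route() {
          printf '  %s: %s\n' "$1" "$2" >> "${3:-config/mcp-proxy.yaml}"
        }
        ```

        For example, `add_route wiki http://10.0.0.12:8000` (a placeholder subdomain and address) maps `wiki.<your-tunnel-domain>` to that upstream. The proxy resolves the upstream from inside its container, so `localhost` refers to the container rather than the host.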
      </Step>

      <Step title="Start the deployment">
        ```bash
        export TUNNEL_TOKEN=$(sudo cat data/tunnel-token)
        docker compose up -d
        ```
      </Step>
    </Steps>
  </Tab>

  <Tab title="Without programmatic access">
    Use this flow if you didn’t turn on **Set up programmatic access**, or for local development and testing. There is no `setup` service.

    <Steps>
      <Step title="Get the tunnel token and domain from the Console">
        On the tunnel detail page, copy the **Domain** (it has the form `abcd1234.tunnel.anthropic.com`). Then click the eye icon next to **Token** to fetch the tunnel token, and click the copy icon to copy it.

        Set both as shell variables for the rest of the guide:

        ```bash
        export TUNNEL_DOMAIN=YOUR_TUNNEL_DOMAIN_HERE
        export TUNNEL_TOKEN='eyJ...'
        ```
      </Step>

      <Step title="Scaffold and generate certificates">
        ```bash
        mkdir -p mcp-tunnel/{data,config}
        cd mcp-tunnel
        ```

        The proxy listens on `:8080` over plain WebSocket; the [inner TLS](https://platform.claude.com/docs/en/agents-and-tools/mcp-tunnels/concepts#components) handshake occurs **inside** that WebSocket stream using these certificates. Anthropic verifies the inner handshake against the CA you register in the Console. The server certificate’s Subject Alternative Name (SAN) must include `*.<tunnel-domain>` as described in the [certificate requirements](https://platform.claude.com/docs/en/agents-and-tools/mcp-tunnels/reference#certificate-requirements).

        ```bash
        # Self-signed CA. Explicit extensions so it satisfies the certificate
        # requirements regardless of distro openssl.cnf defaults.
        openssl req -x509 -newkey rsa:2048 -nodes \
          -keyout data/ca.key -out data/ca.crt \
          -days 3650 -subj "/CN=mcp-tunnel-ca" \
          -addext "basicConstraints=critical,CA:TRUE" \
          -addext "keyUsage=critical,keyCertSign,cRLSign" \
          -addext "subjectKeyIdentifier=hash"

        # Extension file for the server certificate. Using -extfile (instead of
        # -copy_extensions, which is OpenSSL 3.0+ only) keeps this working on
        # OpenSSL 1.1.x.
        cat > data/tls.ext <<EOF
        subjectAltName = DNS:${TUNNEL_DOMAIN},DNS:*.${TUNNEL_DOMAIN}
        authorityKeyIdentifier = keyid,issuer
        extendedKeyUsage = serverAuth
        EOF

        # Server certificate signed by the CA
        openssl req -newkey rsa:2048 -nodes \
          -keyout data/tls.key -out /tmp/server.csr \
          -subj "/CN=${TUNNEL_DOMAIN}"
        openssl x509 -req -in /tmp/server.csr \
          -CA data/ca.crt -CAkey data/ca.key -CAcreateserial \
          -out data/tls.crt -days 90 \
          -extfile data/tls.ext

        # Allow the non-root proxy container (UID 65532) to read the key from
        # the bind mount. Without the world-read bit the container cannot open
        # a host-owned file.
        chmod 644 data/tls.key
        ```
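
        Before registering the CA, you can check locally that the chain, the wildcard SAN, and the key pair line up. This sketch covers only those properties, not the full certificate requirements. The `check_tunnel_cert` name is hypothetical, and `echo` stands in for any routed subdomain.

        ```bash
        # Hypothetical helper. $1 = tunnel domain, $2 = data directory (optional).
        check_tunnel_cert() {
          dir=${2:-data}
          # Chain to the CA, server-auth purpose, and wildcard SAN match.
          openssl verify -CAfile "$dir/ca.crt" -purpose sslserver \
            -verify_hostname "echo.$1" "$dir/tls.crt" || return 1
          # The certificate and private key must share the same public key.
          cert_pub=$(openssl x509 -in "$dir/tls.crt" -noout -pubkey) || return 1
          key_pub=$(openssl pkey -in "$dir/tls.key" -pubout) || return 1
          [ "$cert_pub" = "$key_pub" ]
        }
        ```

        Run `check_tunnel_cert "$TUNNEL_DOMAIN"`. A hostname mismatch often means `TUNNEL_DOMAIN` was unset or wrong when `data/tls.ext` was written.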
      </Step>

      <Step title="Register the CA certificate in the Console">
        On the tunnel detail page, scroll to the **Certificates** section and click **Add certificate**. Upload `data/ca.crt` directly with **Choose file** (the modal window accepts `.pem`, `.crt`, and `.cer`), or paste its contents:

        ```bash
        cat data/ca.crt
        ```

        The **Needs certificate** badge next to the tunnel’s name goes away once a certificate is registered. See [Add a CA certificate](https://platform.claude.com/docs/en/agents-and-tools/mcp-tunnels/console#add-a-ca-certificate).
      </Step>

      <Step title="Write the proxy config">
        `tunnel_domain` is **required**: the proxy uses it to strip the domain suffix from incoming hostnames before looking up the subdomain in `routes`. `routes` is a flat map from subdomain to upstream URL, not a list.

        ```bash
        cat > config/mcp-proxy.yaml <<EOF
        listen_addr: ":8080"
        log_level: info
        tunnel_domain: ${TUNNEL_DOMAIN}
        tls:
          cert_file: /data/tls.crt
          key_file: /data/tls.key
        routes:
          echo: http://hello-mcp:9000
        EOF
        ```

        The `echo:` route targets the [sample MCP server](https://platform.claude.com/docs/en/agents-and-tools/mcp-tunnels/deploy-compose#optional-use-a-sample-mcp-server); replace it with (or add) your own routes. See the [proxy configuration](https://platform.claude.com/docs/en/agents-and-tools/mcp-tunnels/reference#proxy-configuration) reference for all available fields.
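
        The strip-and-look-up behavior described in this step can be approximated in shell to preview which upstream a hostname should reach. This is a sketch of the idea, not the proxy’s implementation; it assumes the simple file layout shown above, and `lookup_route` is a hypothetical name.

        ```bash
        # Hypothetical helper. $1 = incoming hostname, $2 = config path (optional).
        # Assumes unquoted values and one route per line.
        lookup_route() {
          config=${2:-config/mcp-proxy.yaml}
          domain=$(awk '$1 == "tunnel_domain:" { print $2 }' "$config")
          # Strip ".<tunnel_domain>" to leave the subdomain.
          subdomain=${1%."$domain"}
          awk -v key="$subdomain:" '
            /^routes:/ { in_routes = 1; next }
            /^[^ ]/    { in_routes = 0 }
            in_routes && $1 == key { print $2; found = 1 }
            END { exit !found }
          ' "$config"
        }
        ```

        With the config above, `lookup_route "echo.$TUNNEL_DOMAIN"` prints `http://hello-mcp:9000`. If it fails, check whether `tunnel_domain` was written empty.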
      </Step>

      <Step title="Write docker-compose.yaml">
        The `network_mode: "service:mcp-proxy"` setting places [cloudflared](https://platform.claude.com/docs/en/agents-and-tools/mcp-tunnels/concepts#components) in the proxy’s network namespace so that `localhost:8080` inside the cloudflared container reaches the proxy. The `--url http://localhost:8080` flag gives cloudflared its forwarding target; without that flag, cloudflared has no route for incoming requests and returns a 503.

        ```bash
        cat > docker-compose.yaml <<'EOF'
        services:
          cloudflared:
            image: cloudflare/cloudflared@sha256:0e56c13c7058fcef9c4f0e7d83372f82330548dbf8f8b366f3d8b506526d93b2
            # --url is required: no ingress rules are pushed in the manual flow,
            # so without it cloudflared 503s every request.
            command: tunnel --no-autoupdate run --url http://localhost:8080
            environment:
              - TUNNEL_TOKEN
            # Share the proxy's netns so localhost:8080 reaches it.
            network_mode: "service:mcp-proxy"
            restart: unless-stopped
            user: "65532:65532"
            read_only: true
            security_opt:
              - no-new-privileges:true
            cap_drop:
              - ALL
            stop_grace_period: 30s
            logging:
              options:
                max-size: "10m"
                max-file: "3"

          mcp-proxy:
            image: us-docker.pkg.dev/anthropic-public-registry/images/mcp-proxy@sha256:d243d30642d39857a0579e465cb3b9bf3ae7c1141e83143bb6856777a31467a5
            volumes:
              - ./config/mcp-proxy.yaml:/etc/mcp-gateway/config.yaml:ro
              - ./data:/data:ro
            restart: unless-stopped
            user: "65532:65532"
            read_only: true
            security_opt:
              - no-new-privileges:true
            cap_drop:
              - ALL
            stop_grace_period: 30s
            logging:
              options:
                max-size: "10m"
                max-file: "3"
        EOF
        ```

        If you’re using the [sample MCP server](https://platform.claude.com/docs/en/agents-and-tools/mcp-tunnels/deploy-compose#optional-use-a-sample-mcp-server), append it as a service. Unlike the services above, it is neither digest-pinned nor hardened, so use it for testing only:

        ```bash
        cat >> docker-compose.yaml <<'EOF'

          hello-mcp:
            image: python:3.13-slim
            working_dir: /app
            volumes:
              - ./hello_server.py:/app/hello_server.py:ro
            command: sh -c "pip install --quiet mcp && python hello_server.py"
            restart: unless-stopped
        EOF
        ```
      </Step>

      <Step title="Start the deployment">
        ```bash
        docker compose up -d
        ```
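
        To confirm that cloudflared joined the proxy’s network namespace, you can compare container IDs. This sketch assumes Compose records `service:mcp-proxy` as `container:<proxy container ID>` on the running container; the `shares_proxy_netns` name is hypothetical.

        ```bash
        # Hypothetical helper: succeeds when cloudflared is attached to the
        # current mcp-proxy container's network namespace.
        shares_proxy_netns() {
          proxy_id=$(docker compose ps -q mcp-proxy)
          cf_id=$(docker compose ps -q cloudflared)
          [ -n "$proxy_id" ] && [ -n "$cf_id" ] || return 1
          mode=$(docker inspect -f '{{.HostConfig.NetworkMode}}' "$cf_id") || return 1
          [ "$mode" = "container:$proxy_id" ]
        }
        ```

        Run `shares_proxy_netns && echo ok`. The check is most useful after the proxy container has been recreated, because its ID changes.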
      </Step>
    </Steps>
  </Tab>
</Tabs>

The compose file reads `TUNNEL_TOKEN` from the host environment with no default, so you must repeat the export before running `docker compose up` in any fresh shell, including after a reboot.
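
One way to avoid starting cloudflared without a token is a small wrapper that refuses to run when the value is empty. A minimal sketch, with the hypothetical name `tunnel_up`:

```bash
# Hypothetical helper; run it from the mcp-tunnel/ directory.
tunnel_up() {
  # Programmatic flow: prefer the file so a rotated token replaces a stale export.
  if [ -e data/tunnel-token ]; then
    TUNNEL_TOKEN=$(sudo cat data/tunnel-token) || return 1
  fi
  # Manual flow: the token must already be set in this shell.
  if [ -z "${TUNNEL_TOKEN:-}" ]; then
    echo "TUNNEL_TOKEN is not set" >&2
    return 1
  fi
  export TUNNEL_TOKEN
  docker compose up -d "$@"
}
```

Use `tunnel_up` for the whole stack or `tunnel_up cloudflared` for a single service.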

For a multi-VM deployment, copy the `mcp-tunnel/` directory to each host, set `TUNNEL_TOKEN`, and run `docker compose up -d`. In the programmatic flow, `TUNNEL_TOKEN` is `$(sudo cat data/tunnel-token)`; in the manual flow, it’s the value you copied from the Console. The same tunnel token and certificates work across all replicas.
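
File ownership and modes need to survive the copy so UID `65532` can still read `data/`. The sketch below streams a tar archive over SSH. It assumes passwordless `sudo` on the remote host, uses the hypothetical name `replicate_to`, and leaves out the manual flow’s `data/ca.key` on the assumption that replicas only serve certificates and never sign them.

```bash
# Hypothetical helper; run it from the directory that contains mcp-tunnel/.
# $1 = SSH destination. Extracts into the remote user's home directory.
replicate_to() {
  # --numeric-owner keeps UID 65532 even though no such user exists by name.
  # Assumption: the CA private key stays on the host that signs certificates.
  sudo tar --numeric-owner --exclude=mcp-tunnel/data/ca.key -cf - mcp-tunnel \
    | ssh "$1" 'sudo tar --numeric-owner -xpf -'
}
```

For example, `replicate_to admin@vm2.example.com` (a placeholder destination). Each host keeps its own copy of `data/`, so repeat the copy after renewing the certificate.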

## Verify the deployment

Verify end to end by calling an [upstream MCP server](https://platform.claude.com/docs/en/agents-and-tools/mcp-tunnels/concepts#components) from Anthropic’s side: see [Use the tunneled MCP servers](https://platform.claude.com/docs/en/agents-and-tools/mcp-tunnels/claude-platform/overview#use-the-tunneled-mcp-servers). With the [sample MCP server](https://platform.claude.com/docs/en/agents-and-tools/mcp-tunnels/deploy-compose#optional-use-a-sample-mcp-server), the routed URL is `https://echo.<your-tunnel-domain>/mcp`. If verification fails, see [Troubleshooting](https://platform.claude.com/docs/en/agents-and-tools/mcp-tunnels/troubleshooting).
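
A quick local check can rule out a crashed container first. This sketch assumes Docker Compose v2 and uses the hypothetical name `check_stack`. It shows only that the containers are running and doesn’t replace the end-to-end call.

```bash
# Hypothetical helper; run it from the mcp-tunnel/ directory.
check_stack() {
  running=$(docker compose ps --status running --services) || return 1
  rc=0
  for svc in mcp-proxy cloudflared; do
    if printf '%s\n' "$running" | grep -qx "$svc"; then
      echo "$svc: running"
    else
      # Show recent logs for the service that isn't up.
      echo "$svc: not running" >&2
      docker compose logs --tail 20 "$svc" >&2
      rc=1
    fi
  done
  return "$rc"
}
```

With `restart: unless-stopped`, a crash-looping container can appear as running between restarts, so run `check_stack` more than once if the result looks inconsistent.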

## Upgrades

Run the commands in this section from inside the `mcp-tunnel/` deployment directory.

### Rotate the tunnel token

With programmatic access, increment `--token-version` in the `setup` service command, set the Workload Identity Federation identifiers, mint a fresh OIDC JWT, and re-run the setup component:

```bash
# Edit docker-compose.yaml: increment the integer in the setup service's
# --token-version argument (for example, --token-version=1 to
# --token-version=2). The setup binary refuses to rotate when the value
# hasn't changed.

# export TUNNEL_ID=tnl_...   # set only if you set it during install
export ANTHROPIC_FEDERATION_RULE_ID=fdrl_...
export ANTHROPIC_ORGANIZATION_ID=00000000-0000-0000-0000-000000000000
# export ANTHROPIC_WORKSPACE_ID=wrkspc_...   # if your rule is workspace-scoped
# Re-mint ANTHROPIC_IDENTITY_TOKEN as described in the WIF provider guide for
# your environment (it will have expired since install).
export ANTHROPIC_IDENTITY_TOKEN=...

docker compose run --rm setup

export TUNNEL_TOKEN=$(sudo cat data/tunnel-token)
docker compose up -d cloudflared
```

The `--token-version` argument is edited in `docker-compose.yaml` rather than passed on the command line so the new value persists for future runs of the setup component. The setup component authenticates with Workload Identity Federation; there is no API token to revoke.
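
If you script rotation, the edit itself can be automated. A minimal sketch, assuming GNU `sed` and that `--token-version=` appears exactly once in the file (`bump_token_version` is a hypothetical name):

```bash
# Hypothetical helper: increment --token-version in place and print the new value.
# Assumes the argument appears exactly once in the file.
bump_token_version() {
  file=${1:-docker-compose.yaml}
  current=$(sed -n 's/.*--token-version=\([0-9][0-9]*\).*/\1/p' "$file")
  if [ -z "$current" ]; then
    echo "no --token-version argument in $file" >&2
    return 1
  fi
  next=$((current + 1))
  sed -i "s/--token-version=$current/--token-version=$next/" "$file" || return 1
  echo "$next"
}
```

Run `bump_token_version` once per rotation, before `docker compose run --rm setup`.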

Without programmatic access, click **Rotate token** on the tunnel detail page in the Console. Then, on each host, update the `TUNNEL_TOKEN` environment variable and recreate cloudflared with `docker compose up -d cloudflared`. A plain `docker compose restart` doesn’t pick up the new value.

<Warning>
  Clicking **Rotate token** invalidates the current token immediately. Until a host is running cloudflared with the new `TUNNEL_TOKEN`, it cannot reconnect if its cloudflared restarts (for example, after a crash or host reboot). Update each host promptly after rotating.
</Warning>
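
To keep that window short across several hosts, you can push the new token in a loop. This sketch assumes SSH access, a POSIX login shell, and `mcp-tunnel/` in each remote user’s home directory; `push_token` is a hypothetical name.

```bash
# Hypothetical helper. Arguments are SSH destinations; TUNNEL_TOKEN must hold
# the new token. The token travels on stdin so it stays out of process lists.
push_token() {
  [ -n "${TUNNEL_TOKEN:-}" ] || { echo "TUNNEL_TOKEN is not set" >&2; return 1; }
  rc=0
  for host in "$@"; do
    # Assumption: the deployment lives in ~/mcp-tunnel on every host.
    printf '%s\n' "$TUNNEL_TOKEN" | ssh "$host" \
      'read -r TUNNEL_TOKEN && export TUNNEL_TOKEN && cd mcp-tunnel && docker compose up -d cloudflared' \
      || { echo "failed: $host" >&2; rc=1; }
  done
  return "$rc"
}
```

The loop continues past a failed host so one unreachable VM doesn’t delay the rest; retry any host it reports.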

### Certificate renewal

You’re responsible for monitoring expiry and renewing the server certificate before it expires.
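
For monitoring, `openssl x509 -checkend` exits non-zero when a certificate expires within a given number of seconds. A minimal sketch with the hypothetical name `cert_valid_for`, assuming the current user can read the certificate:

```bash
# Hypothetical helper: succeeds when the certificate is still valid $1 days
# from now. $2 = certificate path (optional).
cert_valid_for() {
  openssl x509 -in "${2:-data/tls.crt}" -noout -checkend "$(( $1 * 86400 ))" >/dev/null
}
```

For example, `cert_valid_for 30 || echo "renew data/tls.crt"`. An unreadable or missing file also fails the check, which errs on the side of alerting.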

With programmatic access:

```bash
docker compose run --rm setup renew-cert --output=dir:/data
```

The CLI arguments replace the `setup` service’s `command` (the `init` arguments) but keep its `entrypoint`, so this runs `/setup renew-cert --output=dir:/data`.

<Tip>
  Pass `--renew-before=720h` to make the command a no-op when more than 30 days of validity remain. This makes it safe to run on a fixed schedule.
</Tip>
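
One way to schedule it is a daily cron entry. This sketch assumes the crontab’s owner can run Docker. `renew-cert` makes no API calls, so it needs no Workload Identity Federation variables. The 03:00 schedule and the `renewal_cron_line` name are illustrative.

```bash
# Hypothetical helper: print a crontab line for the deployment directory in $1.
# Assumes the path has no spaces or % characters.
# -T disables pseudo-TTY allocation, since cron jobs have no terminal.
renewal_cron_line() {
  printf '0 3 * * * cd %s && docker compose run --rm -T setup renew-cert --output=dir:/data --renew-before=720h\n' "$1"
}
```

Install it with `{ crontab -l 2>/dev/null; renewal_cron_line "$PWD"; } | crontab -`.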

Without programmatic access, sign a new server certificate with your existing CA (the CA registered in the Console doesn’t change) and replace `data/tls.crt`. Set `TUNNEL_DOMAIN` first if you’re running this from a fresh shell.

```bash
export TUNNEL_DOMAIN=YOUR_TUNNEL_DOMAIN_HERE
openssl req -new -key data/tls.key -out /tmp/server.csr \
  -subj "/CN=${TUNNEL_DOMAIN}"
openssl x509 -req -in /tmp/server.csr \
  -CA data/ca.crt -CAkey data/ca.key -CAcreateserial \
  -out data/tls.crt -days 90 \
  -extfile data/tls.ext
```

In either flow, the proxy polls the file at `tls.cert_file` and reloads it automatically, so no restart is required.

## Next steps

<CardGroup cols={2}>
  <Card title="Use the tunneled MCP servers" icon="link" href="https://platform.claude.com/docs/en/agents-and-tools/mcp-tunnels/claude-platform/overview#use-the-tunneled-mcp-servers">
    Attach an upstream MCP server to a Managed Agent or the Messages API.
  </Card>

  <Card title="Security" icon="lock" href="https://platform.claude.com/docs/en/agents-and-tools/mcp-tunnels/security">
    Hardening guidance, credential rotation, and breach response.
  </Card>

  <Card title="Troubleshooting" icon="wrench" href="https://platform.claude.com/docs/en/agents-and-tools/mcp-tunnels/troubleshooting">
    Diagnose connectivity, TLS, and routing issues.
  </Card>
</CardGroup>