---
title: Deploy MCP tunnels for Claude Platform with Helm
url: https://platform.claude.com/docs/en/agents-and-tools/mcp-tunnels/deploy-helm
description: Install the tunnel stack on a Kubernetes cluster using the Anthropic Helm chart.
---

<Note>
  MCP tunnels on Claude Platform are in research preview. [Request access](https://claude.com/form/mcp-tunnels) to try them. For Claude Enterprise, see [MCP tunnels in Claude Enterprise](https://platform.claude.com/docs/en/agents-and-tools/mcp-tunnels/claude-enterprise/overview).
</Note>

The Anthropic Helm chart installs the [tunnel stack](https://platform.claude.com/docs/en/agents-and-tools/mcp-tunnels/concepts#components) as a single Deployment and attaches it to your tunnel. That tunnel is either one the chart’s setup hook creates for you or an existing one you created in the [Claude Console](https://platform.claude.com/docs/en/agents-and-tools/mcp-tunnels/console#create-a-tunnel).

## Before you start

You need:

* **A tunnel.** With programmatic access, the chart’s setup hook creates one for you when you don’t supply a tunnel ID. To attach to an existing tunnel instead, [create it in the Console](https://platform.claude.com/docs/en/agents-and-tools/mcp-tunnels/console#create-a-tunnel) and record the tunnel ID (`tnl_...`). Manual provisioning always starts from a Console-created tunnel and also requires its tunnel token and tunnel domain.

* **A way for the chart to authenticate to the Tunnels API.**

  * **[Programmatic access](https://platform.claude.com/docs/en/agents-and-tools/mcp-tunnels/concepts#credential-provisioning) (recommended).** The [setup component](https://platform.claude.com/docs/en/agents-and-tools/mcp-tunnels/concepts#components) authenticates through Workload Identity Federation, fetches the tunnel token, generates a CA, registers it with Anthropic, and stores everything in a Secret. You need a federation rule scoped to `workspace:manage_tunnels`.
  * **[Manual](https://platform.claude.com/docs/en/agents-and-tools/mcp-tunnels/concepts#credential-provisioning).** Skip programmatic access. You’ll [get the tunnel token from the Console](https://platform.claude.com/docs/en/agents-and-tools/mcp-tunnels/console#get-the-connection-details), generate a CA and server certificate yourself, [register the CA in the Console](https://platform.claude.com/docs/en/agents-and-tools/mcp-tunnels/console#add-a-ca-certificate), and supply the credentials to the cluster as Secrets.

* **A Kubernetes cluster** you can deploy to with `helm` and `kubectl`. The **Without programmatic access** tab also uses `openssl` (1.1.1 or later).

* **Outbound network connectivity** from the cluster to `api.anthropic.com` (443 TCP) and the [tunnel edge](https://platform.claude.com/docs/en/agents-and-tools/mcp-tunnels/concepts#components) (7844 TCP and UDP). See the full [network requirements](https://platform.claude.com/docs/en/agents-and-tools/mcp-tunnels/claude-platform/overview#network-requirements).

* **One or more MCP servers** running and reachable from the cluster on the addresses you’ll configure under `gateway.config.routes`. If you don’t have one yet, [use the sample server](https://platform.claude.com/docs/en/agents-and-tools/mcp-tunnels/deploy-helm#optional-use-a-sample-mcp-server).
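
Some of these prerequisites can be checked up front. The following is a minimal sketch, assuming a `sort` that supports `-V` and a cluster that can pull the public `curlimages/curl` image. The function names and the `egress-check` pod name are hypothetical. It does not test the tunnel edge on port 7844.

```bash
# Hypothetical helper: succeeds when version $1 is at least version $2.
version_ge() {
  [ "$(printf '%s\n%s\n' "$2" "$1" | sort -V | head -n1)" = "$2" ]
}

# Hypothetical helper: checks local tools, then HTTPS egress from the cluster.
preflight() {
  for tool in helm kubectl openssl; do
    command -v "$tool" >/dev/null || { echo "missing: $tool" >&2; return 1; }
  done

  # "openssl version" prints the version number as its second field.
  openssl_version=$(openssl version | awk '{print $2}')
  version_ge "$openssl_version" 1.1.1 || {
    echo "openssl $openssl_version is older than 1.1.1" >&2
    return 1
  }

  # Assumption: curlimages/curl is pullable. Any HTTP response counts as
  # success, because only reachability on 443 TCP is being tested.
  kubectl run egress-check --rm -i --restart=Never \
    --image=curlimages/curl --command -- \
    curl -sS -o /dev/null --max-time 10 https://api.anthropic.com
}

# Usage: preflight && echo "prerequisites look fine"
```

If you use programmatic access, you can drop `openssl` and its version check.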

## Optional: Use a sample MCP server

If you don’t have an MCP server available for testing, use this minimal one:

```bash
kubectl create namespace mcp-tunnel --dry-run=client -o yaml | kubectl apply -f -
kubectl -n mcp-tunnel apply -f - <<'EOF'
apiVersion: v1
kind: ConfigMap
metadata:
  name: hello-mcp-src
data:
  hello_server.py: |
    from mcp.server import MCPServer

    mcp = MCPServer("hello-server")


    @mcp.tool()
    def hello(name: str = "world") -> str:
        """Say hello to someone."""
        return f"Hello, {name}!"


    if __name__ == "__main__":
        mcp.run(transport="streamable-http", host="0.0.0.0", port=9000, stateless_http=True)
---
apiVersion: apps/v1
kind: Deployment
metadata:
  name: hello-mcp
spec:
  replicas: 1
  selector:
    matchLabels: { app: hello-mcp }
  template:
    metadata:
      labels: { app: hello-mcp }
    spec:
      containers:
        - name: hello-mcp
          image: python:3.13-slim
          command: ["sh", "-c", "pip install --quiet mcp && python /app/hello_server.py"]
          volumeMounts:
            - { name: src, mountPath: /app }
          ports:
            - { containerPort: 9000 }
      volumes:
        - name: src
          configMap: { name: hello-mcp-src }
---
apiVersion: v1
kind: Service
metadata:
  name: hello-mcp
spec:
  selector: { app: hello-mcp }
  ports:
    - { port: 9000, targetPort: 9000 }
EOF
```
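
To confirm the sample server answers at the same address the route will use, you could send it an MCP `initialize` request from inside the namespace. This sketch assumes the `curlimages/curl` image is pullable and that the server accepts protocol version `2025-06-18`; the function, pod, and client names are hypothetical.

```bash
# Hypothetical helper: probes the sample server through its Service.
probe_sample_server() {
  kubectl -n mcp-tunnel rollout status deploy/hello-mcp --timeout=120s || return 1

  # Assumption: the server supports this protocol version.
  body='{"jsonrpc":"2.0","id":1,"method":"initialize","params":{"protocolVersion":"2025-06-18","capabilities":{},"clientInfo":{"name":"probe","version":"0.1"}}}'

  # The Deployment has no readiness probe, so the rollout can finish while
  # pip is still installing. Retry refused connections to cover that gap.
  kubectl -n mcp-tunnel run mcp-probe --rm -i --restart=Never \
    --image=curlimages/curl --command -- \
    curl -fsS --retry 10 --retry-delay 3 --retry-connrefused \
    -H 'Content-Type: application/json' \
    -H 'Accept: application/json, text/event-stream' \
    -d "$body" http://hello-mcp:9000/mcp
}

# Usage: probe_sample_server
```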

The Install steps that follow note where to add the corresponding route.

## Install

<Tabs>
  <Tab title="With programmatic access">
    The setup component exchanges the cluster’s projected ServiceAccount token through your federation rule, fetches the tunnel token, generates a CA and server certificate, and registers the CA with Anthropic. A daily CronJob renews the server certificate as needed, so you don’t handle any secrets by hand.

    <Steps>
      <Step title="Set up Workload Identity Federation for the cluster">
        Follow [Use WIF with Kubernetes](https://platform.claude.com/docs/en/manage-claude/wif-providers/kubernetes) to register your cluster’s OIDC issuer and create a federation rule. The setup component runs under its own ServiceAccount in the release namespace, and the ServiceAccount name follows Helm’s `fullname` convention. For any release name other than `mcp-tunnel`, run `helm template <release> ... | grep -A2 'kind: ServiceAccount'` to confirm the name before creating the rule. The rest of this guide assumes release name `mcp-tunnel` in namespace `mcp-tunnel`, where the ServiceAccount is `mcp-tunnel-setup`.

        | Field | Value |
        | ----- | ----- |
        | Subject | `system:serviceaccount:mcp-tunnel:mcp-tunnel-setup` |
        | Audience | `api.anthropic.com` (the chart’s default; no scheme) |
        | Scope | `workspace:manage_tunnels` |
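
        For a different release name or namespace, the Subject value can be derived from the rendered chart. This sketch prints a subject for each ServiceAccount in the rendered manifests; use the one for the setup component (`mcp-tunnel-setup` for release name `mcp-tunnel`). The `setup_subject` function, `my-release`, and `my-ns` are hypothetical.

        ```bash
        # Hypothetical helper: reads rendered manifests on stdin and prints a
        # federation-rule subject for each ServiceAccount in namespace $1.
        setup_subject() {
          awk -v ns="$1" '
            /^---/ { sa = 0 }
            /^kind: ServiceAccount$/ { sa = 1 }
            sa && /^ +name:/ {
              gsub(/"/, "", $2)
              print "system:serviceaccount:" ns ":" $2
              sa = 0
            }'
        }

        # Usage (my-release and my-ns are placeholders):
        #   helm template my-release \
        #     oci://us-docker.pkg.dev/anthropic-public-registry/charts/mcp-tunnel \
        #     --version 2.1.0 -n my-ns -f values.yaml | setup_subject my-ns
        ```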

        <Note>
          The chart’s default audience is `api.anthropic.com` with no scheme, but the Console’s federation-rule form suggests `https://api.anthropic.com`. The two must match byte-for-byte or authentication fails. Either set the rule’s audience to `api.anthropic.com`, or set `api.wif.audience` in `values.yaml` to `https://api.anthropic.com`.
        </Note>

        If the tunnel is in a workspace other than the organization’s default, also [add the rule’s service account to that workspace](https://platform.claude.com/docs/en/manage-claude/workspaces#role-inheritance) (the Tunnels API authorizes against the service account’s workspace memberships).

        Note the rule’s ID (`fdrl_...`); you’ll set it as `api.wif.federationRuleId`.

        <Note>
          The daily certificate-renewal CronJob uses a separate ServiceAccount (also derived from the Helm `fullname`) but does not call the Tunnels API; it renews the certificate locally and only needs Kubernetes RBAC, which the chart grants. The federation rule does not need to cover it.
        </Note>
      </Step>

      <Step title="Fetch the default values">
        ```bash
        helm show values \
          oci://us-docker.pkg.dev/anthropic-public-registry/charts/mcp-tunnel \
          --version 2.1.0 > values.yaml
        ```
      </Step>

      <Step title="Configure tunnel attachment and routes">
        Edit `values.yaml` and set the `api.wif.*` keys with the federation rule ID and organization ID, plus a `routes` entry for each [upstream MCP server](https://platform.claude.com/docs/en/agents-and-tools/mcp-tunnels/concepts#components):

        ```yaml values.yaml
        api:
          wif:
            federationRuleId: "fdrl_..."
            organizationId: "00000000-0000-0000-0000-000000000000"
            # Set when the tunnel is in a non-default workspace and the
            # rule's service account is a member of that workspace.
            # workspaceId: "wrkspc_..."

        tunnel:
          # Leave empty to have the setup hook create a tunnel during install.
          # Set to attach to an existing tunnel from the Console.
          id: ""
          # Increment to rotate the tunnel token on the next upgrade.
          # See the "Rotate the tunnel token" section.
          tokenVersion: "1"

        gateway:
          config:
            routes:
              docs: http://docs-mcp.internal:8080
              search: http://search-mcp.internal:8080
        ```

        With these routes, Claude reaches the servers at `docs.<your-tunnel-domain>` and `search.<your-tunnel-domain>`. Some managed Kubernetes distributions allocate the Service CIDR outside the standard private ranges. If your routes target in-cluster Services, add `gateway.config.upstream.allowed_ips` to `values.yaml` as described in [Upstream IP validation](https://platform.claude.com/docs/en/agents-and-tools/mcp-tunnels/troubleshooting#upstream-ip-validation).
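
        One way to tell whether this applies to your cluster is to look at a Service’s cluster IP. This sketch assumes “standard private ranges” means the RFC 1918 IPv4 blocks; both function names are hypothetical.

        ```bash
        # Hypothetical helper: succeeds for 10/8, 172.16/12, and 192.168/16.
        is_rfc1918() {
          case "$1" in
            10.*|192.168.*|172.1[6-9].*|172.2[0-9].*|172.3[01].*) return 0 ;;
            *) return 1 ;;
          esac
        }

        # Hypothetical helper: reports on Service $2 in namespace $1.
        check_service_ip() {
          ip=$(kubectl -n "$1" get service "$2" -o jsonpath='{.spec.clusterIP}')
          if is_rfc1918 "$ip"; then
            echo "$2 ($ip): inside RFC 1918"
          else
            echo "$2 ($ip): outside RFC 1918, likely needs upstream.allowed_ips"
          fi
        }

        # Usage: check_service_ip mcp-tunnel hello-mcp
        ```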

        <Note>
          If you’re using the [sample MCP server](https://platform.claude.com/docs/en/agents-and-tools/mcp-tunnels/deploy-helm#optional-use-a-sample-mcp-server), set `routes` to `echo: http://hello-mcp:9000` instead.
        </Note>
      </Step>

      <Step title="Review the rendered manifests">
        Render the chart and review the output according to your organization’s vetting practices:

        ```bash
        helm template mcp-tunnel \
          oci://us-docker.pkg.dev/anthropic-public-registry/charts/mcp-tunnel \
          --version 2.1.0 \
          -n mcp-tunnel \
          -f values.yaml > rendered.yaml
        ```
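
        A short summary of `rendered.yaml` can be a starting point for that review. This sketch lists resource kinds, container images, and token audiences. It assumes the audience renders as a plain `audience:` field on the projected ServiceAccount token volume; `summarize_manifests` is a hypothetical name.

        ```bash
        # Hypothetical helper: summarizes the rendered manifests in file $1.
        summarize_manifests() {
          echo "kinds:"
          awk '/^kind:/ { print $2 }' "$1" | sort | uniq -c

          echo "images:"
          # Matches both "image: x" and "- image: x".
          awk '$1 == "image:" || $2 == "image:" { gsub(/"/, ""); print $NF }' "$1" | sort -u

          echo "audiences:"
          # Assumption: the projected token volume renders an "audience:" field.
          awk '$1 == "audience:" { gsub(/"/, ""); print $2 }' "$1" | sort -u
        }

        # Usage: summarize_manifests rendered.yaml
        ```

        The audience printed here should match the federation rule’s audience exactly.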
      </Step>

      <Step title="Install">
        ```bash
        helm install mcp-tunnel \
          oci://us-docker.pkg.dev/anthropic-public-registry/charts/mcp-tunnel \
          --version 2.1.0 \
          --namespace mcp-tunnel --create-namespace \
          -f values.yaml
        ```

        The setup component runs as a Helm pre-install hook Job, so `helm install` blocks until it completes. On success Helm deletes the Job automatically. If `helm install` fails with a hook error, see [Setup component authentication failures](https://platform.claude.com/docs/en/agents-and-tools/mcp-tunnels/troubleshooting#setup-component-authentication-failures).

        When `tunnel.id` is empty, the setup component creates the tunnel in the workspace your federation rule targets (the organization’s default workspace unless you set `api.wif.workspaceId`) and stores its ID and domain in the `mcp-tunnel` Secret. You need the domain for [verification](https://platform.claude.com/docs/en/agents-and-tools/mcp-tunnels/deploy-helm#verify-the-deployment). To find it in the Console, open the [MCP tunnels](https://platform.claude.com/workspaces/default/resources/mcp-tunnels) page (`platform.claude.com/workspaces/default/resources/mcp-tunnels`), select the workspace that holds the tunnel in the sidebar’s workspace picker, and open the tunnel’s detail page. You can also read the domain from the Secret:

        ```bash
        kubectl -n mcp-tunnel get secret mcp-tunnel \
          -o jsonpath='{.data.tunnel-domain}' | base64 -d
        ```

        Re-running the setup component (during [upgrades](https://platform.claude.com/docs/en/agents-and-tools/mcp-tunnels/deploy-helm#upgrades) or [token rotation](https://platform.claude.com/docs/en/agents-and-tools/mcp-tunnels/deploy-helm#rotate-the-tunnel-token)) reuses the tunnel ID stored in this Secret; it never creates a second tunnel.

        <Warning>
          The `api.wif.*` values are identifiers, not secrets, so storing them in Helm release-history Secrets is not a risk. The sensitive data at rest is the `mcp-tunnel` Secret the setup component creates, which holds the tunnel token and TLS private keys. Apply your organization’s standard practices for protecting Kubernetes Secrets to this namespace.
        </Warning>
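
        As one quick check on that Secret, you could ask the API server which ServiceAccounts in the namespace may read it. This sketch assumes your own user is allowed to impersonate ServiceAccounts; `who_can_read_secret` is a hypothetical name.

        ```bash
        # Hypothetical helper: prints each ServiceAccount in the namespace and
        # whether RBAC lets it "get" the mcp-tunnel Secret.
        who_can_read_secret() {
          names=$(kubectl -n mcp-tunnel get serviceaccounts \
            -o jsonpath='{.items[*].metadata.name}')
          for sa in $names; do
            # can-i exits non-zero on "no", so keep the loop going.
            # Assumption: the caller has impersonation rights for --as.
            answer=$(kubectl -n mcp-tunnel auth can-i get secret/mcp-tunnel \
              --as="system:serviceaccount:mcp-tunnel:${sa}") || true
            printf '%s %s\n' "$sa" "$answer"
          done
        }

        # Usage: who_can_read_secret
        ```

        This covers only the `get` verb. Subjects with `list` or `watch` on Secrets, or with permission to create pods that mount the Secret, can also reach its contents.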
      </Step>
    </Steps>
  </Tab>

  <Tab title="Without programmatic access">
    In this mode (`setup.enabled: false`), the chart makes no API calls: the setup component does not run, and there is no certificate-renewal CronJob. Use this path if you’d rather not set up Workload Identity Federation.

    <Steps>
      <Step title="Get the tunnel token and domain">
        [Create the tunnel](https://platform.claude.com/docs/en/agents-and-tools/mcp-tunnels/console#create-a-tunnel) and [get the tunnel token from the Console](https://platform.claude.com/docs/en/agents-and-tools/mcp-tunnels/console#get-the-connection-details).

        <Note>
          Record the tunnel domain from the detail page. You’ll set it as `gateway.config.tunnel_domain`.
        </Note>
      </Step>

      <Step title="Generate a CA and server certificate">
        The proxy listens on plain WebSocket, with [inner TLS](https://platform.claude.com/docs/en/agents-and-tools/mcp-tunnels/concepts#components) carried inside that stream using the certificate you generate here. The server certificate’s SAN must include `*.<tunnel-domain>` as described in the [certificate requirements](https://platform.claude.com/docs/en/agents-and-tools/mcp-tunnels/reference#certificate-requirements).

        ```bash
        export TUNNEL_DOMAIN=YOUR_TUNNEL_DOMAIN_HERE
        mkdir -p mcp-tunnel/data
        cd mcp-tunnel

        # Self-signed CA. Explicit extensions so it satisfies the certificate
        # requirements regardless of distro openssl.cnf defaults.
        openssl req -x509 -newkey rsa:2048 -nodes \
          -keyout data/ca.key -out data/ca.crt \
          -days 3650 -subj "/CN=mcp-tunnel-ca" \
          -addext "basicConstraints=critical,CA:TRUE" \
          -addext "keyUsage=critical,keyCertSign,cRLSign" \
          -addext "subjectKeyIdentifier=hash"

        # Extension file for the server certificate. Using -extfile (instead of
        # -copy_extensions, which is OpenSSL 3.0+ only) keeps this working on
        # OpenSSL 1.1.x.
        cat > data/tls.ext <<EOF
        subjectAltName = DNS:${TUNNEL_DOMAIN},DNS:*.${TUNNEL_DOMAIN}
        authorityKeyIdentifier = keyid,issuer
        extendedKeyUsage = serverAuth
        EOF

        # Server certificate signed by the CA
        openssl req -newkey rsa:2048 -nodes \
          -keyout data/tls.key -out /tmp/server.csr \
          -subj "/CN=${TUNNEL_DOMAIN}"
        openssl x509 -req -in /tmp/server.csr \
          -CA data/ca.crt -CAkey data/ca.key -CAcreateserial \
          -out data/tls.crt -days 90 \
          -extfile data/tls.ext
        ```
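
        Before registering anything, you can sanity-check the generated files. This minimal sketch (the `check_server_cert` name is hypothetical) tests three properties: the chain, the wildcard SAN, and the key pair. It is not a full check of the certificate requirements.

        ```bash
        # Hypothetical helper: $1 is the data directory, $2 the tunnel domain.
        check_server_cert() {
          # The server certificate must chain to the CA.
          openssl verify -CAfile "$1/ca.crt" "$1/tls.crt" || return 1

          # The SAN must include the wildcard for the tunnel domain.
          openssl x509 -in "$1/tls.crt" -noout -ext subjectAltName \
            | grep -qF "DNS:*.$2" || { echo "wildcard SAN missing" >&2; return 1; }

          # The certificate and private key must share the same public key.
          cert_pub=$(openssl x509 -in "$1/tls.crt" -noout -pubkey)
          key_pub=$(openssl pkey -in "$1/tls.key" -pubout)
          [ "$cert_pub" = "$key_pub" ] || { echo "key mismatch" >&2; return 1; }
        }

        # Usage: check_server_cert data "$TUNNEL_DOMAIN"
        ```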

        [Register `data/ca.crt` in the Console](https://platform.claude.com/docs/en/agents-and-tools/mcp-tunnels/console#add-a-ca-certificate). Keep `data/ca.key` somewhere durable and secure; you’ll need it to sign a fresh server certificate at renewal time.
      </Step>

      <Step title="Create the two Secrets">
        The Secret names are configurable, but the chart reads fixed keys: `tunnel-token`, `tls.crt`, and `tls.key`. The following namespace-creation command is a no-op if the namespace already exists (for example, from the [sample MCP server](https://platform.claude.com/docs/en/agents-and-tools/mcp-tunnels/deploy-helm#optional-use-a-sample-mcp-server) step).

        ```bash
        kubectl create namespace mcp-tunnel --dry-run=client -o yaml | kubectl apply -f -
        kubectl -n mcp-tunnel create secret generic mcp-tunnel-token \
          --from-literal=tunnel-token='eyJ...'
        kubectl -n mcp-tunnel create secret generic mcp-tunnel-cert \
          --from-file=tls.crt=data/tls.crt \
          --from-file=tls.key=data/tls.key
        ```
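
        Passing the token with `--from-literal` can leave it in your shell history. As an alternative, this sketch reads the token from stdin, assuming a system that provides `/dev/stdin`. The `apply_token_secret` function and the `TOKEN` variable are hypothetical.

        ```bash
        # Hypothetical helper: creates or updates mcp-tunnel-token from stdin.
        apply_token_secret() {
          # Drop newlines so they do not become part of the token.
          tr -d '\n' \
            | kubectl -n mcp-tunnel create secret generic mcp-tunnel-token \
                --from-file=tunnel-token=/dev/stdin --dry-run=client -o yaml \
            | kubectl apply -f -
        }

        # Usage (bash; -s hides the pasted token):
        #   read -rs TOKEN
        #   printf '%s' "$TOKEN" | apply_token_secret
        #   unset TOKEN
        ```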
      </Step>

      <Step title="Fetch the default values">
        ```bash
        helm show values \
          oci://us-docker.pkg.dev/anthropic-public-registry/charts/mcp-tunnel \
          --version 2.1.0 > values.yaml
        ```
      </Step>

      <Step title="Configure values for manual provisioning">
        Edit `values.yaml` and set the following keys:

        ```yaml values.yaml
        setup:
          enabled: false

        external:
          tunnelTokenSecretName: mcp-tunnel-token   # must contain key: tunnel-token
          serverCertSecretName: mcp-tunnel-cert     # must contain keys: tls.crt, tls.key

        gateway:
          config:
            # Required when setup.enabled is false. Replace the placeholder with
            # the $TUNNEL_DOMAIN value you exported earlier. When setup.enabled
            # is true the chart injects this from the Secret as a -tunnel-domain
            # flag instead.
            tunnel_domain: YOUR_TUNNEL_DOMAIN_HERE
            routes:
              docs: http://docs-mcp.internal:8080
              search: http://search-mcp.internal:8080
        ```

        Some managed Kubernetes distributions allocate the Service CIDR outside the standard private ranges. If your routes target in-cluster Services, add `gateway.config.upstream.allowed_ips` to `values.yaml` as described in [Upstream IP validation](https://platform.claude.com/docs/en/agents-and-tools/mcp-tunnels/troubleshooting#upstream-ip-validation).

        <Note>
          If you’re using the [sample MCP server](https://platform.claude.com/docs/en/agents-and-tools/mcp-tunnels/deploy-helm#optional-use-a-sample-mcp-server), set `routes` to `echo: http://hello-mcp:9000` instead.
        </Note>
      </Step>

      <Step title="Review the rendered manifests">
        Render the chart and review the output according to your organization’s vetting practices:

        ```bash
        helm template mcp-tunnel \
          oci://us-docker.pkg.dev/anthropic-public-registry/charts/mcp-tunnel \
          --version 2.1.0 \
          -n mcp-tunnel \
          -f values.yaml > rendered.yaml
        ```
      </Step>

      <Step title="Install">
        ```bash
        helm install mcp-tunnel \
          oci://us-docker.pkg.dev/anthropic-public-registry/charts/mcp-tunnel \
          --version 2.1.0 \
          --namespace mcp-tunnel --create-namespace \
          -f values.yaml
        ```
      </Step>
    </Steps>
  </Tab>
</Tabs>

## Verify the deployment

Verify end to end from Anthropic’s side: use `https://<route>.<your-tunnel-domain>/<path>` in a Managed Agent session or a Messages API request, where `<route>` is a key from `gateway.config.routes` and `<path>` is the path where the upstream MCP server exposes its endpoint. With the [sample MCP server](https://platform.claude.com/docs/en/agents-and-tools/mcp-tunnels/deploy-helm#optional-use-a-sample-mcp-server), that’s `https://echo.<your-tunnel-domain>/mcp`. See [Use the tunneled MCP servers](https://platform.claude.com/docs/en/agents-and-tools/mcp-tunnels/claude-platform/overview#use-the-tunneled-mcp-servers) for the request shapes.
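
The URL can be assembled from the route key, the tunnel domain, and the path. In this sketch, `tunnel_url` is a hypothetical helper that uses `TUNNEL_DOMAIN` when it is set and otherwise reads the domain from the `mcp-tunnel` Secret, which exists only with programmatic access.

```bash
# Hypothetical helper: $1 is a key from gateway.config.routes, $2 the path.
tunnel_url() {
  domain="${TUNNEL_DOMAIN:-}"
  if [ -z "$domain" ]; then
    # Programmatic access stores the domain in the mcp-tunnel Secret.
    domain=$(kubectl -n mcp-tunnel get secret mcp-tunnel \
      -o jsonpath='{.data.tunnel-domain}' | base64 -d)
  fi
  # Strip a leading slash from the path so it is not doubled.
  printf 'https://%s.%s/%s\n' "$1" "$domain" "${2#/}"
}

# Usage: tunnel_url echo mcp
```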

If that fails, check the pod logs (`kubectl -n mcp-tunnel logs deploy/mcp-tunnel -c mcp-proxy` and `-c cloudflared`) and consult [Troubleshooting](https://platform.claude.com/docs/en/agents-and-tools/mcp-tunnels/troubleshooting).
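
A minimal sketch that gathers rollout state and recent logs from both containers in one pass (the `tunnel_diagnostics` name and the 100-line tail are arbitrary choices):

```bash
# Hypothetical helper: prints rollout state, pods, and recent container logs.
tunnel_diagnostics() {
  # Continue even if the rollout is stuck; the logs usually explain why.
  kubectl -n mcp-tunnel rollout status deploy/mcp-tunnel --timeout=30s || true
  kubectl -n mcp-tunnel get pods -o wide

  for container in mcp-proxy cloudflared; do
    echo "== ${container} =="
    kubectl -n mcp-tunnel logs deploy/mcp-tunnel -c "$container" --tail=100
  done
}

# Usage: tunnel_diagnostics
```

With more than one replica, `logs deploy/mcp-tunnel` shows a single pod; name a pod explicitly to read the others.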

## Optional configuration

### Restrict egress with NetworkPolicy

Ingress to the proxy pod is denied by default (`networkPolicy.ingress.enabled: true`). To restrict pod egress as well, set `networkPolicy.egress.enabled: true` and populate `networkPolicy.egress.mcpServers` with pod label selectors or CIDR ranges that cover your upstream MCP servers. Egress from cloudflared to the tunnel edge is allowed separately through `networkPolicy.egress.cloudflaredEgressCIDRs`.
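
Before editing these keys, it may help to read the chart’s own defaults and comments for the expected entry format. This sketch prints one top-level block from a values file; it assumes top-level keys start with a letter in the first column, and `values_block` is a hypothetical name.

```bash
# Hypothetical helper: prints top-level block $1 from values file $2,
# stopping at the next top-level key.
values_block() {
  awk -v key="$1" '
    $0 ~ "^" key ":" { found = 1; print; next }
    found && /^[A-Za-z]/ { exit }
    found
  ' "$2"
}

# Usage: values_block networkPolicy values.yaml
```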

### Tune the proxy

Fields under `gateway.config.*` pass through to the proxy configuration file. Common adjustments include `upstream.allowed_ips`, `log_level`, and `upstream.tls`. See the [proxy configuration](https://platform.claude.com/docs/en/agents-and-tools/mcp-tunnels/reference#proxy-configuration) reference for the full field list. The chart always sets `listen_addr`, `tls.cert_file`, and `tls.key_file`; setting them in `gateway.config` has no effect.
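
For a short-lived change such as raising log verbosity, you could override one field on the command line instead of editing `values.yaml`. This sketch assumes `debug` is an accepted `log_level` value (confirm it in the reference); `set_log_level` is a hypothetical name.

```bash
# Hypothetical helper: upgrades the release with a temporary log level.
# --set takes precedence over the same key in values.yaml.
set_log_level() {
  helm upgrade mcp-tunnel \
    oci://us-docker.pkg.dev/anthropic-public-registry/charts/mcp-tunnel \
    --version 2.1.0 \
    -n mcp-tunnel \
    -f values.yaml \
    --set "gateway.config.log_level=$1"
}

# Usage (assumption: "debug" is a valid level): set_log_level debug
```

The next upgrade that passes only `-f values.yaml` drops the override.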

### Supply your own OIDC token

By default, the chart projects a Kubernetes ServiceAccount token for the setup component. To use a token from a different identity provider (such as [SPIFFE](https://platform.claude.com/docs/en/manage-claude/wif-providers/spiffe), Vault, or a cloud-SDK sidecar), mount it with `setup.extraVolumes` and `setup.extraVolumeMounts`. Then point `api.wif.tokenFile` at the path of the mounted token file. The chart sets `ANTHROPIC_IDENTITY_TOKEN_FILE` to that path, and the setup component reads the token from there.
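
The three keys might fit together as follows. This sketch assumes `setup.extraVolumes` and `setup.extraVolumeMounts` take standard Kubernetes volume and volume-mount entries, and that something else keeps a fresh token in a Secret. The Secret name, key, volume name, mount path, and file name are hypothetical.

```bash
cat > oidc-values.yaml <<'EOF'
setup:
  # Assumption: standard Kubernetes volume and volumeMount schemas.
  extraVolumes:
    - name: oidc-token
      secret:
        secretName: setup-oidc-token   # hypothetical; must contain key: token
  extraVolumeMounts:
    - name: oidc-token
      mountPath: /var/run/secrets/oidc
      readOnly: true

api:
  wif:
    # The mount path plus the Secret key name.
    tokenFile: /var/run/secrets/oidc/token
EOF
```

Merge these keys into `values.yaml`, or pass `-f oidc-values.yaml` after `-f values.yaml` on every install and upgrade. Because setup runs as a pre-install hook, the Secret has to exist before `helm install`.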

## Upgrades

Always pass `--version` to `helm upgrade` so you don’t pull a newer chart unexpectedly.

### Upgrade from chart 1.x

Chart 2.0.0 moves the tunnel ID from `api.wif.tunnelId` to `tunnel.id`. Before upgrading, edit your `values.yaml`: move the `tnl_...` value to `tunnel.id` and remove `api.wif.tunnelId`. Leaving `tunnel.id` unset is safe (the setup component reuses the tunnel ID already stored in the `mcp-tunnel` Secret on re-run), but the explicit move keeps your `values.yaml` accurate. Also update your federation rule’s scope from `org:manage_tunnels` to `workspace:manage_tunnels` in the Console.
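
The key move could be scripted. This sketch assumes version 4 of the Go `yq` tool (mikefarah/yq) is installed; `migrate_tunnel_id` is a hypothetical name. The scope change still has to be made in the Console.

```bash
# Hypothetical helper: moves api.wif.tunnelId to tunnel.id in file $1.
# Assumption: yq is mikefarah/yq v4.
migrate_tunnel_id() {
  # -e exits non-zero when the old key is absent, so there is nothing to move.
  if ! yq -e '.api.wif.tunnelId' "$1" >/dev/null 2>&1; then
    echo "api.wif.tunnelId not set; no change"
    return 0
  fi
  cp "$1" "$1.bak"
  yq -i '.tunnel.id = .api.wif.tunnelId | del(.api.wif.tunnelId)' "$1"
}

# Usage: migrate_tunnel_id values.yaml && diff values.yaml.bak values.yaml
```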

### Change configuration

For routine changes such as routes, replica count, or NetworkPolicy:

```bash
helm upgrade mcp-tunnel \
  oci://us-docker.pkg.dev/anthropic-public-registry/charts/mcp-tunnel \
  --version 2.1.0 \
  -n mcp-tunnel \
  -f values.yaml
```

<Warning>
  Maintain a complete `values.yaml` rather than relying on `--reuse-values`. That flag deep-merges your changes into the previous release’s values, so a route you deleted can silently remain in place.
</Warning>
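
To see what an upgrade would change, including removed routes, you could compare the deployed manifest with a fresh render. This is a rough sketch: `preview_upgrade` is a hypothetical name, and because `helm template` renders without querying the cluster, the diff may include differences that are not real changes.

```bash
# Hypothetical helper: diffs the deployed manifest against a local render.
# Exits 0 when identical and 1 when they differ, like diff.
preview_upgrade() {
  current=$(mktemp)
  proposed=$(mktemp)

  helm get manifest mcp-tunnel -n mcp-tunnel > "$current"
  # "helm get manifest" omits hooks, so omit them from the render too.
  helm template mcp-tunnel \
    oci://us-docker.pkg.dev/anthropic-public-registry/charts/mcp-tunnel \
    --version 2.1.0 -n mcp-tunnel -f values.yaml --no-hooks > "$proposed"

  status=0
  diff -u "$current" "$proposed" || status=$?
  rm -f "$current" "$proposed"
  return "$status"
}

# Usage: preview_upgrade
```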

### Rotate the tunnel token

With programmatic access, increment `tunnel.tokenVersion` in `values.yaml` and upgrade with `--set setup.force=true`. The setup component only re-runs on upgrades when forced:

```bash
helm upgrade mcp-tunnel \
  oci://us-docker.pkg.dev/anthropic-public-registry/charts/mcp-tunnel \
  --version 2.1.0 \
  -n mcp-tunnel \
  -f values.yaml \
  --set setup.force=true
```

The setup component authenticates with Workload Identity Federation; there is no API token to revoke.
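
If you automate rotation, the increment can be scripted. This sketch assumes `tokenVersion` appears once in the file and holds an integer; `bump_token_version` is a hypothetical name.

```bash
# Hypothetical helper: increments the integer on the tokenVersion line of $1,
# leaving indentation and quotes untouched.
bump_token_version() {
  awk '
    /^ *tokenVersion:/ && match($0, /[0-9]+/) {
      n = substr($0, RSTART, RLENGTH) + 1
      $0 = substr($0, 1, RSTART - 1) n substr($0, RSTART + RLENGTH)
    }
    { print }
  ' "$1" > "$1.tmp" && mv "$1.tmp" "$1"
}

# Usage: bump_token_version values.yaml, then run the forced upgrade.
```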

Without programmatic access, click **Rotate token** on the tunnel detail page in the Console, then update the `mcp-tunnel-token` Secret:

```bash
kubectl -n mcp-tunnel create secret generic mcp-tunnel-token \
  --from-literal=tunnel-token='eyJ...' --dry-run=client -o yaml | kubectl apply -f -
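kubectl -n mcp-tunnel rollout restart deploy/mcp-tunnel
# Wait until every pod has restarted with the new token
kubectl -n mcp-tunnel rollout status deploy/mcp-tunnel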
```

<Warning>
  Clicking **Rotate token** invalidates the current token immediately. Until the Secret is updated and the rollout completes, any pod that restarts with the old token (eviction, node drain, OOM) cannot reconnect. Update the Secret promptly after rotating; for stricter availability requirements, use programmatic access so the chart handles the rotation atomically.
</Warning>

### Certificate renewal

The chart provides automation, but you remain responsible for monitoring expiry and confirming renewal completes.
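
A simple expiry check might read the certificate from its Secret and test it against a window. In this sketch, `cert_valid_for` is a hypothetical name. The `tls.crt` key is required in `mcp-tunnel-cert`; that the `mcp-tunnel` Secret uses the same key is an assumption.

```bash
# Hypothetical helper: prints the expiry date of the certificate in Secret $1
# and succeeds only if it stays valid for at least $2 more days.
cert_valid_for() {
  # Assumption: the certificate is stored under the tls.crt key.
  pem=$(kubectl -n mcp-tunnel get secret "$1" \
    -o jsonpath='{.data.tls\.crt}' | base64 -d)
  printf '%s\n' "$pem" | openssl x509 -noout -enddate
  # -checkend takes seconds; one day is 86400 seconds.
  printf '%s\n' "$pem" | openssl x509 -noout -checkend "$(( $2 * 86400 ))"
}

# Usage:
#   cert_valid_for mcp-tunnel 14        # with programmatic access
#   cert_valid_for mcp-tunnel-cert 30   # without programmatic access
```

With the default 30-day renewal window, a certificate that has fewer than about 14 days left suggests renewal has been failing.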

With programmatic access, certificate renewal is automatic. The chart deploys a CronJob (named after the Helm `fullname`, suffixed `-cert-renew`) that runs `setup renew-cert` daily (at `serverCert.cronSchedule`, default `0 0 * * *` UTC). The job is a no-op unless the certificate is within `serverCert.renewBefore` of expiry (default 30 days). Renewal is local: the job signs a fresh certificate with the CA already stored in the Secret, makes no API calls, and only needs the Kubernetes RBAC the chart grants. The proxy hot-reloads the certificate from the Secret mount, so no Deployment restart is needed.
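
To confirm the job can run without waiting for its schedule, you could start a one-off Job from the CronJob. This sketch assumes the release name `mcp-tunnel`, so the CronJob should be `mcp-tunnel-cert-renew`; the function and Job names are hypothetical.

```bash
# Hypothetical helper: runs the renewal CronJob once and prints its logs.
# Outside the renewBefore window, the job is expected to be a no-op.
run_cert_renew_now() {
  job="cert-renew-manual-$(date +%s)"
  # Assumption: the Helm fullname is mcp-tunnel.
  kubectl -n mcp-tunnel create job "$job" \
    --from=cronjob/mcp-tunnel-cert-renew || return 1

  status=0
  kubectl -n mcp-tunnel wait --for=condition=complete "job/$job" \
    --timeout=120s || status=$?
  # Print logs even when the wait times out.
  kubectl -n mcp-tunnel logs "job/$job"
  return "$status"
}

# Usage: run_cert_renew_now
```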

Without programmatic access, there is no CronJob. From the `mcp-tunnel/` directory you created during install, sign a fresh server certificate with the existing CA (do not regenerate the CA) and update the `mcp-tunnel-cert` Secret:

```bash
export TUNNEL_DOMAIN=YOUR_TUNNEL_DOMAIN_HERE
openssl req -new -key data/tls.key -out /tmp/server.csr \
  -subj "/CN=${TUNNEL_DOMAIN}"
openssl x509 -req -in /tmp/server.csr \
  -CA data/ca.crt -CAkey data/ca.key -CAcreateserial \
  -out data/tls.crt -days 90 -extfile data/tls.ext

kubectl -n mcp-tunnel create secret generic mcp-tunnel-cert \
  --from-file=tls.crt=data/tls.crt --from-file=tls.key=data/tls.key \
  --dry-run=client -o yaml | kubectl apply -f -
```

The proxy hot-reloads the certificate from the Secret mount, so you don’t need to restart the Deployment.

## Next steps

<CardGroup cols={2}>
  <Card title="Use the tunneled MCP servers" icon="link" href="https://platform.claude.com/docs/en/agents-and-tools/mcp-tunnels/claude-platform/overview#use-the-tunneled-mcp-servers">
    Attach an upstream MCP server to a Managed Agent or the Messages API.
  </Card>

  <Card title="Security" icon="lock" href="https://platform.claude.com/docs/en/agents-and-tools/mcp-tunnels/security">
    Hardening guidance, credential rotation, and breach response.
  </Card>

  <Card title="Troubleshooting" icon="wrench" href="https://platform.claude.com/docs/en/agents-and-tools/mcp-tunnels/troubleshooting">
    Diagnose connectivity, TLS, and routing issues.
  </Card>
</CardGroup>