---
title: Manage MCP tunnels on Claude Platform
url: https://platform.claude.com/docs/en/agents-and-tools/mcp-tunnels/console
description: Create tunnels, register CA certificates, retrieve the tunnel token, and attach tunneled MCP servers to agents from the Claude Console.
---

<Note>
  MCP tunnels on Claude Platform are in research preview. [Request access](https://claude.com/form/mcp-tunnels) to try them. For Claude Enterprise, see [MCP tunnels in Claude Enterprise](https://platform.claude.com/docs/en/agents-and-tools/mcp-tunnels/claude-enterprise/overview).
</Note>

This page covers the Console side of an MCP tunnels deployment: creating a tunnel, registering your CA certificate, retrieving the tunnel token, and attaching the [upstream MCP servers](https://platform.claude.com/docs/en/agents-and-tools/mcp-tunnels/concepts#components) to an agent. [Deploy MCP tunnels with Helm](https://platform.claude.com/docs/en/agents-and-tools/mcp-tunnels/deploy-helm) and [Deploy MCP tunnels with Docker Compose](https://platform.claude.com/docs/en/agents-and-tools/mcp-tunnels/deploy-compose) cover running the [tunnel stack](https://platform.claude.com/docs/en/agents-and-tools/mcp-tunnels/concepts#components) inside your network.

## Prerequisites

* **One or more MCP servers** running in your private network. The tunnel routes traffic to them; it does not host them. See [Remote MCP servers](https://platform.claude.com/docs/en/agents-and-tools/remote-mcp-servers) for examples you can deploy.

* **The admin role in your organization**, so you can create and archive tunnels, rotate the token, and manage certificates. With the developer role, you can view the **MCP tunnels** page and tunnel details, but not change them.

* **A way for your stack to authenticate to the Tunnels API.** Choose one:

  * **[Programmatic access](https://platform.claude.com/docs/en/agents-and-tools/mcp-tunnels/concepts#credential-provisioning) (recommended).** Set up [Workload Identity Federation](https://platform.claude.com/docs/en/manage-claude/workload-identity-federation) during tunnel creation so your stack mints short-lived API tokens from your identity provider, fetches the tunnel token, and generates and registers a CA certificate automatically. Requires permission to manage federation rules, a registered OIDC issuer, and a federation rule with the `workspace:manage_tunnels` scope.
  * **[Manual](https://platform.claude.com/docs/en/agents-and-tools/mcp-tunnels/concepts#credential-provisioning).** Skip programmatic access. After creating the tunnel, [get the tunnel token](https://platform.claude.com/docs/en/agents-and-tools/mcp-tunnels/console#get-the-connection-details), generate and [register a CA certificate](https://platform.claude.com/docs/en/agents-and-tools/mcp-tunnels/console#add-a-ca-certificate) yourself, and supply the token and your server certificate to your tunnel stack as secrets.

## Create a tunnel

<Steps>
  <Step title="Open the MCP tunnels page">
    In the Claude Console, go to the [MCP tunnels](https://platform.claude.com/workspaces/default/resources/mcp-tunnels) page (`platform.claude.com/workspaces/default/resources/mcp-tunnels`). Tunnels are workspace-scoped: the new tunnel belongs to the workspace currently selected in the Console. In the workspace picker in the sidebar, select the workspace that should hold the tunnel.
  </Step>

  <Step title="Name the tunnel">
    Click **New tunnel** and enter a name in the **Create tunnel** dialog box. The name is required and identifies the tunnel in the list, on the detail page, and in the agent MCP server picker. A domain of the form `abcd1234.tunnel.anthropic.com` is assigned automatically.
  </Step>

  <Step title="Optionally set up programmatic access">
    If your role can manage federation rules, a **Set up programmatic access** toggle appears (off by default). If not, the Console shows a notice in its place and your tunnel stack uses the manual flow instead. The rest of the create flow is the same either way.

    Programmatic access relies on [Workload Identity Federation](https://platform.claude.com/docs/en/manage-claude/workload-identity-federation); read that page first if federation issuers, rules, and service accounts are unfamiliar. To turn the toggle on, you need:

    1. **A registered OIDC issuer** for the identity provider your stack presents tokens from (such as a Kubernetes cluster, AWS IAM, Google Cloud, or GitHub Actions). Register one on the **Issuers** tab of the [Workload identity](https://platform.claude.com/keys/workload-identity) page (`platform.claude.com/keys/workload-identity`) in the Claude Console if your organization doesn’t have one.
    2. **A federation rule with the `workspace:manage_tunnels` scope.** Turning on the toggle reveals a **Federation rule** picker. Select an existing rule with that scope, or click **Create federation rule** to create one inline.
    3. **The rule’s service account added to this workspace.** The Tunnels API authorizes against the service account’s workspace memberships. If you’re creating the tunnel in a workspace other than the organization’s default, [add the service account to that workspace](https://platform.claude.com/docs/en/manage-claude/workspaces#role-inheritance) and pass the workspace ID at deploy time (`api.wif.workspaceId` for Helm, `ANTHROPIC_WORKSPACE_ID` for Compose).

    Skipping this step is fully supported; both deploy guides have a **Without programmatic access** tab.
  </Step>

  <Step title="Create the tunnel">
    Click **Create tunnel**. The Console provisions the tunnel and opens the detail page.
  </Step>

  <Step title="Record the deployment identifiers">
    Both deploy paths need:

    * The **tunnel ID** (`tnl_...`), shown on the tunnel detail page.
    * The **tunnel domain** (`abcd1234.tunnel.anthropic.com`), shown on the tunnel detail page. It is used as the proxy’s `tunnel_domain` and in the server certificate’s subject alternative name (SAN).

    What else you need depends on the [credential-provisioning mode](https://platform.claude.com/docs/en/agents-and-tools/mcp-tunnels/concepts#credential-provisioning):

    | With programmatic access | Without programmatic access |
    | ----- | ----- |
    | The **federation rule ID** (`fdrl_...`) of the rule you selected. The rule is org-level, not stored on the tunnel; find it on the **Rules** tab of the [Workload identity](https://platform.claude.com/keys/workload-identity?tab=rules) page (`platform.claude.com/keys/workload-identity?tab=rules`) in the Claude Console. | The **tunnel token**, revealed with the eye icon next to **Token** on the detail page. Treat it as a secret. See [Get the connection details](https://platform.claude.com/docs/en/agents-and-tools/mcp-tunnels/console#get-the-connection-details). |
    | The **organization ID** (a UUID), shown on the [Organization](https://platform.claude.com/settings/organization) page (`platform.claude.com/settings/organization`) in the Claude Console. | A **CA certificate** that you generate and [register on the tunnel](https://platform.claude.com/docs/en/agents-and-tools/mcp-tunnels/console#add-a-ca-certificate). |

    With programmatic access, your stack fetches the tunnel token through the Tunnels API, generates the CA and server certificate locally (the private keys never leave your environment), and registers only the CA’s public certificate with Anthropic. You’re still responsible for securing the private keys and renewing the server certificate before it expires.
  </Step>
</Steps>
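
To catch a missing value before you deploy, you can check what you recorded against the mode you chose. The following is a minimal sketch: the function and key names are hypothetical (they aren’t Helm values or Compose variables), and it assumes the prefixes and shapes shown in the steps above are enough for a sanity check.

```python
import uuid


def _is_uuid(value: str) -> bool:
    try:
        uuid.UUID(value)
    except ValueError:
        return False
    return True


# Hypothetical key names. Each check tests only the shape shown on this page.
COMMON = {
    "tunnel_id": lambda v: v.startswith("tnl_"),
    "tunnel_domain": lambda v: v.endswith(".tunnel.anthropic.com"),
}
PROGRAMMATIC = {
    "federation_rule_id": lambda v: v.startswith("fdrl_"),
    "organization_id": _is_uuid,
}
MANUAL = {
    "tunnel_token": bool,  # any non-empty string
    "ca_certificate_pem": lambda v: "-----BEGIN CERTIFICATE-----" in v,
}


def check_identifiers(values, programmatic, default_workspace=True):
    """Return the names of values that are missing or malformed."""
    checks = {**COMMON, **(PROGRAMMATIC if programmatic else MANUAL)}
    if programmatic and not default_workspace:
        # Passed as api.wif.workspaceId (Helm) or ANTHROPIC_WORKSPACE_ID (Compose).
        checks["workspace_id"] = bool
    return [name for name, ok in checks.items() if not ok(values.get(name, ""))]


recorded = {
    "tunnel_id": "tnl_example",  # placeholder, not a real ID
    "tunnel_domain": "abcd1234.tunnel.anthropic.com",
}
print(check_identifiers(recorded, programmatic=True))
# ['federation_rule_id', 'organization_id']
```

An empty list means only that the values look plausible; the sketch doesn’t contact the Tunnels API.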

Your organization can have up to 10 active tunnels. Creating a tunnel does not establish any connectivity; traffic flows only after your stack dials in with the tunnel token and a CA certificate is registered.

## Get the connection details

Open the tunnel’s detail page. It has two sections: **Connection**, which holds the domain and token, and **Certificates**.

| Field | Description |
| ----- | ----- |
| **Domain** | Copy the assigned `abcd1234.tunnel.anthropic.com` value. Your proxy’s routes are subdomains of this domain. |
| **Token** | Click the eye icon (**Show token**) to fetch the tunnel token, then use the copy icon to copy it into your tunnel stack’s secret store. Click **Rotate token** to invalidate the current token and issue a new one. |

<Note>
  Every reveal and rotation is recorded in your organization’s [Compliance API](https://platform.claude.com/docs/en/manage-claude/compliance-api) activity log. Rotation does not sever cloudflared connections that are already established, so you can rotate, redeploy with the new value, and let the old connections drain.
</Note>
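
If you keep the token in a file on a POSIX host rather than in a managed secret store (an assumption; your stack may expect it elsewhere), writing it atomically with owner-only permissions avoids leaving a half-written or world-readable token during rotation. A minimal sketch, with a hypothetical `store_token` helper and file name:

```python
import os
import tempfile
from pathlib import Path


def store_token(token: str, path: Path) -> None:
    """Hypothetical helper: atomically replace the token file at `path`."""
    # mkstemp creates the file readable and writable by the current user only.
    fd, tmp = tempfile.mkstemp(dir=path.parent)
    try:
        with os.fdopen(fd, "w") as f:
            f.write(token.strip())  # drop whitespace picked up when pasting
        # Same-directory rename: readers see either the old or the new token.
        os.replace(tmp, path)
    except BaseException:
        os.unlink(tmp)
        raise


with tempfile.TemporaryDirectory() as d:
    token_file = Path(d) / "tunnel-token"  # hypothetical file name
    store_token("placeholder-old-token", token_file)
    store_token("placeholder-new-token\n", token_file)  # after Rotate token
    stored = token_file.read_text()
```

Updating the file doesn’t change a running stack by itself; redeploy so that new connections use the new value.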

## Add a CA certificate

Anthropic verifies [inner TLS](https://platform.claude.com/docs/en/agents-and-tools/mcp-tunnels/concepts#components) to your [proxy](https://platform.claude.com/docs/en/agents-and-tools/mcp-tunnels/concepts#components) against the CA certificates you register on the tunnel. Until it has an active certificate, a tunnel cannot accept connections and does not appear in the agent MCP server picker.

<Steps>
  <Step title="Find the Certificates section">
    On the tunnel’s detail page, scroll to the **Certificates** section and click **Add certificate**.
  </Step>

  <Step title="Provide the certificate">
    Click **Choose file** to select a `.pem`, `.crt`, or `.cer` file, drag the file onto the text area, or paste the PEM block directly. The dialog box rejects private-key material and content that isn’t a `-----BEGIN CERTIFICATE-----` block. The file must be 8 kB or smaller.
  </Step>

  <Step title="Add the certificate">
    Click **Add certificate**. The fingerprint and expiry appear in the certificate list, and the slot count on the section header increments.
  </Step>
</Steps>
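
You can approximate these upload checks locally and compute a fingerprint to compare with the certificate list. This sketch applies the 8 kB limit, handles one certificate at a time, and returns the certificate’s SHA-256 fingerprint as lowercase hex without colons. The `check_ca_file` name is hypothetical, and the Console’s own validation may differ.

```python
import hashlib
import ssl
from pathlib import Path

MAX_BYTES = 8192  # 8 kB
HEADER = "-----BEGIN CERTIFICATE-----"


def check_ca_file(path: Path) -> str:
    """Hypothetical helper: validate the file and return its SHA-256 fingerprint."""
    if path.suffix.lower() not in {".pem", ".crt", ".cer"}:
        raise ValueError("use a .pem, .crt, or .cer file")
    data = path.read_bytes()
    if len(data) > MAX_BYTES:
        raise ValueError("file is larger than 8 kB")
    # A file with non-ASCII bytes (such as binary DER) raises UnicodeDecodeError,
    # which is a subclass of ValueError.
    text = data.decode("ascii").strip()
    if "PRIVATE KEY" in text:
        raise ValueError("file contains private-key material")
    if text.count(HEADER) != 1:  # this helper fingerprints one certificate
        raise ValueError("expected exactly one certificate block")
    # Requires the PEM header and footer, then base64-decodes the body.
    der = ssl.PEM_cert_to_DER_cert(text)
    return hashlib.sha256(der).hexdigest()
```

Call it as `check_ca_file(Path("ca.pem"))`, substituting your own file name. The sketch checks only the PEM framing; it doesn’t parse the X.509 contents or confirm that the certificate is a CA.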

A tunnel holds up to two active certificates so you can rotate without downtime: register the new CA certificate alongside the old one, redeploy your proxy with a key pair and server certificate issued by the new CA, confirm traffic is flowing, then click **Revoke** on the old certificate’s row. Revoked certificates remain visible in the list with a **Revoked** badge.
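
The order of these actions matters, and a small model shows why. This sketch is not the Tunnels API: the class, its methods, and the CA names are hypothetical, and it assumes a proxy is trusted exactly when the CA that issued its server certificate is active on the tunnel.

```python
class CertificateSlots:
    """Hypothetical in-memory model of a tunnel's certificate list."""

    MAX_ACTIVE = 2

    def __init__(self):
        self.status = {}  # CA name -> "active" or "revoked"

    def active(self):
        return [ca for ca, s in self.status.items() if s == "active"]

    def add(self, ca):
        if len(self.active()) >= self.MAX_ACTIVE:
            raise RuntimeError("both slots are in use; revoke one first")
        self.status[ca] = "active"

    def revoke(self, ca):
        self.status[ca] = "revoked"  # stays listed but no longer active

    def trusts(self, issuing_ca):
        # Assumption: trust depends only on the issuing CA being active.
        return self.status.get(issuing_ca) == "active"


slots = CertificateSlots()
slots.add("old-ca")
proxy_ca = "old-ca"
history = [slots.trusts(proxy_ca)]

slots.add("new-ca")      # register the new CA alongside the old one
history.append(slots.trusts(proxy_ca))
proxy_ca = "new-ca"      # redeploy the proxy
history.append(slots.trusts(proxy_ca))
slots.revoke("old-ca")   # revoke only after traffic is confirmed
history.append(slots.trusts(proxy_ca))

print(history)  # [True, True, True, True]
```

In this model, revoking `old-ca` before the redeploy, or redeploying before registering `new-ca`, leaves a window in which the proxy is untrusted.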

## Deploy the tunnel stack

The tunnel exists in the Console, but no traffic flows until the tunnel stack is running inside your network and dialed in with the tunnel token. Follow one of the deploy guides:

<CardGroup cols={2}>
  <Card title="Deploy with Docker Compose" icon="cube" href="https://platform.claude.com/docs/en/agents-and-tools/mcp-tunnels/deploy-compose">
    Run the tunnel stack on a single host. Covers both the programmatic-access and manual flows.
  </Card>

  <Card title="Deploy with Helm" icon="stack" href="https://platform.claude.com/docs/en/agents-and-tools/mcp-tunnels/deploy-helm">
    Run the tunnel stack on a Kubernetes cluster. Covers both the programmatic-access and manual flows.
  </Card>
</CardGroup>

## Use the tunnel in an agent

Once your stack is running, add a tunneled MCP server to an agent when you create a [Claude Managed Agents](https://platform.claude.com/docs/en/managed-agents/overview) session. To call the same servers from the Messages API instead, see [Use the tunneled MCP servers](https://platform.claude.com/docs/en/agents-and-tools/mcp-tunnels/claude-platform/overview#use-the-tunneled-mcp-servers).

<Steps>
  <Step title="Open the Create session dialog box">
    In the Claude Console, go to the [Sessions](https://platform.claude.com/sessions) page (`platform.claude.com/sessions`). In the workspace picker in the sidebar, select the workspace that holds the tunnel. Click **Create session**.
  </Step>

  <Step title="Create a new agent">
    From the **Agent** dropdown menu, select **Create new agent**. The dialog box can add MCP servers only to a new agent. Enter a name for the agent in the **Name** field.
  </Step>

  <Step title="Add the MCP server">
    Under **MCP servers**, click **MCP server**. On the card that appears, open the **Select a server** dropdown menu and select your tunnel from the top of the list. Only tunnels in the selected workspace that have an [active CA certificate](https://platform.claude.com/docs/en/agents-and-tools/mcp-tunnels/console#add-a-ca-certificate) are listed.
  </Step>

  <Step title="Enter the subdomain and path">
    In the **Subdomain** field, enter the subdomain that your proxy’s `routes` map sends to the MCP server, such as `wiki`. In the **Path** field, enter the path that the MCP server expects, such as `mcp`. Check that the **Resolves to** line shows your subdomain and path under the tunnel domain, such as `https://wiki.abcd1234.tunnel.anthropic.com/mcp`.
  </Step>

  <Step title="Add a credential if the MCP server needs one">
    The tunnel carries traffic to the upstream MCP server but does not authenticate to it. If the server requires OAuth or a bearer token, click **Connect** on the card and save a credential in a vault. If the card shows **Needs vault** instead, go to **Credential vaults** and add a vault that holds a credential for the **Resolves to** URL. If the server requires no authentication, ignore **Connect** or **Needs vault** on the card. To learn how vaults work, see [Authenticate with vaults](https://platform.claude.com/docs/en/managed-agents/vaults).
  </Step>

  <Step title="Select an environment">
    In the **Environment** field, above **MCP servers**, select an environment. If no warning appears below the field, go to the next step. If a warning says that the environment blocks MCP servers, click **Edit environment**, which opens the environment in a new browser tab. Under **Networking**, add the host from the **Resolves to** line, such as `wiki.abcd1234.tunnel.anthropic.com`, to **Allowed hosts**. Leave the **Allow MCP servers** checkbox unchecked, as the [Limit the network](https://platform.claude.com/docs/en/managed-agents/secure-deployment#limit-the-network) section recommends. Click **Save** and return to the browser tab with the dialog box.
  </Step>

  <Step title="Create the session">
    Under **Credential vaults**, remove any vault that the session does not need. If a vault remains, select the checkbox that confirms you are authorized to use it. In the dialog box, click **Create session**. The Console saves the agent and opens the session.
  </Step>

  <Step title="Test the connection">
    Ask the agent to use one of the MCP server’s tools. You should see a tool call followed by its result. If the agent can’t reach the server, see [Troubleshoot MCP tunnels](https://platform.claude.com/docs/en/agents-and-tools/mcp-tunnels/troubleshooting).
  </Step>
</Steps>
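
Two values in these steps derive from the same inputs: the vault credential targets the full **Resolves to** URL, while **Allowed hosts** takes only its host. The following sketch derives both. The helper names are hypothetical, the proxy’s `routes` map is reduced to a set of subdomains for illustration, and the URL layout is assumed from the example above.

```python
from urllib.parse import urlsplit


def resolves_to(subdomain, tunnel_domain, path, routed_subdomains):
    """Hypothetical helper: build the URL expected on the Resolves to line."""
    if subdomain not in routed_subdomains:
        raise ValueError(f"the proxy has no route for {subdomain!r}")
    # Assumed layout: https://<subdomain>.<tunnel domain>/<path>
    return f"https://{subdomain}.{tunnel_domain}/{path.lstrip('/')}"


def allowed_host(url):
    """Hypothetical helper: the host only, with no scheme or path."""
    return urlsplit(url).hostname


url = resolves_to("wiki", "abcd1234.tunnel.anthropic.com", "mcp", {"wiki"})
print(url)                # https://wiki.abcd1234.tunnel.anthropic.com/mcp
print(allowed_host(url))  # wiki.abcd1234.tunnel.anthropic.com
```

If the result differs from the Console’s **Resolves to** line, use the Console’s value.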

## Archive a tunnel

Archiving immediately stops the tunnel from accepting connections and is permanent.

In the Claude Console, go to the [MCP tunnels](https://platform.claude.com/workspaces/default/resources/mcp-tunnels) page (`platform.claude.com/workspaces/default/resources/mcp-tunnels`). In the workspace picker in the sidebar, select the workspace that holds the tunnel. Open the row menu for the tunnel and select **Archive**. Archived tunnels remain visible when you filter the list by **Archived** or **All**.

## Next steps

<CardGroup cols={2}>
  <Card title="Deploy with Helm" icon="stack" href="https://platform.claude.com/docs/en/agents-and-tools/mcp-tunnels/deploy-helm">
    Install on a Kubernetes cluster using the Anthropic Helm chart.
  </Card>

  <Card title="Security" icon="lock" href="https://platform.claude.com/docs/en/agents-and-tools/mcp-tunnels/security">
    Hardening guidance, credential rotation, and breach response.
  </Card>
</CardGroup>