---
title: MCP tunnel architecture on Claude Platform
url: https://platform.claude.com/docs/en/agents-and-tools/mcp-tunnels/concepts
description: Canonical names for the parts of an MCP tunnel deployment, the two credential-provisioning modes, and the connection model.
---

<Note>
  MCP tunnels on Claude Platform are in research preview. [Request access](https://claude.com/form/mcp-tunnels) to try them. For Claude Enterprise, see [MCP tunnels in Claude Enterprise](https://platform.claude.com/docs/en/agents-and-tools/mcp-tunnels/claude-enterprise/overview).
</Note>

This page defines the terms used throughout the [MCP tunnels](https://platform.claude.com/docs/en/agents-and-tools/mcp-tunnels/overview) documentation for Claude Platform. Several components appear under different names in configuration files, container images, and prose; the following tables give one canonical name for each and list the aliases you might encounter.

## Components

| Term | Definition | Also appears as |
| ----- | ----- | ----- |
| **Tunnel stack** | The two containers you run inside your network to attach to a tunnel: the proxy and cloudflared. One stack serves one tunnel and can be replicated across hosts for availability. With programmatic access, the setup component runs alongside the stack to provision credentials. | the stack, the MCP tunnel stack, the tunnel deployment, your deployment |
| **Proxy** | Anthropic’s routing component. Terminates inner TLS, validates that upstream IPs fall within an allowed range, and routes each request to an upstream MCP server based on hostname. | `mcp-proxy` (image name, Compose service name, and Helm container name), `mcp-gateway` (container-internal config path `/etc/mcp-gateway/config.yaml` and Helm `gateway.config.*` values prefix) |
| **cloudflared** | Cloudflare’s open-source tunnel connector. Initiates the outbound-only connections from your network to the tunnel edge and carries encrypted traffic between the edge and the proxy. Not related to a Managed Agent. | the outbound connector, the tunnel connector |
| **Setup component** | The `setup` binary, shipped inside the `mcp-proxy` image. With programmatic access, it authenticates over Workload Identity Federation, fetches the tunnel token, generates a certificate authority (CA) and server certificate, and registers the CA with Anthropic. Also provides the `renew-cert` command. | setup Job (the Helm pre-install hook), `setup` service (the Compose profile), setup hook, setup binary, setup CLI |
| **Tunnel edge** | The Cloudflare edge servers that cloudflared dials out to (IP ranges `198.41.192.0/19` and `2606:4700:a0::/44`, port 7844 TCP and UDP). The tunnel that runs over them is provisioned and controlled by Anthropic; Cloudflare operates the underlying network. | the edge, the Anthropic-operated tunnel edge |
| **Inner TLS** | A second TLS handshake carried inside the tunnel’s plaintext WebSocket stream, between Anthropic’s backend and your proxy. The proxy presents a server certificate signed by a CA you registered on the tunnel. Because only you hold the private key, the transport provider (Cloudflare) cannot read request or response payloads. | the inner TLS handshake |
| **Upstream MCP server** | An MCP server running in your private network that the proxy routes to. Each upstream is exposed as one subdomain under your tunnel domain. | upstream, routed MCP server, tunneled MCP server |
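
The **Tunnel edge** row doubles as an egress rule. The following is a minimal sketch of that rule, for example to check whether a destination in a firewall log belongs to the tunnel edge. The ranges, port, and protocols come from the table; the `is_tunnel_edge_egress` helper is hypothetical and is not part of the tunnel stack.

```python
import ipaddress

# Ranges, port, and protocols listed in the Tunnel edge row.
EDGE_NETWORKS = [
    ipaddress.ip_network("198.41.192.0/19"),
    ipaddress.ip_network("2606:4700:a0::/44"),
]
EDGE_PORT = 7844
EDGE_PROTOCOLS = {"tcp", "udp"}


def is_tunnel_edge_egress(address: str, port: int, protocol: str) -> bool:
    """Hypothetical helper: True if the destination matches the tunnel edge."""
    ip = ipaddress.ip_address(address)
    return (
        port == EDGE_PORT
        and protocol.lower() in EDGE_PROTOCOLS
        # An IPv4 address never matches the IPv6 range, and vice versa.
        and any(ip in network for network in EDGE_NETWORKS)
    )
```

For example, `198.41.200.13` on port 7844 matches, while the same address on port 443 does not.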

## Credential provisioning

The tunnel stack needs two credentials at runtime: the **tunnel token**, which authenticates cloudflared’s outbound connection, and a **server certificate** signed by a CA registered on the tunnel, which the proxy presents during the inner TLS handshake. You can supply them in two ways, which this documentation presents as a pair of tabs.

| Mode | How credentials reach the stack | Name in the Helm chart | Tab label |
| ----- | ----- | ----- | ----- |
| **Programmatic access** | The setup component authenticates to the Tunnels API through [Workload Identity Federation](https://platform.claude.com/docs/en/manage-claude/workload-identity-federation), fetches the tunnel token, generates a CA and server certificate locally, and registers the CA. No long-lived secret is copied by hand. Requires a federation rule with the `workspace:manage_tunnels` scope. | Managed mode (`setup.enabled: true`, the default) | **With programmatic access** |
| **Manual** | You copy the tunnel token from the Claude Console, generate a CA and server certificate yourself (for example with `openssl`), register the CA in the Console, and supply the token and certificate to the stack as secrets. No setup component runs. | External mode (`setup.enabled: false`) | **Without programmatic access** |

The deploy guides also call these modes **the programmatic flow** and **the manual flow**.
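
In the manual flow, generating the CA and server certificate with `openssl` might look like the following sketch. The key and certificate file names, subject names, RSA key size, validity periods, certificate extensions, and subject alternative names follow the MCP tunnels deploy guides, and the helper functions are hypothetical. Check the certificate requirements in the MCP tunnels reference before relying on any of these values.

```python
import subprocess
from pathlib import Path

# Extensions that mark the self-signed certificate as a CA.
CA_CONFIG = """[req]
distinguished_name = dn
x509_extensions = v3_ca
[dn]
[v3_ca]
basicConstraints = critical,CA:TRUE
keyUsage = critical,keyCertSign,cRLSign
subjectKeyIdentifier = hash
"""


def server_extensions(tunnel_domain: str) -> str:
    """Hypothetical helper: extensions for the proxy's server certificate."""
    return (
        "extendedKeyUsage = serverAuth\n"
        "authorityKeyIdentifier = keyid,issuer\n"
        # The tunnel domain and a wildcard name under it.
        f"subjectAltName = DNS:{tunnel_domain},DNS:*.{tunnel_domain}\n"
    )


def openssl_commands(tunnel_domain: str) -> list[list[str]]:
    """Hypothetical helper: the openssl commands to run, in order."""
    new_key = ["-newkey", "rsa:2048", "-nodes", "-config", "ca.cnf"]
    return [
        # 1. Self-signed CA; ca.crt is the file you would register.
        ["openssl", "req", "-x509", *new_key, "-keyout", "ca.key",
         "-out", "ca.crt", "-days", "3650", "-subj", "/CN=mcp-tunnel-ca"],
        # 2. Server private key and certificate signing request.
        ["openssl", "req", "-new", *new_key, "-keyout", "tls.key",
         "-out", "server.csr", "-subj", f"/CN={tunnel_domain}"],
        # 3. The CA signs the request, producing the server certificate.
        ["openssl", "x509", "-req", "-in", "server.csr", "-CA", "ca.crt",
         "-CAkey", "ca.key", "-CAcreateserial", "-days", "90",
         "-extfile", "tls.ext", "-out", "tls.crt"],
    ]


def provision(tunnel_domain: str, out_dir: Path) -> None:
    """Write the config files, then run each command inside out_dir."""
    out_dir.mkdir(parents=True, exist_ok=True)
    (out_dir / "ca.cnf").write_text(CA_CONFIG)
    (out_dir / "tls.ext").write_text(server_extensions(tunnel_domain))
    for command in openssl_commands(tunnel_domain):
        subprocess.run(command, cwd=out_dir, check=True)
```

Calling `provision("tunnel.example.com", Path("certs"))` (a placeholder domain) would leave `ca.crt` to register in the Console and `tls.crt` with `tls.key` to supply to the stack as secrets. The private keys stay with you.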

## Connection model

In a tunnel, the connection and the requests run in opposite directions:

* **Connection direction:** cloudflared dials **outbound** from your network to the tunnel edge. Your firewall sees only egress on port 7844; no inbound port is opened.
* **Request direction:** once that connection is established, MCP requests travel **from Anthropic toward your network** over it, through cloudflared to the proxy, and on to the upstream MCP server.

The phrase “outbound-only” describes the connection, not the requests carried over it.
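
The distinction holds for any TCP connection: once one side has dialed, either side can send first. The following minimal sketch shows this with plain loopback sockets standing in for the tunnel edge and cloudflared. The newline-delimited framing and the `reverse_request` function are hypothetical simplifications, not the protocol cloudflared speaks.

```python
import socket


def reverse_request(request: bytes) -> bytes:
    """Hypothetical demo: the side that was dialed sends the request."""
    # Only the stand-in for the edge listens; port 0 picks a free port.
    with socket.create_server(("127.0.0.1", 0)) as edge_listener:
        # Connection direction: the connector dials out and never listens.
        with socket.create_connection(edge_listener.getsockname()) as connector:
            edge_side, _ = edge_listener.accept()
            with edge_side, edge_side.makefile("rb") as edge_in, \
                    connector.makefile("rb") as connector_in:
                # Request direction: edge toward the connector.
                # Assumption: messages are single newline-terminated lines.
                edge_side.sendall(request + b"\n")
                received = connector_in.readline().rstrip(b"\n")

                # The response returns over the same connection.
                connector.sendall(b"handled " + received + b"\n")
                return edge_in.readline().rstrip(b"\n")
```

The connector never calls `bind` or `listen`, yet it still receives the request, which is why no inbound port is needed.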

Inner TLS runs from Anthropic’s backend to your proxy. cloudflared and the tunnel edge sit between them on the wire but see only ciphertext; the proxy is the first place inside your network where MCP request payloads are readable.
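
One way to picture this is a TLS session that runs over memory buffers instead of a socket, with a relay copying bytes between the two ends. The following is a minimal sketch using Python’s `ssl.MemoryBIO`; the class and function names are hypothetical, `relay` stands in for both cloudflared and the tunnel edge, and the sketch is not the proxy’s implementation.

```python
import ssl
from typing import Optional


class InnerTlsEndpoint:
    """Hypothetical TLS endpoint that reads and writes memory buffers."""

    def __init__(self, context: ssl.SSLContext, server_side: bool,
                 hostname: Optional[str] = None) -> None:
        self.incoming = ssl.MemoryBIO()
        self.outgoing = ssl.MemoryBIO()
        self.tls = context.wrap_bio(
            self.incoming, self.outgoing,
            server_side=server_side, server_hostname=hostname,
        )

    def handshake_step(self) -> bool:
        """Advance the handshake; False means the peer's bytes are needed."""
        try:
            self.tls.do_handshake()
            return True
        except ssl.SSLWantReadError:
            return False


def backend_context(ca_file: str) -> ssl.SSLContext:
    """Client side: trusts only the CA in ca_file."""
    context = ssl.SSLContext(ssl.PROTOCOL_TLS_CLIENT)
    context.load_verify_locations(cafile=ca_file)
    return context


def proxy_context(cert_file: str, key_file: str) -> ssl.SSLContext:
    """Server side: presents the certificate and holds the private key."""
    context = ssl.SSLContext(ssl.PROTOCOL_TLS_SERVER)
    context.load_cert_chain(cert_file, key_file)
    return context


def relay(src: InnerTlsEndpoint, dst: InnerTlsEndpoint) -> bytes:
    """Copy TLS records without any key; return what crossed the wire."""
    data = src.outgoing.read()
    dst.incoming.write(data)
    return data


def send_request(backend: InnerTlsEndpoint, proxy: InnerTlsEndpoint,
                 payload: bytes) -> tuple[bytes, bytes]:
    """Return (bytes the relay saw, bytes the proxy decrypted)."""
    while True:
        backend_done = backend.handshake_step()
        relay(backend, proxy)
        proxy_done = proxy.handshake_step()
        relay(proxy, backend)
        if backend_done and proxy_done:
            break
    # Assumption: the payload is small enough to fit in one TLS record.
    backend.tls.write(payload)
    on_wire = relay(backend, proxy)
    return on_wire, proxy.tls.read(len(payload))
```

Given a CA file and a matching server certificate and key, the first value `send_request` returns is an encrypted record and the second is the original payload. If the certificate is not signed by the trusted CA, the handshake raises an error and the payload is never sent.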

```mermaid
sequenceDiagram
  accTitle: How a request reaches an MCP server through a tunnel
  accDescr: cloudflared, the proxy, and the upstream MCP server run inside your network. cloudflared opens an outbound connection on port 7844 to the tunnel edge on the Cloudflare network. The connection stays open, and no inbound port is opened. The Anthropic backend sends an MCP request to the tunnel edge over outer mTLS. The edge carries it over the open connection to cloudflared, which passes it to the proxy on localhost:8080. Inner TLS spans the Anthropic backend to the proxy and terminates at the proxy. The proxy routes the request by hostname to the upstream MCP server. The response returns along the same path, reversed.
  participant A as Anthropic<br/>backend
  participant E as Tunnel edge<br/>(Cloudflare network)
  participant C as cloudflared
  participant P as Proxy
  participant M as Upstream<br/>MCP server

  note over C,M: Inside your network

  C->>E: 1. Outbound connection (port 7844)
  note over C,E: Connection stays open.<br/>No inbound port is opened.

  A->>E: 2. MCP request (outer mTLS)
  E->>C: carried over the open connection
  C->>P: localhost:8080
  note over A,P: Inner TLS spans Anthropic backend to proxy.<br/>Terminates at the proxy.
  P->>M: 3. Route by hostname
  M-->>P: response
  P-->>A: response (same path, reversed)
```
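
Step 3 of the diagram combines two proxy duties: mapping a subdomain of the tunnel domain to an upstream MCP server, and validating that the upstream IP falls within an allowed range. The following is a minimal sketch of that logic. The domain, route table, allowed range, and `route` function are hypothetical and do not reflect the proxy’s configuration schema, and upstreams are given as literal IPs to leave DNS resolution out.

```python
import ipaddress

# Hypothetical values for illustration only.
TUNNEL_DOMAIN = "tunnel.example.com"
ALLOWED_RANGE = ipaddress.ip_network("10.0.0.0/8")
ROUTES = {
    "wiki": ("10.0.1.20", 8000),
    "tickets": ("10.0.2.15", 9000),
    "misconfigured": ("203.0.113.5", 8000),  # outside the allowed range
}


def route(hostname: str) -> tuple[str, int]:
    """Hypothetical helper: return the upstream (ip, port) for a hostname."""
    host = hostname.lower().rstrip(".")
    suffix = "." + TUNNEL_DOMAIN
    if not host.endswith(suffix):
        raise LookupError(f"{hostname} is not under the tunnel domain")

    # Each upstream is exposed as one subdomain.
    upstream = ROUTES.get(host[: -len(suffix)])
    if upstream is None:
        raise LookupError(f"no upstream configured for {hostname}")

    # Refuse to forward to an address outside the allowed range.
    if ipaddress.ip_address(upstream[0]) not in ALLOWED_RANGE:
        raise PermissionError(f"upstream {upstream[0]} is not allowed")
    return upstream
```

In this sketch the range check runs after the lookup, so a matching route entry is still rejected when it points outside the allowed range.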

## See also

* [MCP tunnels on Claude Platform](https://platform.claude.com/docs/en/agents-and-tools/mcp-tunnels/claude-platform/overview) for the security model and shared-responsibility table
* [MCP tunnels reference](https://platform.claude.com/docs/en/agents-and-tools/mcp-tunnels/reference) for proxy configuration fields, certificate requirements, and the setup component