---
title: MCP tunnels reference for Claude Platform
url: https://platform.claude.com/docs/en/agents-and-tools/mcp-tunnels/reference
description: Proxy configuration fields, the Tunnels REST API, certificate requirements, and the setup component.
---

<Note>
  MCP tunnels on Claude Platform are in research preview. [Request access](https://claude.com/form/mcp-tunnels) to try them. For Claude Enterprise, see [MCP tunnels in Claude Enterprise](https://platform.claude.com/docs/en/agents-and-tools/mcp-tunnels/claude-enterprise/overview).
</Note>

## Proxy configuration

The [MCP tunnel proxy](https://platform.claude.com/docs/en/agents-and-tools/mcp-tunnels/concepts#components) reads its configuration from `/etc/mcp-gateway/config.yaml` (Compose) or the rendered ConfigMap (Helm, populated from `gateway.config.*`).

| Field | Description | Default |
| ----- | ----- | ----- |
| `listen_addr` | Address and port to listen on. | Required |
| `log_level` | Logging verbosity: `debug`, `info`, `warn`, or `error`. | `info` |
| `shutdown_timeout` | How long to wait for in-flight requests during graceful shutdown. | `30s` |
| `tunnel_domain` | Base domain assigned to the tunnel. When set, route lookup strips this suffix from incoming hostnames so `routes` keys can be bare subdomains (`wiki`). When empty, `routes` keys must be exact full hostnames. | Required when `routes` keys are bare subdomains |
| `tls.cert_file` | Path to the server TLS certificate. | Required |
| `tls.key_file` | Path to the server TLS private key. | Required |
| `routes` | Map of subdomain or full hostname to upstream URL. See [Route matching](https://platform.claude.com/docs/en/agents-and-tools/mcp-tunnels/reference#route-matching). | Required |
| `upstream.allowed_ips` | IPv4 CIDR ranges or single addresses the proxy is allowed to connect to. Mutually exclusive with `upstream.disable_ip_validation`. | RFC 1918 private ranges |
| `upstream.disable_ip_validation` | Disable upstream IP validation entirely. Mutually exclusive with `upstream.allowed_ips`. | `false` |
| `upstream.tls.ca_file` | CA bundle for validating upstream TLS. | None |
| `upstream.tls.include_system_cas` | Also trust the system CA bundle for upstream TLS. | `false` |
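
The following sketch models how the two upstream IP fields could interact, which can help you check an address before deploying. It is not the proxy's implementation: `upstream_ip_allowed` is a hypothetical helper, and it assumes that an explicit `allowed_ips` list replaces the default ranges rather than extending them.

```python
import ipaddress

# The three private IPv4 ranges defined by RFC 1918 (the documented default).
RFC1918 = ["10.0.0.0/8", "172.16.0.0/12", "192.168.0.0/16"]


def upstream_ip_allowed(ip, allowed_ips=None, disable_ip_validation=False):
    """Hypothetical helper: report whether an upstream IPv4 address passes validation."""
    if allowed_ips and disable_ip_validation:
        raise ValueError("allowed_ips and disable_ip_validation are mutually exclusive")
    if disable_ip_validation:
        return True

    addr = ipaddress.IPv4Address(ip)
    # Assumption: an explicit list replaces the defaults.
    # A single address such as "203.0.113.7" parses as a /32 network.
    entries = allowed_ips or RFC1918
    return any(addr in ipaddress.IPv4Network(e, strict=False) for e in entries)


print(upstream_ip_allowed("10.1.2.3"))                      # True
print(upstream_ip_allowed("127.0.0.1"))                     # False
print(upstream_ip_allowed("203.0.113.7", ["203.0.113.7"]))  # True
```

Loopback addresses are not part of RFC 1918, so in this model an upstream on `127.0.0.1` needs an explicit entry.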

For `https://` upstream routes, set at least one of `upstream.tls.ca_file` or `upstream.tls.include_system_cas`; otherwise the proxy has no trust anchor for the upstream certificate.
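
As a minimal sketch, the rule can be checked against a parsed configuration before you roll it out. The example assumes that dotted field names such as `upstream.tls.ca_file` map to nested keys. The port, domain, file paths, upstream hosts, and the `missing_trust_anchor` helper are all hypothetical.

```python
from urllib.parse import urlsplit

# Hypothetical configuration; every value below is a placeholder.
# Assumption: dotted field names correspond to nested keys.
config = {
    "listen_addr": ":8443",
    "tunnel_domain": "tunnel.example.com",
    "tls": {"cert_file": "/certs/server.crt", "key_file": "/certs/server.key"},
    "routes": {
        "wiki": "http://wiki-mcp:8080",
        "tickets": "https://tickets-mcp:8443",
    },
    "upstream": {"tls": {"ca_file": "/certs/upstream-ca.pem"}},
}


def missing_trust_anchor(cfg):
    """Hypothetical helper: True if an https:// route has no CA source configured."""
    uses_https = any(urlsplit(url).scheme == "https" for url in cfg["routes"].values())
    tls = cfg.get("upstream", {}).get("tls", {})
    has_anchor = bool(tls.get("ca_file")) or bool(tls.get("include_system_cas"))
    return uses_https and not has_anchor


print(missing_trust_anchor(config))  # False
```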

### Route matching

`routes` is a flat string map (`map[string]string`), not a list. The proxy looks up the incoming hostname by exact match first, then by stripping the `tunnel_domain` suffix and matching the remaining subdomain. The match considers only the hostname; the request path and query string are forwarded to the [upstream MCP server](https://platform.claude.com/docs/en/agents-and-tools/mcp-tunnels/concepts#components) unchanged.
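
The two-step lookup can be sketched as follows. This is an illustration rather than the proxy's source: the helper names, domain, and upstream hosts are hypothetical, and details such as case handling are left out.

```python
def resolve_route(hostname, routes, tunnel_domain=""):
    """Hypothetical helper: return the upstream for a hostname, or None if unmatched."""
    # Step 1: exact match on the full hostname.
    if hostname in routes:
        return routes[hostname]
    # Step 2: strip ".<tunnel_domain>" and match the remaining subdomain.
    suffix = "." + tunnel_domain
    if tunnel_domain and hostname.endswith(suffix):
        return routes.get(hostname[: -len(suffix)])
    return None


def forward_url(hostname, path_and_query, routes, tunnel_domain=""):
    """Hypothetical helper: append the unchanged path and query to the upstream."""
    upstream = resolve_route(hostname, routes, tunnel_domain)
    return None if upstream is None else upstream + path_and_query


# Placeholder routes: one bare subdomain key and one full hostname key.
routes = {
    "wiki": "http://wiki-mcp:8080",
    "docs.tunnel.example.com": "http://docs-mcp:9000",
}

print(forward_url("wiki.tunnel.example.com", "/mcp?v=1", routes, "tunnel.example.com"))
# http://wiki-mcp:8080/mcp?v=1
```

Because the exact match runs first, a full-hostname key takes precedence over a bare-subdomain key for the same host.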

Each upstream value must have exactly the form `scheme://host:port`, and the port is mandatory. A value that includes a path is rejected at config load with `invalid upstream (must be scheme://host:port)`.
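
A rough pre-deployment check for this format might look like the sketch below. `validate_upstream` is a hypothetical helper. It rejects any value that is not exactly `scheme://host:port`, and it reuses the documented error text for every failure.

```python
from urllib.parse import urlsplit


def validate_upstream(value):
    """Hypothetical helper: raise ValueError unless value is scheme://host:port."""
    parts = urlsplit(value)
    try:
        port = parts.port  # Raises ValueError for non-numeric or out-of-range ports.
    except ValueError:
        port = None

    # Rebuilding the value from scheme and netloc drops any path, query, or fragment,
    # so a mismatch means the input had extra components.
    rebuilt = f"{parts.scheme}://{parts.netloc}"
    valid = (
        bool(parts.scheme)
        and bool(parts.hostname)
        and port is not None
        and "@" not in parts.netloc  # Credentials are not part of scheme://host:port.
        and value.lower() == rebuilt.lower()
    )
    if not valid:
        raise ValueError("invalid upstream (must be scheme://host:port)")
    return value


validate_upstream("http://wiki-mcp:8080")  # Placeholder host; passes the check.
```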

## Tunnels API

The Tunnels REST API lives at `/v1/tunnels` and supports creating, listing, and archiving tunnels, registering CA certificates, and revealing or rotating the tunnel token. See the [Tunnels API reference](https://platform.claude.com/docs/en/api/beta/tunnels/list) for all endpoints, request and response schemas, and examples.

<Note>
  The previous Admin API surface at `/v1/organizations/tunnels` (beta header `mcp-tunnels-2026-05-19`, scope `org:manage_tunnels`) continues to work during a migration window and remains documented in the [Admin API reference](https://platform.claude.com/docs/en/api/beta/organization/mcp_tunnels) with a deprecation notice. To migrate, update the path to `/v1/tunnels`, the beta header to `mcp-tunnels-2026-06-22`, and your Workload Identity Federation (WIF) token scope to `workspace:manage_tunnels`.
</Note>

All MCP tunnels endpoints require an access token that carries the `workspace:manage_tunnels` scope and is obtained through [Workload Identity Federation](https://platform.claude.com/docs/en/manage-claude/workload-identity-federation). Admin API keys are not accepted.

The token and headers in this section are for Claude Platform. A tunnel in Claude Enterprise has its own [tunnel credentials](https://platform.claude.com/docs/en/agents-and-tools/mcp-tunnels/claude-enterprise/limits#tunnel-credentials).

Every request must include these headers:

| Header | Value |
| ----- | ----- |
| `Authorization` | `Bearer <token>` (the WIF-exchanged token) |
| `anthropic-version` | `2026-10-21` |
| `anthropic-beta` | `mcp-tunnels-2026-06-22` |
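
The sketch below attaches these headers to a request using only the standard library. The header values come from the table. The base URL, the use of `GET /v1/tunnels` to list tunnels, and the helper names are assumptions; confirm them against the Tunnels API reference.

```python
import json
import urllib.request

BASE_URL = "https://api.anthropic.com"  # Assumption: replace with your Claude API base URL.


def tunnels_request(token, path="/v1/tunnels", method="GET"):
    """Hypothetical helper: build (but do not send) a request with the required headers."""
    return urllib.request.Request(
        BASE_URL + path,
        method=method,
        headers={
            "Authorization": f"Bearer {token}",  # The WIF-exchanged token.
            "anthropic-version": "2026-10-21",
            "anthropic-beta": "mcp-tunnels-2026-06-22",
        },
    )


def list_tunnels(token):
    """Hypothetical helper. Assumption: GET /v1/tunnels returns a JSON body."""
    with urllib.request.urlopen(tunnels_request(token), timeout=30) as response:
        return json.load(response)
```

Keeping request construction separate from sending lets you reuse the same headers for every tunnels endpoint.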

## Certificate requirements

The [setup component](https://platform.claude.com/docs/en/agents-and-tools/mcp-tunnels/concepts#components) generates compliant certificates automatically. These requirements apply only if you issue certificates through your own PKI.

### CA certificate

Upload the CA certificate with `POST /v1/tunnels/{tunnel_id}/certificates`. A tunnel can hold up to two active CA certificates at a time, which allows zero-downtime rotation. Each CA certificate must meet these requirements:

* PEM-encoded, single certificate, up to 8 kB.
* `BasicConstraints` extension present with `CA:TRUE`, marked critical.
* `SubjectKeyIdentifier` extension present.
* `KeyUsage` includes `keyCertSign`.
* Within its validity period.
* RSA 2048-bit or larger, or ECDSA P-256 or larger, with a SHA-256 or stronger signature.
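
One way to produce a self-signed CA intended to satisfy this list is to drive the OpenSSL CLI, as in the sketch below. It assumes OpenSSL 1.1.1 or later is on your `PATH`. The common name, file names, validity period, and helper names are hypothetical, and this is not how the setup component is necessarily implemented.

```python
import subprocess
from pathlib import Path

# OpenSSL config with the extensions the list requires. The CN is a placeholder.
CA_CONFIG = """\
[req]
distinguished_name = dn
prompt = no
[dn]
CN = Example Tunnel CA
[v3_ca]
basicConstraints = critical, CA:TRUE
keyUsage = critical, keyCertSign
subjectKeyIdentifier = hash
"""


def ca_command(workdir, days=1825):
    """Hypothetical helper: argv for an ECDSA P-256 CA with a SHA-256 signature."""
    d = Path(workdir)
    return [
        "openssl", "req", "-x509", "-new",
        "-newkey", "ec", "-pkeyopt", "ec_paramgen_curve:prime256v1",
        "-nodes",  # Writes the private key unencrypted; protect the file.
        "-sha256", "-days", str(days),
        "-config", str(d / "ca.cnf"), "-extensions", "v3_ca",
        "-keyout", str(d / "ca.key"), "-out", str(d / "ca.crt"),
    ]


def issue_ca(workdir):
    """Hypothetical helper: write the config, then run OpenSSL to create ca.crt."""
    Path(workdir, "ca.cnf").write_text(CA_CONFIG)
    subprocess.run(ca_command(workdir), check=True)
```

Passing a dedicated config file keeps extensions from the system-wide `openssl.cnf` out of the certificate.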

### Server certificate

The proxy presents the server certificate during [inner TLS](https://platform.claude.com/docs/en/agents-and-tools/mcp-tunnels/concepts#components). It must meet these requirements:

* Signed directly by a registered CA (no intermediates).
* `AuthorityKeyIdentifier` extension present and matching the CA’s `SubjectKeyIdentifier`.
* Subject Alternative Name includes a DNS name matching `<route>.<tunnel-domain>`. A wildcard `*.<tunnel-domain>` covers all routes.
* If the `ExtendedKeyUsage` extension is present, it includes `serverAuth`.
* Within its validity period.
* RSA 2048-bit or larger, or ECDSA P-256 or larger, with a SHA-256 or stronger signature.

The setup component generates an ECDSA P-256 CA with 5-year validity and an RSA 4096-bit server certificate with a wildcard SAN and 90-day validity.
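
If you run your own PKI, a server certificate with the same key size, SAN, and validity could be issued roughly as follows. The sketch assumes the OpenSSL CLI is available and that you already hold the certificate and private key of a registered CA. File names, the subject, and helper names are hypothetical.

```python
import subprocess
from pathlib import Path


def server_extensions(tunnel_domain):
    """Hypothetical helper: X.509 extensions for a wildcard server certificate."""
    return (
        "basicConstraints = CA:FALSE\n"
        "authorityKeyIdentifier = keyid:always\n"  # Taken from the CA's SubjectKeyIdentifier.
        f"subjectAltName = DNS:*.{tunnel_domain}\n"
        "extendedKeyUsage = serverAuth\n"
    )


def server_commands(ca_cert, ca_key, workdir, days=90):
    """Hypothetical helper: argv lists to create a CSR and sign it directly with the CA."""
    d = Path(workdir)
    make_csr = [
        "openssl", "req", "-new", "-newkey", "rsa:4096",
        "-nodes",  # Writes the private key unencrypted; protect the file.
        "-subj", "/CN=mcp-tunnel-server",  # Placeholder; the SAN carries the hostnames.
        "-keyout", str(d / "server.key"), "-out", str(d / "server.csr"),
    ]
    sign_csr = [
        "openssl", "x509", "-req", "-in", str(d / "server.csr"),
        "-CA", ca_cert, "-CAkey", ca_key, "-CAcreateserial",
        "-sha256", "-days", str(days),
        "-extfile", str(d / "server.ext"), "-out", str(d / "server.crt"),
    ]
    return [make_csr, sign_csr]


def issue_server_cert(tunnel_domain, ca_cert, ca_key, workdir):
    """Hypothetical helper: write the extension file, then run both OpenSSL steps."""
    Path(workdir, "server.ext").write_text(server_extensions(tunnel_domain))
    for cmd in server_commands(ca_cert, ca_key, workdir):
        subprocess.run(cmd, check=True)
```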

## Setup component

The setup component ships inside the `mcp-proxy` image as the `setup` binary. Run it with `docker compose run --rm setup <subcommand>` (Compose) or rely on the chart’s hooks and CronJobs (Helm).

### `setup init`

Attaches to an existing tunnel (or creates one when no tunnel ID is supplied), then generates a CA and server certificate, registers the CA, retrieves the tunnel token, and writes the results to the `--output` destination.

| Flag | Description | Default |
| ----- | ----- | ----- |
| `--api-url` | Claude API base URL. Also read from `API_URL`. | Required |
| `--tunnel-id` | Tunnel ID to attach to (`tnl_...`). Also read from `TUNNEL_ID`. When omitted, the first run creates a new tunnel, and re-runs reuse the tunnel ID already stored in the output. | None (create a tunnel) |
| `--output` | Output destination: `dir:/path` or `k8s-secret:NAME`. The Helm chart passes `k8s-secret:<release>`. | `k8s-secret:mcp-tunnel` (auto-detected when running in a Kubernetes pod; required otherwise) |
| `--cert-duration` | Server certificate validity period. | `2160h` (90 days) |
| `--token-version` | Change-detection string. A new value triggers token rotation on re-run. The Helm chart and the Compose example both pass `1` as the initial value. | None |
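
To show how these flags combine under Compose, the sketch below assembles the command line without running it. The `setup_init_command` helper is hypothetical.

```python
import shlex


def setup_init_command(api_url, output, token_version, tunnel_id=None):
    """Hypothetical helper: argv for running `setup init` through Docker Compose."""
    cmd = [
        "docker", "compose", "run", "--rm", "setup", "init",
        f"--api-url={api_url}",
        f"--output={output}",
        f"--token-version={token_version}",
    ]
    # Omit --tunnel-id to create a tunnel or reuse the ID stored in the output.
    if tunnel_id:
        cmd.append(f"--tunnel-id={tunnel_id}")
    return cmd


first_run = setup_init_command("https://api.anthropic.com", "dir:/data", 1)
# Same output, new version string: this re-run rotates the tunnel token.
rotate = setup_init_command("https://api.anthropic.com", "dir:/data", 2)

print(shlex.join(first_run))
print(shlex.join(rotate))
```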

The command authenticates through [Workload Identity Federation](https://platform.claude.com/docs/en/manage-claude/workload-identity-federation). It reads `ANTHROPIC_FEDERATION_RULE_ID`, `ANTHROPIC_ORGANIZATION_ID`, `ANTHROPIC_WORKSPACE_ID` (optional), and exactly one of `ANTHROPIC_IDENTITY_TOKEN_FILE` or `ANTHROPIC_IDENTITY_TOKEN`. The setup component derives the service account from the federation rule, so it does not require `ANTHROPIC_SERVICE_ACCOUNT_ID`. See the [WIF reference](https://platform.claude.com/docs/en/manage-claude/wif-reference) for the current semantics of these variables.
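
A preflight check for these variables might look like the following sketch. `wif_env_problems` and its messages are hypothetical.

```python
import os

REQUIRED = ("ANTHROPIC_FEDERATION_RULE_ID", "ANTHROPIC_ORGANIZATION_ID")
IDENTITY = ("ANTHROPIC_IDENTITY_TOKEN_FILE", "ANTHROPIC_IDENTITY_TOKEN")


def wif_env_problems(env):
    """Hypothetical helper: list problems with the WIF environment (empty if none)."""
    problems = [f"{name} is not set" for name in REQUIRED if name not in env]
    # ANTHROPIC_WORKSPACE_ID is optional, so it is not checked.
    if sum(name in env for name in IDENTITY) != 1:
        problems.append("set exactly one of " + " or ".join(IDENTITY))
    return problems


for problem in wif_env_problems(os.environ):
    print(problem)
```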

### `setup renew-cert`

Issues a new server certificate signed by the stored CA. Makes no API calls.

| Flag | Description | Default |
| ----- | ----- | ----- |
| `--output` | Output destination: `dir:/path` or `k8s-secret:NAME`. The Helm chart passes `k8s-secret:<release>`. | `k8s-secret:mcp-tunnel` (auto-detected when running in a Kubernetes pod; required otherwise) |
| `--cert-duration` | New certificate validity period. | `2160h` (90 days) |
| `--renew-before` | Skip renewal if the existing certificate has more than this duration remaining. | `0` (always renew) |

Setting `--renew-before=720h` makes the command a no-op when more than 30 days of validity remain, so it’s safe to run on a fixed schedule.
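
The renewal decision can be modeled with the sketch below, which shows when a daily schedule would first renew a default 90-day certificate. `should_renew` and the issue date are hypothetical, and the sketch only mirrors the behavior described in the table.

```python
from datetime import datetime, timedelta, timezone


def should_renew(not_after, now, renew_before=timedelta(0)):
    """Hypothetical helper: True if the certificate should be reissued now."""
    if renew_before == timedelta(0):
        return True  # The default of 0 means "always renew".
    # Skip only when more than renew_before of validity remains.
    return not_after - now <= renew_before


issued = datetime(2026, 1, 1, tzinfo=timezone.utc)  # Placeholder issue time.
not_after = issued + timedelta(hours=2160)          # Default --cert-duration (90 days).
threshold = timedelta(hours=720)                    # --renew-before=720h (30 days).

first_renewal_day = next(
    day
    for day in range(91)
    if should_renew(not_after, issued + timedelta(days=day), threshold)
)
print(first_renewal_day)  # 60
```

With these values, scheduled runs are no-ops for the first 60 days, leaving a 30-day window in which a failed renewal can be retried before the certificate expires.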