---
title: MCP tunnels security on Claude Platform
url: https://platform.claude.com/docs/en/agents-and-tools/mcp-tunnels/security
description: Hardening guidance, credential rotation, breach response, and teardown for MCP tunnel deployments.
---

<Note>
  MCP tunnels on Claude Platform are in research preview. [Request access](https://claude.com/form/mcp-tunnels) to try them. For Claude Enterprise, see [MCP tunnels in Claude Enterprise](https://platform.claude.com/docs/en/agents-and-tools/mcp-tunnels/claude-enterprise/overview).
</Note>

The tunnel architecture provides strong defaults (outbound-only connectivity, end-to-end encryption, and IP validation), but the overall security of your [tunnel stack](https://platform.claude.com/docs/en/agents-and-tools/mcp-tunnels/concepts#components) also depends on how you configure and operate it. This page covers how to harden a tunnel, respond to a suspected breach, and decommission a tunnel.

Claude Enterprise has its own steps for these tasks. See [Track expiry dates](https://platform.claude.com/docs/en/agents-and-tools/mcp-tunnels/claude-enterprise/maintain#track-expiry-dates), [Respond to a compromised MCP tunnel in Claude Enterprise](https://platform.claude.com/docs/en/agents-and-tools/mcp-tunnels/claude-enterprise/respond-to-a-compromise), and [Remove an MCP tunnel in Claude Enterprise](https://platform.claude.com/docs/en/agents-and-tools/mcp-tunnels/claude-enterprise/remove-a-tunnel).

## Best practices

* **Require OAuth on every MCP server.** Configure each [upstream MCP server](https://platform.claude.com/docs/en/agents-and-tools/mcp-tunnels/concepts#components) to require OAuth as described in the [MCP authorization spec](https://modelcontextprotocol.io/specification/2025-11-25/basic/authorization). OAuth provides defense in depth on top of the tunnel’s transport authentication and allows user-level authorization at the data layer.
* **Enable SSO for your organization.** Tunnels, federation rules, and service accounts are managed in the Claude Console. Single sign-on (SSO) enforces your identity provider’s session controls on the admins who can change those resources.
* **Restrict `upstream.allowed_ips`.** Use the smallest CIDR ranges that cover your MCP servers. This setting is the [proxy](https://platform.claude.com/docs/en/agents-and-tools/mcp-tunnels/concepts#components)’s primary defense against server-side request forgery (SSRF).
* **Monitor logs.** Alert on warnings, errors, and unusual traffic patterns from the tunnel stack.
* **Rotate credentials.** Rotate the server certificate and tunnel token on a regular schedule, and rotate both immediately if you suspect a compromise.
* **Keep images updated.** Track new proxy releases and pin images by SHA-256 digest.
* **Limit network reach.** The proxy and [cloudflared](https://platform.claude.com/docs/en/agents-and-tools/mcp-tunnels/concepts#components) should be able to reach only the destinations listed in the [network requirements](https://platform.claude.com/docs/en/agents-and-tools/mcp-tunnels/claude-platform/overview#network-requirements). Enforce this with a NetworkPolicy (Kubernetes) or host firewall rules (Compose).
* **Limit MCP server scope.** Each server should expose only the tools and data required for its purpose.
* **Protect credentials at rest.** Apply your organization’s secrets-management practices to private keys and tunnel tokens.
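
Some of these practices can be checked on a schedule. The following is a minimal sketch of three such checks: overly broad `upstream.allowed_ips` ranges, images that aren't pinned by digest, and a server certificate that is close to expiry. The function names, the `/24` threshold, and the 30-day window are illustrative assumptions, not part of the tunnel stack.

```bash
# Hypothetical helper: read IPv4 CIDRs (one per line) from stdin and print
# those broader than the given prefix length (assumed default: /24).
broad_cidrs() {
  awk -F/ -v min="${1:-24}" 'NF == 2 && $2 + 0 < min + 0'
}

# Hypothetical helper: print each single-line `image:` entry in a YAML file
# that does not contain a SHA-256 digest.
unpinned_images() {
  grep -E '^[[:space:]]*(-[[:space:]]+)?image:' "$1" |
    grep -Ev '@sha256:[0-9a-f]{64}' || true
}

# Hypothetical helper: succeed if the PEM certificate expires within the given
# number of days (assumed default: 30). An unreadable file also counts as
# expiring, so a wrong path raises an alert instead of passing silently.
cert_expiring() {
  ! openssl x509 -in "$1" -noout -checkend "$(( ${2:-30} * 86400 ))" >/dev/null
}
```

For Docker Compose, run `unpinned_images docker-compose.yaml`. For Helm, save the output of `helm get manifest mcp-tunnel -n mcp-tunnel` to a file and check that file instead. Empty output from `broad_cidrs` and `unpinned_images` means nothing was flagged.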
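
To limit network reach on Kubernetes, one option is an egress NetworkPolicy that selects every pod in the namespace, which blocks any outbound traffic it doesn't explicitly allow. This sketch assumes the stack runs in the `mcp-tunnel` namespace, cluster DNS runs in `kube-system`, and your network plugin enforces NetworkPolicy. The function name, policy name, and arguments are hypothetical; take the real destinations and ports from the network requirements.

```bash
# Hypothetical helper: print an egress-only NetworkPolicy for the tunnel stack.
# Arguments (all placeholders you supply): tunnel edge CIDR, edge port,
# upstream MCP server CIDR, MCP server port.
egress_policy() {
  local edge_cidr="$1" edge_port="$2" mcp_cidr="$3" mcp_port="$4"
  cat <<EOF
apiVersion: networking.k8s.io/v1
kind: NetworkPolicy
metadata:
  name: mcp-tunnel-egress
  namespace: mcp-tunnel
spec:
  podSelector: {}
  policyTypes:
    - Egress
  egress:
    # Traffic between pods in the same namespace.
    - to:
        - podSelector: {}
    # Cluster DNS (assumed to run in kube-system).
    - to:
        - namespaceSelector:
            matchLabels:
              kubernetes.io/metadata.name: kube-system
      ports:
        - protocol: UDP
          port: 53
        - protocol: TCP
          port: 53
    # Outbound tunnel connection (TCP and UDP assumed).
    - to:
        - ipBlock:
            cidr: ${edge_cidr}
      ports:
        - protocol: TCP
          port: ${edge_port}
        - protocol: UDP
          port: ${edge_port}
    # Upstream MCP servers.
    - to:
        - ipBlock:
            cidr: ${mcp_cidr}
      ports:
        - protocol: TCP
          port: ${mcp_port}
EOF
}
```

Add one rule for each remaining destination in the network requirements, then pipe the output to `kubectl apply --dry-run=server -f -` to validate it before applying. If your MCP servers run in the same cluster, match them with `namespaceSelector` or `podSelector` rather than `ipBlock`, because pod IPs change.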

## Respond to a suspected breach

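If you believe your tunnel token, TLS keys, or proxy host has been compromised, follow these steps. Stopping the stack removes its pods or containers along with their local logs, so first export any logs that you don't already collect elsewhere.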

<Steps>
  <Step title="Stop the tunnel stack">
    <Tabs>
      <Tab title="Helm">
        ```bash
        helm uninstall mcp-tunnel -n mcp-tunnel
        ```
      </Tab>

      <Tab title="Docker Compose">
        ```bash
        docker compose down --timeout 0
        ```
      </Tab>
    </Tabs>
  </Step>

  <Step title="Detach the upstream MCP servers">
    Remove the upstream MCP servers from any Managed Agent sessions that use them, and stop passing their URLs in the `mcp_servers` block of Messages API requests.
  </Step>

  <Step title="Archive the tunnel">
    Archiving invalidates the tunnel token and detaches the domain. In the Console, [archive the tunnel](https://platform.claude.com/docs/en/agents-and-tools/mcp-tunnels/console#archive-a-tunnel) from the **MCP tunnels** list. To archive over the API instead, see [Archive a tunnel](https://platform.claude.com/docs/en/api/beta/tunnels/archive).
  </Step>

  <Step title="Contact Anthropic">
    Report the suspected compromise to Anthropic support.
  </Step>

  <Step title="Rotate downstream credentials">
    Provision a new tunnel, and rotate any OAuth tokens that the affected MCP servers issued.
  </Step>

  <Step title="Review logs before restoring service">
    Before bringing the new tunnel online, inspect the proxy, cloudflared, and MCP server logs that cover the suspected compromise window.
  </Step>
</Steps>
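
The log review in the last step needs container logs that the first step can delete. The following sketch shows one way to save them before stopping the stack and then narrow them to the suspected window. The function names are hypothetical, and the filter assumes the log timestamps are in UTC.

```bash
# Hypothetical helper (Docker Compose): save timestamped logs to an
# owner-only file. Run it from the directory that holds docker-compose.yaml.
capture_compose_logs() (
  umask 077
  docker compose logs --no-color --timestamps > "$1"
)

# Hypothetical helper (Helm): save timestamped logs from every container in
# the mcp-tunnel namespace to an owner-only file.
capture_helm_logs() (
  umask 077
  for pod in $(kubectl -n mcp-tunnel get pods -o name); do
    kubectl -n mcp-tunnel logs "$pod" --all-containers --prefix --timestamps
  done > "$1"
)

# Hypothetical helper: print stdin lines whose first timestamp falls between
# two inclusive bounds written as YYYY-MM-DDTHH:MM:SS (assumed UTC).
# Timestamps in this format sort correctly as plain strings.
in_window() {
  awk -v from="$1" -v to="$2" '
    match($0, /[0-9][0-9][0-9][0-9]-[0-9][0-9]-[0-9][0-9]T[0-9][0-9]:[0-9][0-9]:[0-9][0-9]/) {
      ts = substr($0, RSTART, RLENGTH)
      if (ts >= from && ts <= to) print
    }'
}
```

For example, run `capture_compose_logs incident.log` before `docker compose down`, then pass `incident.log` to `in_window` on standard input. If the proxy host itself may be compromised, treat its local logs as untrusted and prefer copies that were already sent to a separate system.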

## Tear down a tunnel

Follow these steps to decommission a tunnel and remove all stored credentials.

<Steps>
  <Step title="Stop the tunnel stack">
    <Tabs>
      <Tab title="Helm">
        ```bash
        helm uninstall mcp-tunnel -n mcp-tunnel
        ```
      </Tab>

      <Tab title="Docker Compose">
        ```bash
        docker compose down
        ```
      </Tab>
    </Tabs>
  </Step>

  <Step title="Archive the tunnel">
    In the Console, [archive the tunnel](https://platform.claude.com/docs/en/agents-and-tools/mcp-tunnels/console#archive-a-tunnel) from the **MCP tunnels** list.
  </Step>

  <Step title="Remove stored credentials">
    <Tabs>
      <Tab title="Helm">
        With programmatic access, the setup component created a single Secret named after the release. Without programmatic access, you created `mcp-tunnel-token` and `mcp-tunnel-cert` yourself. Delete whichever apply:

        ```bash
        kubectl -n mcp-tunnel delete secret \
          mcp-tunnel mcp-tunnel-token mcp-tunnel-cert \
          --ignore-not-found
        ```
      </Tab>

      <Tab title="Docker Compose">
        Private keys and certificates are stored in `data/`. The tunnel token is stored in `data/tunnel-token` (programmatic flow) or in your shell environment (manual flow); in the manual flow, also unset the variable that holds it. The `config/` directory and `docker-compose.yaml` contain no secrets, so keep them if you plan to re-provision, or remove them as well. Run the following command from the directory that contains `data/`:

        ```bash
        sudo rm -rf data
        ```
      </Tab>
    </Tabs>
  </Step>
</Steps>
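
After completing these steps, you can confirm that no stored credentials remain. This minimal sketch reuses the Secret names and `data/` path from the steps above; the function names are hypothetical, and the name of the token variable is left as an argument because it depends on how you set it up.

```bash
# Hypothetical helper (Helm): print any tunnel Secret that still exists.
leftover_helm_secrets() {
  kubectl -n mcp-tunnel get secret \
    mcp-tunnel mcp-tunnel-token mcp-tunnel-cert \
    --ignore-not-found -o name
}

# Hypothetical helper (Docker Compose): print any leftover credential location.
# $1 is the project directory; $2 is the name of the exported variable that
# held the tunnel token (a placeholder you supply).
leftover_compose_credentials() {
  if [ -e "$1/data" ]; then
    echo "directory: $1/data"
  fi
  if printenv "$2" >/dev/null; then
    echo "variable: $2"
  fi
}
```

Empty output means nothing was found. These checks cover only the current cluster context, host, and shell session, so also look for copies in shell profiles, backups, or your secrets manager.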