---
title: Troubleshoot MCP tunnels on Claude Platform
url: https://platform.claude.com/docs/en/agents-and-tools/mcp-tunnels/troubleshooting
description: Diagnose connectivity, TLS, IP validation, and OAuth routing issues in a tunnel stack.
---

<Note>
  MCP tunnels on Claude Platform are in research preview. [Request access](https://claude.com/form/mcp-tunnels) to try them. For Claude Enterprise, see [MCP tunnels in Claude Enterprise](https://platform.claude.com/docs/en/agents-and-tools/mcp-tunnels/claude-enterprise/overview).
</Note>

A request through the tunnel can fail at any of three layers. Diagnose them in order: first the outbound connection to the [tunnel edge](https://platform.claude.com/docs/en/agents-and-tools/mcp-tunnels/concepts#components), then the [inner TLS](https://platform.claude.com/docs/en/agents-and-tools/mcp-tunnels/concepts#components) from Anthropic to your [proxy](https://platform.claude.com/docs/en/agents-and-tools/mcp-tunnels/concepts#components), and finally routing and IP validation toward the [upstream MCP server](https://platform.claude.com/docs/en/agents-and-tools/mcp-tunnels/concepts#components).

## Quick reference

| Symptom | Cause | Fix |
| ----- | ----- | ----- |
| Tunnel doesn’t appear in the agent MCP server picker | The picker only lists tunnels in the session’s workspace that have at least one active certificate. | Register a CA certificate, or open the session in the workspace the tunnel was created in. |
| Caller sees HTTP 500; [cloudflared](https://platform.claude.com/docs/en/agents-and-tools/mcp-tunnels/concepts#components) logs `No ingress rules were defined` | cloudflared has no local target. | Add `--url http://localhost:8080` and `network_mode: "service:mcp-proxy"` to the cloudflared service. |
| Proxy logs `no route for host` | `tunnel_domain` doesn’t match the assigned domain, or `config.yaml` was edited without restarting. | Set `tunnel_domain` to the exact domain shown on the tunnel detail page, then restart the proxy (`docker compose restart mcp-proxy`). |
| Proxy logs `IP validation failed: <ip> is not a private address` | Upstream MCP server resolves outside RFC1918. | See [Upstream IP validation](https://platform.claude.com/docs/en/agents-and-tools/mcp-tunnels/troubleshooting#upstream-ip-validation). |
| Proxy exits with `cannot unmarshal !!seq into map[string]string` | `routes` is a YAML list, but the proxy expects a map. | Use `routes: { name: http://host:port }`. |
| Proxy exits with `open /data/tls.key: permission denied` | The key is `0600`; the proxy container runs non-root. | `chmod 644 data/tls.key`. |
| `curl https://<proxy>:8080` fails with `wrong version number` | Expected; the listener is plaintext WebSocket, and TLS runs inside the WebSocket stream. | Verify through a [Managed Agent or the Messages API](https://platform.claude.com/docs/en/agents-and-tools/mcp-tunnels/claude-platform/overview#use-the-tunneled-mcp-servers) instead. |
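
To scan logs for the messages documented on this page, a small filter can map each one to the area to check. This is a minimal sketch: the `triage` function and its hint labels are hypothetical, and the usage line assumes your Compose services are named `cloudflared` and `mcp-proxy`.

```bash
# Hypothetical helper: reads logs on stdin, prints one hint per known message.
triage() {
  while IFS= read -r line || [ -n "$line" ]; do
    # Single quotes keep an interactive shell from expanding "!!".
    case "$line" in
      *'No ingress rules were defined'*) echo "cloudflared: no local target" ;;
      *'tls handshake failed'*)          echo "inner TLS: certificate rejected" ;;
      *'no route for host'*)             echo "routing: check tunnel_domain" ;;
      *'IP validation failed'*)          echo "routing: check upstream.allowed_ips" ;;
      *'cannot unmarshal !!seq'*)        echo "startup: routes must be a map" ;;
      *'tls.key: permission denied'*)    echo "startup: key unreadable by non-root proxy" ;;
    esac
  done | sort -u   # collapse repeated messages into one hint
}

# Usage (assumed Compose service names):
#   docker compose logs cloudflared mcp-proxy | triage
```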

The following sections cover failures that need more than a one-line fix.

## OAuth fails behind a source-IP allowlist

OAuth flows fail when your authorization server’s source-IP allowlist blocks Anthropic’s back end from reaching `/token`, `/register`, and the discovery endpoints. If you’d rather not allowlist Anthropic’s egress ranges, route these server-to-server OAuth calls through the tunnel and keep the browser-facing `/authorize` endpoint on your existing public hostname.

<Steps>
  <Step title="Add a proxy route for the authorization server">
    ```yaml
    routes:
      mcp: http://your-mcp-server:8080
      auth: http://your-auth-server:8080
    ```

    Restart the proxy after editing `routes` (`docker compose restart mcp-proxy` on Compose, `helm upgrade` on Helm).
  </Step>

  <Step title="Serve split-endpoint discovery metadata">
    Your authorization server’s `/.well-known/oauth-authorization-server` response should point `authorization_endpoint` at your existing allowlisted hostname and everything else at the tunnel:

    ```json
    {
      "issuer": "https://auth.<tunnel-domain>",
      "authorization_endpoint": "https://<your-allowlisted-host>/authorize",
      "token_endpoint": "https://auth.<tunnel-domain>/token",
      "registration_endpoint": "https://auth.<tunnel-domain>/register",
      "code_challenge_methods_supported": ["S256"]
    }
    ```
  </Step>

  <Step title="Point the MCP server at the tunnel issuer">
    Your MCP server’s `/.well-known/oauth-protected-resource` response should list the tunnel hostname as its authorization server, using exactly the same value as `issuer` in the previous step:

    ```json
    {
      "resource": "https://mcp.<tunnel-domain>",
      "authorization_servers": ["https://auth.<tunnel-domain>"]
    }
    ```
  </Step>
</Steps>

With this configuration, the user’s browser requests `/authorize` on your existing hostname (which your allowlist already includes), whereas Anthropic’s back end reaches `/token`, `/register`, and the discovery documents through the tunnel.
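
One way to confirm the split is to save both discovery documents and compare their fields. The following is a sketch, assuming the `auth` route name from the steps above; `json_field`, `check_split`, and the file names are hypothetical, and the `sed` extraction only handles simple JSON with unescaped string values.

```bash
# Hypothetical helper: print a string field (or an array's first string) from simple JSON.
json_field() {
  tr -d '\r\n' < "$1" |
    sed -n "s/.*\"$2\"[[:space:]]*:[[:space:]]*\[\{0,1\}[[:space:]]*\"\([^\"]*\)\".*/\1/p"
}

# Hypothetical helper. Args: auth-server metadata, protected-resource metadata, tunnel domain.
check_split() {
  as=$1 pr=$2 auth="https://auth.$3" rc=0

  # Server-to-server endpoints should use the tunnel hostname.
  for key in issuer token_endpoint registration_endpoint; do
    case "$(json_field "$as" "$key")" in
      "$auth"|"$auth"/*) ;;
      *) echo "$key is not on the tunnel"; rc=1 ;;
    esac
  done

  # The browser-facing endpoint should be present and off the tunnel.
  case "$(json_field "$as" authorization_endpoint)" in
    ""|"$auth"/*) echo "authorization_endpoint is missing or on the tunnel"; rc=1 ;;
  esac

  # The MCP server should advertise the same issuer.
  if [ "$(json_field "$pr" authorization_servers)" != "$(json_field "$as" issuer)" ]; then
    echo "authorization_servers does not match issuer"; rc=1
  fi
  return "$rc"
}

# Usage, from a host that can reach both upstreams directly:
#   curl -s http://your-auth-server:8080/.well-known/oauth-authorization-server > as.json
#   curl -s http://your-mcp-server:8080/.well-known/oauth-protected-resource > pr.json
#   check_split as.json pr.json '<tunnel-domain>'
```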

## Setup component authentication failures

The [setup component](https://platform.claude.com/docs/en/agents-and-tools/mcp-tunnels/concepts#components) (Helm Job or Compose `setup` service) authenticates to the Tunnels API by exchanging an OIDC JWT through your federation rule. When the exchange fails, see [Troubleshoot a failed exchange](https://platform.claude.com/docs/en/manage-claude/wif-reference#troubleshoot-a-failed-exchange) in the Workload Identity Federation reference; the failure modes (subject, audience, issuer, JWKS, lifetime) are the same.

Tunnels-specific causes:

* The chart’s default audience is `api.anthropic.com` (no scheme). If your rule’s audience is `https://api.anthropic.com`, set `api.wif.audience` to match.
* A `403` from the Tunnels API after a successful exchange means the rule’s scope doesn’t include `workspace:manage_tunnels`, or the rule’s service account isn’t a member of the tunnel’s workspace. Set the scope and add the service account to the workspace.
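
To check for an audience mismatch, you can decode the JWT payload and compare its `aud` claim with your rule. This is a minimal sketch, assuming you have a copy of the OIDC JWT and a `base64` that accepts `-d`; `jwt_payload` and `OIDC_JWT` are hypothetical names.

```bash
# Hypothetical helper: print a JWT's payload. It does not verify the signature.
jwt_payload() {
  # Take the second dot-separated segment and convert base64url to base64.
  seg=$(printf '%s' "$1" | cut -d. -f2 | tr '_-' '/+')
  # JWTs omit padding; restore it to a multiple of four characters.
  while [ $(( ${#seg} % 4 )) -ne 0 ]; do seg="${seg}="; done
  printf '%s' "$seg" | base64 -d
}

# Usage (OIDC_JWT is a hypothetical variable holding the token):
#   jwt_payload "$OIDC_JWT"
```

The output also shows the `iss`, `sub`, and `exp` claims, which correspond to the issuer, subject, and lifetime failure modes.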

On Helm, the setup component runs as a pre-install hook Job. On failure, the Job is left behind for inspection (`kubectl logs job/mcp-tunnel-setup -n mcp-tunnel`). Helm doesn’t manage hook resources, so `helm uninstall` leaves the Job in place; delete it yourself before retrying:

```bash
# Remove the failed release
helm uninstall mcp-tunnel -n mcp-tunnel
# Remove the leftover hook Job
kubectl -n mcp-tunnel delete job mcp-tunnel-setup
```

## Tunnel won’t connect

Check the cloudflared logs first. Common causes:

* The `TUNNEL_TOKEN` is missing, expired, or copied incorrectly.
* A firewall is blocking outbound TCP/UDP on port 7844 to the tunnel edge.

cloudflared might also log warnings about UDP receive buffer sizes; these are QUIC tuning hints, not errors.
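
Both common causes can be partly ruled out from the host that runs cloudflared. The following is a sketch, assuming a valid token contains no whitespace and that `nc` (netcat) with `-z` support is installed; `check_token`, `check_edge`, and `<edge-host>` are hypothetical placeholders.

```bash
# Hypothetical helper: catch an empty token or stray whitespace from copy and paste.
# Assumption: a valid token contains no whitespace. Expiry is not checked.
check_token() {
  case "$1" in
    "")            echo "TUNNEL_TOKEN is empty"; return 1 ;;
    *[[:space:]]*) echo "TUNNEL_TOKEN contains whitespace"; return 1 ;;
  esac
  echo "TUNNEL_TOKEN is set"
}

# Hypothetical helper: attempt a TCP connection to port 7844 with a 5-second timeout.
check_edge() {
  nc -z -w 5 "$1" 7844
}

# Usage:
#   check_token "${TUNNEL_TOKEN:-}"
#   check_edge '<edge-host>' && echo "TCP 7844 reachable"
```

A successful TCP probe says nothing about UDP, so review the firewall rule for UDP port 7844 separately.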

## Certificate errors

When Anthropic rejects the proxy’s certificate during inner TLS, the proxy logs `tls handshake failed`. Verify that:

* The server certificate has not expired.
* The certificate’s Subject Alternative Name matches `*.<tunnel-domain>`.
* The signing CA is registered with Anthropic for this tunnel.
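
These checks can be approximated locally with OpenSSL 1.1.1 or later. This is a minimal sketch: `check_cert` and the `data/tls.crt` and `data/ca.crt` paths are assumptions, and the last check only shows that the certificate verifies against your CA file, not that the CA is registered with Anthropic.

```bash
# Hypothetical helper. Args: server certificate, CA certificate, tunnel domain.
check_cert() {
  cert=$1 ca=$2 domain=$3 rc=0

  # -checkend 0 exits non-zero if the certificate has already expired.
  openssl x509 -in "$cert" -noout -checkend 0 >/dev/null ||
    { echo "certificate has expired"; rc=1; }

  # Split the SAN list into one entry per line and require an exact wildcard match.
  openssl x509 -in "$cert" -noout -ext subjectAltName | tr ',' '\n' |
    sed 's/^[[:space:]]*//' | grep -qxF "DNS:*.$domain" ||
    { echo "SAN does not include *.$domain"; rc=1; }

  # Verify the certificate with the CA file as a trust anchor.
  openssl verify -CAfile "$ca" "$cert" >/dev/null 2>&1 ||
    { echo "certificate does not verify against $ca"; rc=1; }

  return "$rc"
}

# Usage (assumed file paths):
#   check_cert data/tls.crt data/ca.crt '<tunnel-domain>'
```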

See the [certificate requirements](https://platform.claude.com/docs/en/agents-and-tools/mcp-tunnels/reference#certificate-requirements) for the full validation rules.

## Upstream IP validation

For SSRF protection, the proxy by default dials only addresses in the RFC1918 private ranges (`10.0.0.0/8`, `172.16.0.0/12`, `192.168.0.0/16`). Only IPv4 is supported for the proxy-to-upstream connection. (The cloudflared-to-edge egress range in [Network requirements](https://platform.claude.com/docs/en/agents-and-tools/mcp-tunnels/claude-platform/overview#network-requirements) applies to a different hop.)

If the proxy logs `IP validation failed: <ip> is not a private address`, the upstream hostname resolved outside that set. On Kubernetes, some managed distributions allocate the Service CIDR outside RFC1918; if `kubectl get svc kubernetes -n default -o jsonpath='{.spec.clusterIP}'` returns an address outside the private ranges, look up your cluster’s Service CIDR and add it to `upstream.allowed_ips`.
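
To see whether an address falls inside the default ranges, a pattern match is enough. This sketch mirrors the three ranges listed above rather than the proxy’s own code; `is_rfc1918` is a hypothetical name, and it assumes a well-formed dotted-quad IPv4 address.

```bash
# Hypothetical helper: succeed if the IPv4 address is in an RFC1918 range.
is_rfc1918() {
  case "$1" in
    10.*|192.168.*)                         return 0 ;;  # 10.0.0.0/8, 192.168.0.0/16
    172.1[6-9].*|172.2[0-9].*|172.3[01].*)  return 0 ;;  # 172.16.0.0/12 (172.16 to 172.31)
    *)                                      return 1 ;;
  esac
}

# Usage:
#   ip=$(kubectl get svc kubernetes -n default -o jsonpath='{.spec.clusterIP}')
#   is_rfc1918 "$ip" || echo "$ip is outside the default ranges"
```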

If the address is legitimate, add the narrowest covering CIDR to `upstream.allowed_ips`. Setting `allowed_ips` **replaces** the RFC1918 default rather than extending it, so include the private ranges your other upstream MCP servers use:

```yaml config/mcp-proxy.yaml
upstream:
  allowed_ips:
    - 10.0.0.0/8        # RFC1918 ranges, restated because allowed_ips replaces the default
    - 172.16.0.0/12
    - 192.168.0.0/16
    - 127.0.0.0/8       # loopback, for local testing only
```
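
Before restarting the proxy, you can confirm that a candidate CIDR covers the rejected address by comparing network prefixes. This is a sketch, assuming 64-bit shell arithmetic and IPv4 input; `ip_to_int`, `in_cidr`, and the `198.51.100.0/24` documentation range are illustrative only.

```bash
# Hypothetical helper: convert a dotted-quad IPv4 address to an integer.
ip_to_int() {
  IFS=. read -r a b c d <<EOF
$1
EOF
  echo $(( (a << 24) | (b << 16) | (c << 8) | d ))
}

# Hypothetical helper: succeed if address $1 is inside CIDR $2.
in_cidr() {
  host_bits=$(( 32 - ${2#*/} ))
  addr=$(ip_to_int "$1")
  net=$(ip_to_int "${2%/*}")
  # Drop the host bits from both values and compare the network prefixes.
  [ $(( addr >> host_bits )) -eq $(( net >> host_bits )) ]
}

# Usage with an illustrative address and range:
#   in_cidr 198.51.100.7 198.51.100.0/24 && echo "covered"
```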

<Warning>
  Avoid `0.0.0.0/0` outside local testing; it matches every IPv4 address and disables SSRF protection entirely.
</Warning>
