---
title: MCP tunnels in Claude Enterprise
url: https://platform.claude.com/docs/en/agents-and-tools/mcp-tunnels/claude-enterprise/overview
description: Let your organization's members use your private MCP servers from claude.ai.
---

In Claude Enterprise, an [MCP tunnel](https://platform.claude.com/docs/en/agents-and-tools/mcp-tunnels/overview) lets you add a private [Model Context Protocol (MCP)](https://claude.com/docs/connectors/building/mcp) server as a [custom connector](https://claude.com/docs/connectors/custom/add-unlisted#add-a-connector-by-url). To use the server from the Messages API or Claude Managed Agents, set up a separate [MCP tunnel on Claude Platform](https://platform.claude.com/docs/en/agents-and-tools/mcp-tunnels/claude-platform/overview).

If you already have a research preview tunnel in claude.ai, first read [Upgrading from research preview](https://platform.claude.com/docs/en/agents-and-tools/mcp-tunnels/claude-enterprise/migration#upgrading-from-research-preview). A tunnel is a research preview tunnel if its page shows a **Beta** badge or **Beta token**, or has no **Connect tokens** section.

## Get access to MCP tunnels

Anthropic turns on MCP tunnels for each organization separately. No one in your organization can turn them on in claude.ai. You need the Enterprise plan, and some compliance configurations [rule out tunnels](https://platform.claude.com/docs/en/agents-and-tools/mcp-tunnels/claude-enterprise/overview#availability).

The only way to get access is to ask your Anthropic account team. Include your organization ID from [**Organization settings > Organization and access**](https://claude.ai/admin-settings/organization).

On these pages, an Owner is a member with the Owner or Primary Owner role. After your organization has access, an Owner sees **Tunnels** in **Organization settings**. Organizations in the claude.ai research preview already have that page, but they still need to ask for access before they upgrade.

## How MCP tunnels work

To connect an MCP server, an Owner creates a tunnel and its tokens in claude.ai under [**Organization settings > Tunnels**](https://claude.ai/admin-settings/tunnels). Your infrastructure team uses the tokens to run the tunnel stack in your network: a few containers from Anthropic’s published images. The Owner then adds a connector under **Organization settings > Connectors**.

Each tunnel has a tunnel domain, such as `abc123.tunnel.anthropic.com`. The stack has a route to each MCP server. You give each route a name, which becomes a subdomain of the tunnel domain. The route points to the server’s internal HTTP or HTTPS URL. With the route name `docs` and the server’s path `/mcp`, the connector URL is `https://docs.abc123.tunnel.anthropic.com/mcp`.
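
The following minimal sketch shows how the route name, tunnel domain, and server path combine into a connector URL. The `connector_url` function is a hypothetical helper for illustration, not part of the tunnel stack.

```python
def connector_url(route_name: str, tunnel_domain: str, server_path: str) -> str:
    """Hypothetical helper: build the URL to enter for the connector."""
    # Ensure the path starts with exactly one slash.
    path = "/" + server_path.lstrip("/")
    # The route name becomes a subdomain of the tunnel domain.
    return f"https://{route_name}.{tunnel_domain}{path}"


print(connector_url("docs", "abc123.tunnel.anthropic.com", "/mcp"))
# https://docs.abc123.tunnel.anthropic.com/mcp
```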

An install is one deployment of the stack in a cluster or on a host. A typical install has three parts:

* **`tunnel-client`, the tunnel client:** Opens outbound connections to Anthropic with a connect token.
* **`mcp-proxy`, the proxy:** Matches each request’s hostname to a route.
* **`setup`, the setup component:** Creates the proxy’s server certificate and the certificate authority (CA) that signs it. It adds the CA to the tunnel with a setup token, so that Anthropic can verify the certificate. Scheduled runs renew the certificate.

The two tokens, the CA, and the server certificate are the [tunnel credentials](https://platform.claude.com/docs/en/agents-and-tools/mcp-tunnels/claude-enterprise/limits#tunnel-credentials).

```mermaid
sequenceDiagram
  accTitle: How a request from Claude reaches an MCP server through a tunnel
  accDescr: The tunnel client connects out from your network to Anthropic. Claude's request then passes through the tunnel client and the proxy to the MCP server. The response returns along the same path.
  participant A as Claude<br/>(at Anthropic)
  participant C as Tunnel client
  participant P as Proxy
  participant M as MCP server

  note over C,M: Inside your network
  C->>A: Connects out and<br/>stays connected
  note over A: A member uses<br/>the connector
  A->>C: Encrypted request
  C->>P: Encrypted request
  note over P: Decrypts the request,<br/>finds the docs route
  P->>M: Request
  M-->>P: Response
  P-->>C: Encrypted response
  C-->>A: Encrypted response
```
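
The step where the proxy finds the `docs` route can be sketched as a lookup on the request’s subdomain. This is an illustration of the idea, not the code or configuration format of `mcp-proxy`. The `find_route` function, the `tickets` route, and both internal URLs are hypothetical.

```python
from typing import Dict, Optional

TUNNEL_DOMAIN = "abc123.tunnel.anthropic.com"

# Hypothetical routes: route name -> the server's internal URL.
ROUTES = {
    "docs": "http://docs-mcp.internal:8080",
    "tickets": "https://tickets-mcp.internal",
}


def find_route(
    hostname: str, tunnel_domain: str, routes: Dict[str, str]
) -> Optional[str]:
    """Hypothetical helper: return the internal URL for a hostname, or None."""
    host = hostname.lower()  # Hostnames are case-insensitive.
    suffix = "." + tunnel_domain.lower()
    if not host.endswith(suffix):
        return None  # The hostname isn't under this tunnel's domain.
    route_name = host[: -len(suffix)]  # Keep only the subdomain part.
    return routes.get(route_name)


print(find_route("docs.abc123.tunnel.anthropic.com", TUNNEL_DOMAIN, ROUTES))
# http://docs-mcp.internal:8080
```

In this sketch, a hostname with no matching route name returns `None`, so only servers listed as routes can be selected.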

A tunnel serves only the organization that created it. TLS encrypts each request from Anthropic to the proxy, which decrypts it. If a route points to an `http://` URL, traffic from the proxy to the MCP server is unencrypted.
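
To see which servers receive unencrypted traffic from the proxy, you could check the scheme of each route’s URL. This minimal sketch assumes that you keep your routes as a name-to-URL mapping. The `unencrypted_routes` function, the `tickets` route, and both internal URLs are hypothetical.

```python
from typing import Dict, List
from urllib.parse import urlsplit


def unencrypted_routes(routes: Dict[str, str]) -> List[str]:
    """Hypothetical helper: list route names whose URL uses plain HTTP."""
    return sorted(
        name for name, url in routes.items() if urlsplit(url).scheme == "http"
    )


# Hypothetical routes: route name -> the server's internal URL.
example_routes = {
    "docs": "http://docs-mcp.internal:8080",
    "tickets": "https://tickets-mcp.internal",
}

print(unencrypted_routes(example_routes))
# ['docs']
```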

To set up a tunnel, follow the guide for where you run the stack:

<CardGroup cols={2}>
  <Card title="Set up with Helm" icon="rocket" href="https://platform.claude.com/docs/en/agents-and-tools/mcp-tunnels/claude-enterprise/setup">
    Run a tunnel from Kubernetes and test its connector.
  </Card>

  <Card title="Set up with Docker Compose" icon="rocket" href="https://platform.claude.com/docs/en/agents-and-tools/mcp-tunnels/claude-enterprise/setup-docker-compose">
    Run a tunnel from your Linux host and test its connector.
  </Card>
</CardGroup>

## Best practices

* **Require OAuth:** The tunnel doesn’t authenticate callers, so require [authentication on each MCP server](https://platform.claude.com/docs/en/agents-and-tools/mcp-tunnels/claude-enterprise/security#require-authentication). If your authorization server is private too, [set up OAuth sign-in](https://platform.claude.com/docs/en/agents-and-tools/mcp-tunnels/claude-enterprise/oauth) through the tunnel.
* **Plan for expiry:** [Track expiry dates](https://platform.claude.com/docs/en/agents-and-tools/mcp-tunnels/claude-enterprise/maintain#track-expiry-dates) for tokens and certificates.
* **Replace tokens when people leave:** A token stays valid after the person who created or deployed it leaves. [Replace any connect token](https://platform.claude.com/docs/en/agents-and-tools/mcp-tunnels/claude-enterprise/replace-a-connect-token) that they handled. Have an Owner revoke any setup token that they handled, and then [check the tunnel’s CAs](https://platform.claude.com/docs/en/agents-and-tools/mcp-tunnels/claude-enterprise/security#monitor-changes).
* **Make long-running tools safe to repeat:** A call can be interrupted before it finishes. The [limits for MCP servers](https://platform.claude.com/docs/en/agents-and-tools/mcp-tunnels/claude-enterprise/limits#limits-to-design-for) cover this case.
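
One way to plan for expiry is a scheduled check against the dates you track. This minimal sketch assumes that you record each expiry date yourself. The `expiring_soon` function, the 30-day window, and the dates are hypothetical and don’t reflect real credential lifetimes.

```python
from datetime import date, timedelta
from typing import Dict, List


def expiring_soon(
    expiry_dates: Dict[str, date], today: date, window_days: int = 30
) -> List[str]:
    """Hypothetical helper: list credentials due within the window, soonest first."""
    cutoff = today + timedelta(days=window_days)
    # Credentials that have already expired are also on or before the cutoff.
    due = [name for name, expires in expiry_dates.items() if expires <= cutoff]
    return sorted(due, key=lambda name: expiry_dates[name])


# Hypothetical dates, for illustration only.
tracked = {
    "connect token": date(2030, 3, 1),
    "setup token": date(2030, 1, 20),
    "server certificate": date(2030, 1, 25),
    "CA": date(2031, 1, 1),
}

print(expiring_soon(tracked, today=date(2030, 1, 10)))
# ['setup token', 'server certificate']
```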
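
One common way to make a long-running tool safe to repeat is an idempotency key: a repeated call with the same key returns the existing job instead of starting a second one. This minimal sketch assumes that your tool accepts such a key as an argument. The `JobStore` class, its `request_key` and `launch` parameters, and the example key are hypothetical and aren’t part of MCP or the tunnel stack.

```python
import threading
import uuid
from typing import Callable, Dict, List


class JobStore:
    """Hypothetical store that starts at most one job per request key."""

    def __init__(self) -> None:
        self._lock = threading.Lock()
        self._jobs: Dict[str, str] = {}  # request key -> job ID

    def start(self, request_key: str, launch: Callable[[str], None]) -> str:
        # The lock stops two concurrent calls from both starting the job.
        with self._lock:
            if request_key in self._jobs:
                return self._jobs[request_key]  # Repeated call: reuse the job.
            job_id = str(uuid.uuid4())
            # Assumption: launch() queues the work and returns quickly.
            # If it raises, the key isn't recorded and a later call can retry.
            launch(job_id)
            self._jobs[request_key] = job_id
            return job_id


store = JobStore()
launched: List[str] = []  # Stands in for a real work queue.
first = store.start("export-report-7", launched.append)
second = store.start("export-report-7", launched.append)

print(first == second, len(launched))
# True 1
```

This store lives in memory, so it forgets its keys on restart. A server that restarts or runs several replicas would need shared, persistent storage instead.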

## Considerations

* **Network:** The stack needs [outbound connections](https://platform.claude.com/docs/en/agents-and-tools/mcp-tunnels/claude-enterprise/network-requirements#outbound-connections) and can reach Anthropic through an HTTP [forward proxy](https://platform.claude.com/docs/en/agents-and-tools/mcp-tunnels/claude-enterprise/forward-proxy).
* **Testing:** Only Claude can send requests to your tunnel domain, so test it from Claude, not from a browser or `curl`.
* **Certificates:** Unless you use [your own certificates](https://platform.claude.com/docs/en/agents-and-tools/mcp-tunnels/claude-enterprise/certificates), the setup component uses the [tunnel certificate API](https://platform.claude.com/docs/en/agents-and-tools/mcp-tunnels/claude-enterprise/limits#tunnel-certificate-api), which is in beta.

## Availability

MCP tunnels in claude.ai are available only on the Claude Enterprise plan. You can use them only after you [get access to MCP tunnels](https://platform.claude.com/docs/en/agents-and-tools/mcp-tunnels/claude-enterprise/overview#get-access). They aren’t available under some compliance configurations, such as the [HIPAA configuration](https://claude.com/docs/cowork/hipaa-setup).

## More on MCP tunnels

<CardGroup cols={2}>
  <Card title="Set up with Helm" icon="rocket" href="https://platform.claude.com/docs/en/agents-and-tools/mcp-tunnels/claude-enterprise/setup">
    Deploy on Kubernetes and test a tool call.
  </Card>

  <Card title="Set up with Docker Compose" icon="rocket" href="https://platform.claude.com/docs/en/agents-and-tools/mcp-tunnels/claude-enterprise/setup-docker-compose">
    Deploy on a Linux host and test a tool call.
  </Card>

  <Card title="Migration" icon="code" href="https://platform.claude.com/docs/en/agents-and-tools/mcp-tunnels/claude-enterprise/migration">
    Upgrade a release or leave research preview.
  </Card>

  <Card title="Troubleshooting" icon="tool" href="https://platform.claude.com/docs/en/agents-and-tools/mcp-tunnels/claude-enterprise/troubleshooting">
    Match a symptom or an error to its fix.
  </Card>
</CardGroup>

## Reference

<CardGroup cols={2}>
  <Card title="Configuration" icon="settings" href="https://platform.claude.com/docs/en/agents-and-tools/mcp-tunnels/claude-enterprise/configuration">
    Proxy settings and chart values.
  </Card>

  <Card title="Network requirements" icon="link" href="https://platform.claude.com/docs/en/agents-and-tools/mcp-tunnels/claude-enterprise/network-requirements">
    Hostnames, ports, and forward proxy settings.
  </Card>

  <Card title="Limits and credentials" icon="list" href="https://platform.claude.com/docs/en/agents-and-tools/mcp-tunnels/claude-enterprise/limits">
    Credential lifetimes and maximums.
  </Card>

  <Card title="Security model" icon="shield" href="https://platform.claude.com/docs/en/agents-and-tools/mcp-tunnels/claude-enterprise/security">
    What a tunnel protects and what it doesn’t.
  </Card>

  <Card title="Setup repairs" icon="tool" href="https://platform.claude.com/docs/en/agents-and-tools/mcp-tunnels/claude-enterprise/repairs">
    Run setup again or revoke an unused CA.
  </Card>

  <Card title="Releases" icon="list" href="https://platform.claude.com/docs/en/agents-and-tools/mcp-tunnels/claude-enterprise/releases">
    Versions and digests.
  </Card>

  <Card title="Wrong domain or ID" icon="tool" href="https://platform.claude.com/docs/en/agents-and-tools/mcp-tunnels/claude-enterprise/correct-a-domain-or-id">
    Correct the value that setup stored.
  </Card>

  <Card title="Certificate requirements" icon="lock" href="https://platform.claude.com/docs/en/agents-and-tools/mcp-tunnels/claude-enterprise/certificate-requirements">
    Rules for your CA and server certificate.
  </Card>
</CardGroup>
