---
title: Set up a forward proxy for an MCP tunnel in Claude Enterprise
url: https://platform.claude.com/docs/en/agents-and-tools/mcp-tunnels/claude-enterprise/forward-proxy
description: Send the tunnel stack's outbound connections through your network's HTTP forward proxy, including one that intercepts TLS.
---

The setup component and the tunnel client of the [tunnel stack](https://platform.claude.com/docs/en/agents-and-tools/mcp-tunnels/claude-enterprise/overview#how-it-works) can connect to Anthropic through your network’s HTTP forward proxy. That proxy is separate from the stack’s own proxy, `mcp-proxy`.

## Prerequisites

For a new install, follow this page before you start the [Helm setup](https://platform.claude.com/docs/en/agents-and-tools/mcp-tunnels/claude-enterprise/setup) or [Docker Compose setup](https://platform.claude.com/docs/en/agents-and-tools/mcp-tunnels/claude-enterprise/setup-docker-compose). For any install, you need the following:

* The [`values.yaml` file](https://platform.claude.com/docs/en/agents-and-tools/mcp-tunnels/claude-enterprise/setup#write-values-yaml) on Helm, or the [`docker-compose.yaml` and `.env` files](https://platform.claude.com/docs/en/agents-and-tools/mcp-tunnels/claude-enterprise/setup-docker-compose#write-the-deployment-files) on Docker Compose, if you already wrote them for a running stack or a failed setup
* The address of a forward proxy that allows the stack’s [connections to Anthropic](https://platform.claude.com/docs/en/agents-and-tools/mcp-tunnels/claude-enterprise/network-requirements#outbound-connections)
* A path for other outbound connections, such as image pulls
* An entry for the forward proxy’s egress address on your organization’s [IP allowlist](https://platform.claude.com/docs/en/agents-and-tools/mcp-tunnels/claude-enterprise/network-requirements#ip-allowlist), if your organization has one
* If you [build images for TLS interception](https://platform.claude.com/docs/en/agents-and-tools/mcp-tunnels/claude-enterprise/forward-proxy#add-the-ca-to-the-images): Docker, [cosign 3 or later](https://docs.sigstore.dev/cosign/system_config/installation/), a container registry, your choice of [certificate option](https://platform.claude.com/docs/en/agents-and-tools/mcp-tunnels/claude-enterprise/certificates#choose-who-creates-the-certificates), and your network team’s copy of the forward proxy’s root certificate authority (CA) certificate

## Choose what the forward proxy inspects

If the forward proxy doesn’t intercept TLS, you only [set the forward proxy’s address](https://platform.claude.com/docs/en/agents-and-tools/mcp-tunnels/claude-enterprise/forward-proxy#set-the-address), [configure the forward proxy](https://platform.claude.com/docs/en/agents-and-tools/mcp-tunnels/claude-enterprise/forward-proxy#configure-the-forward-proxy), and [continue the deployment](https://platform.claude.com/docs/en/agents-and-tools/mcp-tunnels/claude-enterprise/forward-proxy#continue-the-deployment).

If the forward proxy intercepts TLS, it can read any setup token. The holder of a setup token can add or revoke a CA on the tunnel.

<Warning>
  If the forward proxy inspects all connections, it can also read the connect token and your tunnel hostnames. A holder of both tokens can impersonate the stack’s proxy, so revoke the setup token after setup.
</Warning>

Choose which [tunnel tokens](https://platform.claude.com/docs/en/agents-and-tools/mcp-tunnels/claude-enterprise/limits#tunnel-credentials) the forward proxy can read:

| Choice | Use when | Trade-off |
| ----- | ----- | ----- |
| Exempt the tunnel client | You want to hide the connect token. The forward proxy sees only the setup component’s requests and its setup token. | Two hostnames need an exemption. [Tenant Restrictions](https://support.claude.com/en/articles/13198485-enforce-network-level-access-control-with-tenant-restrictions) don’t apply to the exempt connections, which carry no Tenant Restrictions header. |
| Inspect all connections | You trust the forward proxy with both tokens. Don’t choose this option otherwise. | The forward proxy needs WebSocket settings. Once the tunnel client’s image trusts the forward proxy’s CA, the forward proxy can also send its own requests to your MCP servers, so [require OAuth on each server](https://platform.claude.com/docs/en/agents-and-tools/mcp-tunnels/claude-enterprise/security#require-authentication). |

Inspection doesn’t let the forward proxy read MCP requests or responses. They travel inside the inspected connection in a second TLS session, between Anthropic and `mcp-proxy`.

## Set the forward proxy’s address

If you haven’t written this install’s own files yet, skip this section.

Give the setup component and the tunnel client the forward proxy’s address in the `HTTPS_PROXY` environment variable:

* Start the address with `http://`.
* Don’t set `HTTP_PROXY`. You don’t need `NO_PROXY`, because only connections to Anthropic use the forward proxy.
* If the forward proxy requires credentials, prefer a rule that lets the stack through without them.
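
The address rules can be checked before you edit any file. The following is a minimal sketch; the `check_proxy_address` function is hypothetical and isn’t part of the tunnel stack. It checks only the scheme and whether the address embeds credentials, not whether the forward proxy is reachable.

```bash
# Hypothetical helper: check the scheme of a forward proxy address
# and reject an address that embeds credentials (user:password@host).
check_proxy_address() {
  case "$1" in
    http://*@*) echo "The address contains credentials"; return 1 ;;
    http://?*)  echo "OK" ;;
    *)          echo "Start the address with http://"; return 1 ;;
  esac
}
```

For example, `check_proxy_address http://proxy.example.corp:3128` prints `OK`.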

<Tabs>
  <Tab title="Helm">
    With Argo CD, turn off automated sync on a running stack until you verify the result.

    Merge the following values into `values.yaml`, and reuse existing keys, such as `tunnel`. Keep credentials out of the address, because the pod spec and the Helm history store it.

    Leave out `networkPolicy` unless you use the [chart’s egress policy](https://platform.claude.com/docs/en/agents-and-tools/mcp-tunnels/claude-enterprise/configuration#egress-policy). If you use that policy, list all of your own MCP servers, including those in the release’s namespace, because the first `mcpServers` entry ends the default rule that allows connections to pods there.

    With that policy, also allow the forward proxy:

    * **A new install, as in the sample:** Give `anthropic` the forward proxy’s IP ranges and port.
    * **A running stack:** Leave `anthropic` unchanged until a [second egress policy change](https://platform.claude.com/docs/en/agents-and-tools/mcp-tunnels/claude-enterprise/forward-proxy#finish-the-egress-policy), because a new value can cut the old pods’ connections. Add the forward proxy under `mcpServers` with its `cidr` and `port`.

    ```yaml values.yaml
    setup:
      extraEnv:
        - {name: HTTPS_PROXY, value: "http://proxy.example.corp:3128"}
    tunnel:
      client:
        extraEnv:
          - {name: HTTPS_PROXY, value: "http://proxy.example.corp:3128"}
    networkPolicy:
      egress:
        enabled: true
        anthropic: {port: 3128, cidrs: [10.20.0.15/32]}
        mcpServers:
          - {labels: {app: docs-mcp}, namespace: docs, port: 8080}
          - {cidr: 10.0.12.7/32, port: 9000}
    ```
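
    On a running stack, only the `networkPolicy` part differs from that sample. The following sketch reuses the sample’s example addresses and assumes that the forward proxy listens on `10.20.0.15:3128`; replace them with your own values.

    ```yaml values.yaml
    networkPolicy:
      egress:
        enabled: true
        # Keep any existing `anthropic` value unchanged for now.
        mcpServers:
          - {labels: {app: docs-mcp}, namespace: docs, port: 8080}
          - {cidr: 10.0.12.7/32, port: 9000}
          # Temporary entry for the forward proxy (example address).
          - {cidr: 10.20.0.15/32, port: 3128}
    ```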
  </Tab>

  <Tab title="Docker Compose">
    In `docker-compose.yaml`, add a line such as `HTTPS_PROXY: http://proxy.example.corp:3128` under `environment` for each of these services:

    * **`tunnel-client`:** Use its existing `environment` key.
    * **`setup`:** Add an `environment` key. If you deleted this service to use your own server certificate, skip it.
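
    The result might look like the following sketch, which shows only the keys that change. It assumes that `environment` uses the map form, and it uses the example address.

    ```yaml docker-compose.yaml
    services:
      setup:
        # New key for this service.
        environment:
          HTTPS_PROXY: http://proxy.example.corp:3128
      tunnel-client:
        # Existing key: keep its other variables.
        environment:
          HTTPS_PROXY: http://proxy.example.corp:3128
    ```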
  </Tab>
</Tabs>

## Add the forward proxy’s CA to the images

An image whose connections are inspected must trust the forward proxy’s CA. That trust lets the forward proxy read tokens, so build only the images that your [inspection choice](https://platform.claude.com/docs/en/agents-and-tools/mcp-tunnels/claude-enterprise/forward-proxy#choose-what-it-inspects) needs. The two images are `tunnel-client` and `tunnel-gateway`, which runs the setup component and `mcp-proxy`.

If the setup component created a running install’s CA, use the **With a setup token** column of the following table even after you revoke the token, because a later setup run can fail without the forward proxy’s CA.

| Your choice | With a setup token | With [your own certificates](https://platform.claude.com/docs/en/agents-and-tools/mcp-tunnels/claude-enterprise/certificates) and no setup token |
| ----- | ----- | ----- |
| Exempt the tunnel client | `tunnel-gateway` | None, so skip to [Configure the forward proxy](https://platform.claude.com/docs/en/agents-and-tools/mcp-tunnels/claude-enterprise/forward-proxy#configure-the-forward-proxy) |
| Inspect all connections | Both images | `tunnel-client` |

You’re responsible for [keeping the images that you build current](https://platform.claude.com/docs/en/agents-and-tools/mcp-tunnels/claude-enterprise/configuration#keep-your-images-current). To add the CA to the images, follow these steps:

<Steps>
  <Step title="Verify the published images">
    Verify the release, and keep the digests. Your images have no signature from Anthropic, so this check covers only the published ones.

    Anthropic’s release workflow signs the Helm chart and both images, `tunnel-gateway` (the stack’s proxy) and `tunnel-client`. Helm, Argo CD, and Docker don’t check these signatures, so check them yourself before each install or upgrade.

    Take the chart version and the three digests from [MCP tunnel releases](https://platform.claude.com/docs/en/agents-and-tools/mcp-tunnels/claude-enterprise/releases), not from the registry, because older signed releases also pass the signature check. Use the version and digests in place of the placeholders in each command, here and in later steps. Each digest starts with `sha256:`. If the signing identity changes, the releases page gives the new value for `--certificate-identity-regexp`.

    With cosign 3 or later, check the signatures and the provenance.

    ```bash
    # Run in a subshell so that `set --` and `exit` don't affect your shell.
    (
      # Store the expected signing identity and issuer as positional arguments.
      set -- \
        --certificate-identity-regexp '^https://github\.com/anthropics/(mcp-gateway|tunnel)/\.github/workflows/publish\.yml@refs/heads/main$' \
        --certificate-oidc-issuer https://token.actions.githubusercontent.com
      for REF in \
        us-docker.pkg.dev/anthropic-public-registry/charts/tunnel@<chart-digest> \
        us-docker.pkg.dev/anthropic-public-registry/images/tunnel-gateway@<gateway-digest> \
        us-docker.pkg.dev/anthropic-public-registry/images/tunnel-client@<client-digest>
      do
        # Check the signature, then the provenance. Stop at the first failure.
        cosign verify "$@" "$REF" > /dev/null &&
          cosign verify-attestation --type slsaprovenance1 "$@" "$REF" > /dev/null &&
          echo "Verified $REF" || exit 1
      done
    )
    ```

    Count the `Verified` lines:

    * **Three:** Deploy by these digests. To use a [private registry](https://platform.claude.com/docs/en/agents-and-tools/mcp-tunnels/claude-enterprise/configuration#use-your-own-registry), copy the release to it.
    * **Fewer:** Don’t deploy the release. Find the fix under [Verification fails](https://platform.claude.com/docs/en/agents-and-tools/mcp-tunnels/claude-enterprise/troubleshooting#verification-fails).
  </Step>

  <Step title="Save the forward proxy’s CA certificate">
    In an empty directory, save the certificate in PEM format as `forward-proxy-ca.crt`. Include no private key and no other CA.
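
    A quick check can catch a private key or an extra CA before it reaches an image. The following is a minimal sketch; the `check_ca_file` function is hypothetical, and it only counts PEM markers instead of parsing the certificate.

    ```bash
    # Hypothetical helper: pass only if the file holds exactly one
    # PEM certificate and no private key.
    check_ca_file() {
      [ -r "$1" ] || { echo "Can't read $1"; return 1; }
      if grep -q 'PRIVATE KEY' "$1"; then
        echo "Remove the private key"
        return 1
      fi
      # grep -c exits with 1 when it finds no match, so ignore its status.
      certs=$(grep -c -e '-----BEGIN CERTIFICATE-----' "$1" || true)
      if [ "$certs" -ne 1 ]; then
        echo "Expected 1 certificate, found $certs"
        return 1
      fi
      echo "OK"
    }
    ```

    Run `check_ca_file forward-proxy-ca.crt`. To confirm that the file holds the right CA, you can print its subject and fingerprint with `openssl x509 -in forward-proxy-ca.crt -noout -subject -fingerprint -sha256` and compare them with your network team’s copy.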
  </Step>

  <Step title="Write the Dockerfile">
    In the same directory, create this file.

    ```dockerfile Dockerfile
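    # check=skip=InvalidDefaultArgInFrom
    # IMAGE is the verified image reference, passed with --build-arg.
    ARG IMAGE
    FROM ${IMAGE}
    # The --chmod option requires BuildKit.
    COPY --chmod=644 forward-proxy-ca.crt /etc/ssl/certs/forward-proxy-ca.crt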
    ```
  </Step>

  <Step title="Build and push the images">
    Copy only the commands that you need, and replace these values:

    * `linux/amd64`: The platform of your nodes or host
    * `<gateway-digest>` and `<client-digest>`: The digests that you verified
    * `registry.example.corp`: Your registry
    * `<chart-version>-1`: A new tag of your choice for each build

    ```bash
    docker build --platform linux/amd64 --build-arg IMAGE=us-docker.pkg.dev/anthropic-public-registry/images/tunnel-gateway@<gateway-digest> \
      -t registry.example.corp/tunnel-gateway:<chart-version>-1 . &&
      docker push registry.example.corp/tunnel-gateway:<chart-version>-1

    docker build --platform linux/amd64 --build-arg IMAGE=us-docker.pkg.dev/anthropic-public-registry/images/tunnel-client@<client-digest> \
      -t registry.example.corp/tunnel-client:<chart-version>-1 . &&
      docker push registry.example.corp/tunnel-client:<chart-version>-1
    ```
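
    Your images get new digests, which differ from the ones that you verified. One way to record them is to read the digest that `docker push` prints. The following is a minimal sketch; the `pinned_ref` function is hypothetical, and it assumes that the push output includes a `digest: sha256:…` line and that the image reference ends with a tag.

    ```bash
    # Hypothetical helper: push a tagged image and print <repository>@<digest>.
    pinned_ref() {
      # Assumption: the push output contains "digest: sha256:<64 hex digits>".
      digest=$(docker push "$1" |
        sed -n 's/.*digest: \(sha256:[0-9a-f]\{64\}\).*/\1/p' | tail -n 1)
      [ -n "$digest" ] || { echo "No digest in the push output" >&2; return 1; }
      # ${1%:*} removes the tag and keeps the repository.
      echo "${1%:*}@$digest"
    }
    ```

    For example, run `pinned_ref registry.example.corp/tunnel-client:<chart-version>-1` with your own tag.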
  </Step>

  <Step title="Pin your digests">
    If you haven’t written this install’s own files yet, record each image’s repository and digest, and skip the rest of this step.

    Point the deployment at each image that you built for the forward proxy, if any.

    <Tabs>
      <Tab title="Helm">
        In `values.yaml`, reuse the existing `gateway` and `tunnel` keys. Set `repository` and `digest` under each image’s key: `gateway.image` for `tunnel-gateway` and `tunnel.client.image` for `tunnel-client`.

        List a pull Secret under `imagePullSecrets`, and create it before you deploy. When you render the chart, check that the images have your digests.
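
        For both images, the values might look like the following sketch. The digest placeholders are hypothetical.

        ```yaml values.yaml
        gateway:
          image:
            repository: registry.example.corp/tunnel-gateway
            digest: <your-gateway-digest>
        tunnel:
          client:
            image:
              repository: registry.example.corp/tunnel-client
              digest: <your-client-digest>
        ```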
      </Tab>

      <Tab title="Docker Compose">
        In `.env`, set `PROXY_IMAGE` for `tunnel-gateway` and `TUNNEL_CLIENT_IMAGE` for `tunnel-client`, each as `<repository>@<digest>`. Sign in to your registry on each host.
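
        For both images, the lines might look like the following sketch. The digest placeholders are hypothetical and stand for the digests of the images that you built, not the published ones.

        ```bash .env
        # Example registry; use the digests of your own builds.
        PROXY_IMAGE=registry.example.corp/tunnel-gateway@<your-gateway-digest>
        TUNNEL_CLIENT_IMAGE=registry.example.corp/tunnel-client@<your-client-digest>
        ```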
      </Tab>
    </Tabs>
  </Step>
</Steps>

## Configure the forward proxy

Ask your network team for the required [forward proxy settings](https://platform.claude.com/docs/en/agents-and-tools/mcp-tunnels/claude-enterprise/network-requirements#forward-proxy-settings). Whether or not it intercepts TLS, the forward proxy must not set a time or size limit on the connection.

If the stack is already running, also ask them to keep the direct route to Anthropic open until you [check that the tunnel client uses the forward proxy](https://platform.claude.com/docs/en/agents-and-tools/mcp-tunnels/claude-enterprise/forward-proxy#check-the-forward-proxy).
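
To see whether the forward proxy intercepts TLS for a hostname, such as one that you exempted, you can print the issuer of the certificate that arrives through it. The following is a minimal sketch; the `show_issuer` function is hypothetical, and it assumes OpenSSL 1.1.0 or later, port 443, and a forward proxy that needs no credentials.

```bash
# Hypothetical helper: connect through the forward proxy and print
# the issuer of the certificate that the client receives.
# Usage: show_issuer <proxy-host:port> <hostname>
show_issuer() {
  # Assumption: the hostname serves TLS on port 443.
  openssl s_client -proxy "$1" -connect "$2:443" -servername "$2" < /dev/null 2> /dev/null |
    openssl x509 -noout -issuer
}
```

If the issuer is the forward proxy’s CA, the forward proxy inspects that hostname. Run the check from the network that the stack uses, because the forward proxy’s rules can depend on the source address.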

## Continue the deployment

To continue the deployment, use the first case that applies to this install:

| Case | What to do |
| ----- | ----- |
| **A failed setup** | [Run setup again](https://platform.claude.com/docs/en/agents-and-tools/mcp-tunnels/claude-enterprise/repairs#run-setup-again). As soon as setup passes, continue with the following sections. |
| **A new install that you started with the steps to add a cluster or host** | Continue [Add a cluster](https://platform.claude.com/docs/en/agents-and-tools/mcp-tunnels/claude-enterprise/several-installs#add-a-cluster) or [Add a host](https://platform.claude.com/docs/en/agents-and-tools/mcp-tunnels/claude-enterprise/several-installs#add-a-host) from where you stopped. You’re done on this page. |
| **A new install** | Follow [Set up with Helm](https://platform.claude.com/docs/en/agents-and-tools/mcp-tunnels/claude-enterprise/setup) or [Set up with Docker Compose](https://platform.claude.com/docs/en/agents-and-tools/mcp-tunnels/claude-enterprise/setup-docker-compose) from the start or, if you already started it, from where you stopped. That page covers the rest, including revoking any setup token as soon as setup passes, so you’re done on this page. |
| **A running stack** | [Apply the change](https://platform.claude.com/docs/en/agents-and-tools/mcp-tunnels/claude-enterprise/apply-a-change#apply-a-change). Then, continue with the following sections. |

If your install has [another install name](https://platform.claude.com/docs/en/agents-and-tools/mcp-tunnels/claude-enterprise/configuration#use-another-name), use it in place of `mcp-tunnel` in the following commands.

### Revoke the setup token

Revoke any setup token as soon as setup passes, and then check the tunnel’s CAs.

A running install doesn’t need the token. On Helm, if you stored one for this install, first delete its Secret with the following command. Deleting the Secret doesn’t revoke the token. Leave the install’s `certificates.setupTokenSecret` value in place, because later upgrades and syncs work without the Secret. On Docker Compose, skip this command.

```bash
kubectl -n mcp-tunnel delete secret tunnel-setup
```

If no setup token was created for the tunnel, skip the following steps.

<Warning>
  Until the setup token is revoked or expires, its holder can add or revoke a CA on the tunnel.
</Warning>

To revoke a setup token and check the tunnel’s CAs, do these steps once for each token:

<Steps>
  <Step title="Revoke the token">
    If the token isn’t revoked yet, ask an Owner to revoke it under **Setup tokens** on the tunnel’s page.
  </Step>

  <Step title="Print the CA fingerprints">
    [Print the CA fingerprint](https://platform.claude.com/docs/en/agents-and-tools/mcp-tunnels/claude-enterprise/check-a-tunnel#print-the-ca-fingerprint) of each install of the tunnel, including stopped ones and any that share a cluster or host. Use each install’s own name and cluster context on Helm or its own deployment directory on Docker Compose. An added host uses its first host’s CA.
  </Step>

  <Step title="Compare the fingerprints with the tunnel’s page">
    Ask the Owner to compare the fingerprints with **Certificates** on the tunnel’s page, because revoking the token doesn’t remove a CA that it added. Don’t expect a forward proxy’s CA among them.
  </Step>
</Steps>
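
With several installs, a short script can help with the comparison. The following is a minimal sketch; the `unexplained_cas` function and both input files are hypothetical. It assumes that each file holds one fingerprint per line and that both lists use the same hash algorithm.

```bash
# Hypothetical helper: print each fingerprint from the tunnel's page
# that no install reported.
# Usage: unexplained_cas <installs-file> <page-file>
unexplained_cas() {
  awk '
    # Ignore case, colons, and whitespace when comparing.
    { key = tolower($0); gsub(/[: \t\r]/, "", key) }
    FILENAME == ARGV[1] { seen[key] = 1; next }
    key != "" && !(key in seen) { print }
  ' "$1" "$2"
}
```

Each printed line is a CA that somebody still needs to account for.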

If nobody can account for a listed CA, work with an Owner to follow [Revoke an unused certificate](https://platform.claude.com/docs/en/agents-and-tools/mcp-tunnels/claude-enterprise/repairs#revoke-an-unused-certificate), which first rules out an old CA that an install still serves. If the CA is still unexplained after that check, also [respond to a compromised MCP tunnel](https://platform.claude.com/docs/en/agents-and-tools/mcp-tunnels/claude-enterprise/respond-to-a-compromise), even if the Owner revoked it.

### Finish what failed

After a failed setup, finish the install or procedure that failed, and then complete the remaining steps of the repair that you followed.

### Check that the tunnel client uses the forward proxy

A tunnel client without the forward proxy’s address connects directly to Anthropic. It passes the [connection checks in Verify](https://platform.claude.com/docs/en/agents-and-tools/mcp-tunnels/claude-enterprise/forward-proxy#verify), but it loses its connection when the egress policy or your network team closes the direct route. Keep that route open until this check passes.

Run the tunnel client’s `doctor` command, which shows how the client connects to Anthropic.

<Tabs>
  <Tab title="Helm">
    Wait until the rollout ends and `kubectl -n mcp-tunnel get pods -l app.kubernetes.io/component=gateway` shows no old pod.

    Then, run this command on each pod in that list. Replace `<pod>` with the pod’s name.

    ```bash
    kubectl -n mcp-tunnel exec <pod> -c tunnel-client -- \
      /tunnel-client doctor --config /etc/tunnel-client/config/tunnel-client-config.yaml
    ```
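
    With several pods, a loop saves you from copying each name. The following is a minimal sketch that wraps the same two commands; the `doctor_all_pods` function is hypothetical.

    ```bash
    # Hypothetical helper: run doctor in each gateway pod's tunnel client.
    doctor_all_pods() {
      # -o name prints one pod/<name> per line, which kubectl exec accepts.
      for pod in $(kubectl -n mcp-tunnel get pods -l app.kubernetes.io/component=gateway -o name); do
        echo "== $pod"
        kubectl -n mcp-tunnel exec "$pod" -c tunnel-client -- \
          /tunnel-client doctor --config /etc/tunnel-client/config/tunnel-client-config.yaml ||
          echo "The command exited with a nonzero status on $pod"
      done
    }
    ```

    Run `doctor_all_pods`, and read the output under each pod’s name separately.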
  </Tab>

  <Tab title="Docker Compose">
    Run this command in the deployment directory.

    ```bash
    docker compose exec tunnel-client /tunnel-client doctor --config /etc/tunnel-client/config.yaml
    ```
  </Tab>
</Tabs>

The check passes when each of the two `relay.anthropic.com` hostnames has a `path` line that names the forward proxy and an `auth` line that starts with `OK`. The `path` lines start with `SKIP`, because the `auth` check tests the connection. If the check doesn’t pass, stop, fix the cause, and run the command again:

* **A hostname has no `path` line that names the forward proxy:** [Set the forward proxy’s address](https://platform.claude.com/docs/en/agents-and-tools/mcp-tunnels/claude-enterprise/forward-proxy#set-the-address) for the tunnel client. On Helm, it goes under `tunnel.client.extraEnv`. Remove any `NO_PROXY` entry that matches the hostname. Then, [apply the change](https://platform.claude.com/docs/en/agents-and-tools/mcp-tunnels/claude-enterprise/apply-a-change#apply-a-change).
* **An `auth` line starts with `FAIL`:** Run the command again first, because a deployment at Anthropic can cause a brief failure. If it fails again, check the address and the [forward proxy settings](https://platform.claude.com/docs/en/agents-and-tools/mcp-tunnels/claude-enterprise/network-requirements#forward-proxy-settings), and look up the message in [Tunnel client errors](https://platform.claude.com/docs/en/agents-and-tools/mcp-tunnels/claude-enterprise/troubleshooting#tunnel-client-connection).

### Finish the egress policy on a running stack

If you added the forward proxy under `mcpServers` in the chart’s egress policy, make a second change, which removes the pods’ direct route to Anthropic. Make it only after the check shows that each pod [uses the forward proxy](https://platform.claude.com/docs/en/agents-and-tools/mcp-tunnels/claude-enterprise/forward-proxy#check-the-forward-proxy):

<Steps>
  <Step title="Point the Anthropic rule at the forward proxy">
    In `values.yaml`, give `networkPolicy.egress.anthropic` the forward proxy’s IP ranges and port.
  </Step>

  <Step title="Remove the temporary entry">
    Remove only the forward proxy from `networkPolicy.egress.mcpServers`.
  </Step>

  <Step title="Apply the change">
    [Apply the change](https://platform.claude.com/docs/en/agents-and-tools/mcp-tunnels/claude-enterprise/apply-a-change#apply-a-change) to the running tunnel stack.
  </Step>
</Steps>

## Verify

Search the tunnel client’s log for `relay authenticated`, which shows that Anthropic accepted the [connect token](https://platform.claude.com/docs/en/agents-and-tools/mcp-tunnels/claude-enterprise/limits#tunnel-credentials).

<Tabs>
  <Tab title="Helm">
    ```bash
    kubectl -n mcp-tunnel get pods -l app.kubernetes.io/component=gateway
    kubectl -n mcp-tunnel logs -l app.kubernetes.io/component=gateway -c tunnel-client --prefix --tail=-1 |
      grep -E "relay authenticated|at capacity"
    ```

    The check passes when each pod shows `2/2` under `READY`, the `relay authenticated` lines list your route names, and no `at capacity` line appears.
  </Tab>

  <Tab title="Docker Compose">
    Run this command in the deployment directory.

    ```bash
    docker compose logs tunnel-client | grep -E "relay authenticated|at capacity"
    ```

    The check passes when the `relay authenticated` lines list your route names and no `at capacity` line appears.
  </Tab>
</Tabs>

If your output differs, find your case in [Check the connection](https://platform.claude.com/docs/en/agents-and-tools/mcp-tunnels/claude-enterprise/check-a-tunnel#check-the-connection). Then, [test the tunnel with a tool call](https://platform.claude.com/docs/en/agents-and-tools/mcp-tunnels/claude-enterprise/check-a-tunnel#test-the-tunnel-with-a-tool-call).
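
To turn the log search into a pass or fail result for a script, you can count the two messages. The following is a minimal sketch; the `check_relay_log` function is hypothetical. It doesn’t check route names or pod readiness, so it doesn’t replace reading the output.

```bash
# Hypothetical helper: read a tunnel client log on standard input.
# Exit with 0 only if "relay authenticated" appears and "at capacity" doesn't.
check_relay_log() {
  awk '
    /relay authenticated/ { ok++ }
    /at capacity/         { full++ }
    END {
      printf "authenticated=%d at_capacity=%d\n", ok, full
      exit !(ok > 0 && full == 0)
    }'
}
```

For example, run `docker compose logs tunnel-client | check_relay_log`. On Helm, pipe in one pod’s log at a time, because a combined log passes even if only one pod authenticated.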

## Reference

<CardGroup cols={2}>
  <Card title="Configuration" icon="settings" href="https://platform.claude.com/docs/en/agents-and-tools/mcp-tunnels/claude-enterprise/configuration">
    Proxy settings and chart values.
  </Card>

  <Card title="Network requirements" icon="link" href="https://platform.claude.com/docs/en/agents-and-tools/mcp-tunnels/claude-enterprise/network-requirements">
    Hostnames, ports, and forward proxy settings.
  </Card>

  <Card title="Limits and credentials" icon="list" href="https://platform.claude.com/docs/en/agents-and-tools/mcp-tunnels/claude-enterprise/limits">
    Credential lifetimes and maximums.
  </Card>

  <Card title="Security model" icon="shield" href="https://platform.claude.com/docs/en/agents-and-tools/mcp-tunnels/claude-enterprise/security">
    What a tunnel protects and what remains.
  </Card>
</CardGroup>