---
title: Set up an MCP tunnel in Claude Enterprise with Docker Compose
url: https://platform.claude.com/docs/en/agents-and-tools/mcp-tunnels/claude-enterprise/setup-docker-compose
description: Create a tunnel in claude.ai, deploy the tunnel stack on a Linux host with Docker Compose, and add your MCP servers as connectors.
---

You, the engineer, deploy the [tunnel stack](https://platform.claude.com/docs/en/agents-and-tools/mcp-tunnels/claude-enterprise/overview#how-it-works) on a Linux host. An Owner (a user with the Owner or Primary Owner role) does the steps in claude.ai. Run the commands in bash or zsh. For Kubernetes, [set up the tunnel with Helm](https://platform.claude.com/docs/en/agents-and-tools/mcp-tunnels/claude-enterprise/setup) instead.

If you already have a research preview tunnel in claude.ai, first read [Upgrading from research preview](https://platform.claude.com/docs/en/agents-and-tools/mcp-tunnels/claude-enterprise/migration#upgrading-from-research-preview). The page for such a tunnel shows a **Beta** badge or **Beta token**, or has no **Connect tokens** section.

## Prerequisites

You need the following for the deployment:

* A Linux host or VM with Docker Compose 2.24 or later
* A user with access to Docker and `sudo`
* [cosign 3 or later](https://docs.sigstore.dev/cosign/system_config/installation/)
* OpenSSL 3
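
To compare the installed tools with these minimums, you can run a check like this one as a bash script. It’s a minimal sketch: `version_ge` and `check` are hypothetical helpers, and it assumes a `sort` that supports `-V` and a `GitVersion:` line in the `cosign version` output.

```bash
# Hypothetical helper: succeeds when version $1 is at least version $2
version_ge() {
  [ "$(printf '%s\n%s\n' "$2" "$1" | sort -V | head -n 1)" = "$2" ]
}

# Hypothetical helper: $1 = tool, $2 = installed version (empty if missing), $3 = minimum
check() {
  if [ -n "$2" ] && version_ge "$2" "$3"; then
    echo "OK: $1 $2"
  else
    echo "Install or upgrade: $1 (found ${2:-none}, need $3)"
  fi
}

check "Docker Compose" "$(docker compose version --short 2>/dev/null | sed 's/^v//')" 2.24
# Assumption: cosign prints a line such as "GitVersion: v3.0.0"
check cosign "$(cosign version 2>/dev/null | awk '$1 == "GitVersion:" {sub(/^v/, "", $2); print $2}')" 3
check OpenSSL "$(openssl version 2>/dev/null | awk '$1 == "OpenSSL" {print $2}')" 3
```

The version sort matters because a plain text comparison ranks 2.3 above 2.24.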

You also need the following in your organization and its network:

* [Access to MCP tunnels](https://platform.claude.com/docs/en/agents-and-tools/mcp-tunnels/claude-enterprise/overview#get-access), which you request from your Anthropic account team
* The Enterprise plan, an Owner, and a location in one of the [supported regions](https://platform.claude.com/docs/en/api/supported-regions)
* API key creation turned on, because an Owner [can’t create the tunnel’s tokens](https://platform.claude.com/docs/en/agents-and-tools/mcp-tunnels/claude-enterprise/troubleshooting#creating-tunnel-tokens-is-turned-off-for-this-organization) without it
* If you have an [IP allowlist](https://platform.claude.com/docs/en/agents-and-tools/mcp-tunnels/claude-enterprise/network-requirements#ip-allowlist), an entry that an Owner added for the egress address of the deployment or its forward proxy
* A firewall that allows DNS and [outbound connections](https://platform.claude.com/docs/en/agents-and-tools/mcp-tunnels/claude-enterprise/network-requirements#outbound-connections) on TCP 443 to the required hostnames
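
One way to test the firewall rule from the host is to open a TCP connection to each hostname, as in this bash script. It’s a sketch for a network without a forward proxy: `can_reach` is a hypothetical helper, and the loop lists only two hostnames from this page, so replace them with the full list of required hostnames.

```bash
# Hypothetical helper: succeeds when a TCP connection to host $1, port $2 opens within 5 seconds
can_reach() {
  timeout 5 bash -c 'exec 3<>"/dev/tcp/$1/$2"' _ "$1" "$2" 2>/dev/null
}

# Assumption: a partial list; use the hostnames from the network requirements page
for host in api.anthropic.com us-docker.pkg.dev; do
  if can_reach "$host" 443; then
    echo "Reached $host"
  else
    echo "Failed to reach $host (check DNS and the firewall)"
  fi
done
```

A successful connection shows only that the name resolves and the port is open. It doesn’t test TLS or an IP allowlist.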

Your MCP servers must use the Streamable HTTP transport, [require OAuth](https://platform.claude.com/docs/en/agents-and-tools/mcp-tunnels/claude-enterprise/security#require-authentication), and fit the [limits for MCP servers](https://platform.claude.com/docs/en/agents-and-tools/mcp-tunnels/claude-enterprise/limits#limits-to-design-for).

If your network has a forward proxy, first [set up the forward proxy](https://platform.claude.com/docs/en/agents-and-tools/mcp-tunnels/claude-enterprise/forward-proxy). Skip that if you already did it for this install, or if you’re following [Add a host](https://platform.claude.com/docs/en/agents-and-tools/mcp-tunnels/claude-enterprise/several-installs#add-a-host), which copies the first host’s files.

## Choose who creates the certificates

The stack’s proxy (`mcp-proxy`) needs a server certificate from a certificate authority (CA) that the tunnel trusts. The stack’s setup component can create both and add the CA with an Owner’s setup token through the [tunnel certificate API](https://platform.claude.com/docs/en/agents-and-tools/mcp-tunnels/claude-enterprise/limits#tunnel-certificate-api), which is in beta.

Choose the first option that fits, and tell the Owner whether you need a setup token.

| Option | Use when | Trade-off |
| ----- | ----- | ----- |
| Your own server certificate | The CA key must stay out of the deployment | You create a dedicated CA, and you issue and renew the certificate |
| Your own CA | The deployment can’t have a setup token or access to `api.anthropic.com` | You create the CA, and its key is in the deployment |
| Setup token | Neither of the others fits | The CA key is in the deployment |

The first two options are [your own certificates](https://platform.claude.com/docs/en/agents-and-tools/mcp-tunnels/claude-enterprise/certificates).

## Create a tunnel and its tokens

If you only need one more host beside a running Docker Compose install, [add a host](https://platform.claude.com/docs/en/agents-and-tools/mcp-tunnels/claude-enterprise/several-installs#add-a-host) instead of following this page.

For another install of an existing tunnel, the Owner opens that tunnel’s page in place of step 1 and gives the new connect token a name that identifies this install.

After your organization has [access to MCP tunnels](https://platform.claude.com/docs/en/agents-and-tools/mcp-tunnels/claude-enterprise/overview#get-access), an Owner creates the tunnel and its tokens with these steps:

<Steps>
  <Step title="Create the tunnel">
    In claude.ai, go to [**Organization settings > Tunnels**](https://claude.ai/admin-settings/tunnels) and click **Create tunnel**. Enter a name, which can’t be changed later.
  </Step>

  <Step title="Create a connect token">
    <Warning>
      Any tunnel client that connects with this token can receive any request for the tunnel.
    </Warning>

    On the tunnel’s page, under **Connect tokens**, click **Create connect token**. Enter a name and select a lifetime under **Expires in**. Copy the token, which is shown once, and record when it expires to [track expiry dates](https://platform.claude.com/docs/en/agents-and-tools/mcp-tunnels/claude-enterprise/maintain#track-expiry-dates).
  </Step>

  <Step title="Copy the ID and the domain">
    Copy the **Tunnel ID**, which starts with `tnl_`, and the **Domain**, which looks like `abc123.tunnel.anthropic.com`.
  </Step>

  <Step title="Create a setup token">
    <Warning>
      A setup token’s holder can add or revoke a CA on the tunnel.
    </Warning>

    Skip this step if the engineer uses their own certificates.

    Under **Setup tokens**, click **Create setup token** and enter a name. The token expires after 1 day unless you select 7 days under **Expires in**. Copy the token, which is shown once.
  </Step>

  <Step title="Hand over the values">
    Give the engineer the ID and the domain, and send the tokens through your organization’s secrets manager.
  </Step>
</Steps>

## Verify the release

If you built images for a forward proxy from a different release, [build the images again](https://platform.claude.com/docs/en/agents-and-tools/mcp-tunnels/claude-enterprise/forward-proxy#add-the-ca-to-the-images) from the release that you verify here.

Anthropic’s release workflow signs the Helm chart and both images, `tunnel-gateway` (the proxy) and `tunnel-client`. Helm, Argo CD, and Docker don’t check these signatures, so check them before each install or upgrade.

Take the chart version and the three digests from [MCP tunnel releases](https://platform.claude.com/docs/en/agents-and-tools/mcp-tunnels/claude-enterprise/releases), not from the registry, because older signed releases also pass the signature check. Use the version and digests in place of the placeholders in each command, here and in later steps. Each digest starts with `sha256:`. If the signing identity changes, the releases page gives the new value for `--certificate-identity-regexp`.

With cosign 3 or later, check the signatures and the provenance.

```bash
(
  set -- \
    --certificate-identity-regexp '^https://github\.com/anthropics/(mcp-gateway|tunnel)/\.github/workflows/publish\.yml@refs/heads/main$' \
    --certificate-oidc-issuer https://token.actions.githubusercontent.com
  for REF in \
    us-docker.pkg.dev/anthropic-public-registry/charts/tunnel@<chart-digest> \
    us-docker.pkg.dev/anthropic-public-registry/images/tunnel-gateway@<gateway-digest> \
    us-docker.pkg.dev/anthropic-public-registry/images/tunnel-client@<client-digest>
  do
    cosign verify "$@" "$REF" > /dev/null &&
      cosign verify-attestation --type slsaprovenance1 "$@" "$REF" > /dev/null &&
      echo "Verified $REF" || exit 1
  done
)
```

Count the `Verified` lines:

* **Three:** Deploy by these digests. To use a [private registry](https://platform.claude.com/docs/en/agents-and-tools/mcp-tunnels/claude-enterprise/configuration#use-your-own-registry), copy the release to it.
* **Fewer:** Don’t deploy the release. Find the fix under [Verification fails](https://platform.claude.com/docs/en/agents-and-tools/mcp-tunnels/claude-enterprise/troubleshooting#verification-fails).

## Write the deployment files

These steps give you a reference deployment, and you are responsible for adapting it to your organization’s security requirements.

For more hosts, set up the first one here, and then [add a host](https://platform.claude.com/docs/en/agents-and-tools/mcp-tunnels/claude-enterprise/several-installs#add-a-host).

### Prepare the deployment directory

For another install of an existing tunnel, use the same tunnel ID and domain. For any install, if you copied the release to a private registry, use your copies’ addresses in `PROXY_IMAGE` and `TUNNEL_CLIENT_IMAGE`.

<Warning>
  If the host already runs a tunnel stack from a directory named `mcp-tunnel`, use another [install name](https://platform.claude.com/docs/en/agents-and-tools/mcp-tunnels/claude-enterprise/configuration#use-another-name). The same name replaces that stack’s containers and can overwrite its files.
</Warning>

Create the directory and its `.env` file with your tunnel ID, tunnel domain, and image digests.

```bash
mkdir -p mcp-tunnel/config && cd mcp-tunnel
cat > .env <<'EOF'
TUNNEL_ID=tnl_01...
TUNNEL_DOMAIN=abc123.tunnel.anthropic.com
PROXY_IMAGE=us-docker.pkg.dev/anthropic-public-registry/images/tunnel-gateway@<gateway-digest>
TUNNEL_CLIENT_IMAGE=us-docker.pkg.dev/anthropic-public-registry/images/tunnel-client@<client-digest>
EOF
sudo install -d -m 0700 -o 65532 -g 65532 data
```

Run the remaining commands from this directory.

Ask an Owner to compare the tunnel ID and domain in `values.yaml` (Helm) or `.env` (Docker Compose) with the tunnel’s page, because the setup component can’t detect a wrong domain.
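
A format check can catch a placeholder left in `.env` before the Owner compares the values. This bash script is a minimal sketch: `check_env` is a hypothetical helper.

```bash
# Hypothetical helper: reports each expected line that is missing or malformed in file $1
check_env() {
  local pattern rc=0
  # The ID starts with tnl_, and the domain looks like abc123.tunnel.anthropic.com
  for pattern in \
    '^TUNNEL_ID=tnl_[^ ]+$' \
    '^TUNNEL_DOMAIN=[^ ]+\.tunnel\.anthropic\.com$' \
    '^PROXY_IMAGE=[^ ]+@sha256:[0-9a-f]{64}$' \
    '^TUNNEL_CLIENT_IMAGE=[^ ]+@sha256:[0-9a-f]{64}$'
  do
    grep -Eqs "$pattern" "$1" || { echo "No line matches $pattern"; rc=1; }
  done
  # The placeholder ID also starts with tnl_, so check for it separately
  if grep -Fqsx 'TUNNEL_ID=tnl_01...' "$1"; then echo "TUNNEL_ID is still the placeholder"; rc=1; fi
  return "$rc"
}

if check_env .env; then echo "Format is valid"; else echo "Correct .env"; fi
```

The check can’t tell a well-formed wrong domain, such as the example `abc123.tunnel.anthropic.com`, from the correct one.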

### Write docker-compose.yaml

<Warning>
  The proxy doesn’t authenticate its caller, so any process that can reach it can reach your MCP servers.
</Warning>

Keep other processes away from the proxy:

* Keep the Compose file free of `ports` entries.
* Keep other containers off the Docker network that Compose creates.
* Limit who can run processes on the host.

Create the Compose file.

```bash
cat > docker-compose.yaml <<'EOF'
x-hardening: &hardening
  user: "65532:65532"
  read_only: true
  security_opt:
    - no-new-privileges:true
  cap_drop:
    - ALL
  logging:
    options:
      max-size: "10m"
      max-file: "3"

services:
  setup:
    <<: *hardening
    image: ${PROXY_IMAGE:?}
    entrypoint: ["/setup"]
    command:
      - init
      - --api-url=https://api.anthropic.com
      - --output=dir:/data
      - --transport=relay
      - --tunnel-id=${TUNNEL_ID:?}
      - --tunnel-domain=${TUNNEL_DOMAIN:?}
      - --skip-token
      - --register-ca
    volumes:
      - ./data:/data
    profiles: ["setup"]

  mcp-proxy:
    <<: *hardening
    image: ${PROXY_IMAGE:?}
    command: ["-config=/etc/mcp-gateway/config.yaml", "-tunnel-domain=${TUNNEL_DOMAIN:?}"]
    # Only these files: the proxy must not read the CA key or the connect token.
    volumes:
      - {type: bind, source: ./config/mcp-proxy.yaml, target: /etc/mcp-gateway/config.yaml, read_only: true, bind: {create_host_path: false}}
      - {type: bind, source: ./data/tls.crt, target: /data/tls.crt, read_only: true, bind: {create_host_path: false}}
      - {type: bind, source: ./data/tls.key, target: /data/tls.key, read_only: true, bind: {create_host_path: false}}
    restart: unless-stopped
    # Longer than shutdown_timeout in the proxy config
    stop_grace_period: 35s

  tunnel-client:
    <<: *hardening
    image: ${TUNNEL_CLIENT_IMAGE:?}
    command: ["connect", "--config=/etc/tunnel-client/config.yaml"]
    environment:
      TUNNEL_ID: ${TUNNEL_ID:?}
    # Compose stops the client before the proxy, and restarts it with the proxy.
    depends_on:
      mcp-proxy: {condition: service_started, restart: true}
    volumes:
      - {type: bind, source: ./config/tunnel-client.yaml, target: /etc/tunnel-client/config.yaml, read_only: true, bind: {create_host_path: false}}
      - {type: bind, source: ./data/connect-token, target: /etc/tunnel-client/connect-token, read_only: true, bind: {create_host_path: false}}
    restart: unless-stopped
    # Longer than drain_timeout in the client config
    stop_grace_period: 70s
EOF
```
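
To confirm that the file parses and publishes no ports, you can search the configuration that Compose renders. This bash script is a sketch, and `publishes_ports` is a hypothetical helper.

```bash
# Hypothetical helper: succeeds when the YAML on standard input has a ports key
publishes_ports() {
  grep -Eq '^ *ports:'
}

# --profile setup includes the setup service in the rendered configuration
if rendered=$(docker compose --profile setup config); then
  if publishes_ports <<< "$rendered"; then
    echo "Remove the ports entries"
  else
    echo "No published ports"
  fi
else
  echo "Compose could not render the configuration"
fi
```

The rendered configuration also includes any override file that Compose merges in, which a search of `docker-compose.yaml` alone would miss.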

### Add forward proxy values

Skip this section unless your network has a forward proxy.

<Steps>
  <Step title="Prepare the forward proxy’s address">
    Give the setup component and the tunnel client the forward proxy’s address in the `HTTPS_PROXY` environment variable:

    * Start the address with `http://`.
    * Don’t set `HTTP_PROXY`. You need no `NO_PROXY`, because only connections to Anthropic use the forward proxy.
    * If the forward proxy requires credentials, prefer a rule that lets the stack through without them.
  </Step>

  <Step title="Add the address to the Compose file">
    In `docker-compose.yaml`, add a line such as `HTTPS_PROXY: http://proxy.example.corp:3128` under `environment` for each of these services:

    * **`tunnel-client`:** Use its existing `environment` key.
    * **`setup`:** Add an `environment` key. Skip this service if you use your own server certificate, because that option deletes it.
  </Step>

  <Step title="Use any images that you built">
    Point the deployment at each image that you built for the forward proxy, if any.

    In `.env`, set `PROXY_IMAGE` for `tunnel-gateway` and `TUNNEL_CLIENT_IMAGE` for `tunnel-client`, each as `<repository>@<digest>`. Sign in to your registry on each host.
  </Step>
</Steps>
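
The following bash script shows how the two `environment` keys might look after the edit and checks them against the address rules. It’s a minimal sketch: `check_proxy_env` is a hypothetical helper, the sample leaves out the other keys, and the address is the example from the steps.

```bash
# Hypothetical helper: checks Compose YAML on standard input against the address rules
check_proxy_env() {
  local text
  text=$(cat)
  if grep -Eq '^ *HTTP_PROXY:' <<< "$text"; then
    echo "Remove HTTP_PROXY"
    return 1
  fi
  # Fails on any HTTPS_PROXY value that doesn't start with http://
  if grep -E '^ *HTTPS_PROXY:' <<< "$text" | grep -Evq 'HTTPS_PROXY: *"?http://'; then
    echo "Start HTTPS_PROXY with http://"
    return 1
  fi
  echo "HTTPS_PROXY entries: $(grep -Ec '^ *HTTPS_PROXY:' <<< "$text")"
}

# Sample input with only the relevant keys; prints "HTTPS_PROXY entries: 2"
check_proxy_env <<'EOF'
services:
  setup:
    environment:
      HTTPS_PROXY: http://proxy.example.corp:3128
  tunnel-client:
    environment:
      TUNNEL_ID: ${TUNNEL_ID:?}
      HTTPS_PROXY: http://proxy.example.corp:3128
EOF
```

To check the real deployment, pipe `docker compose --profile setup config` into the helper. Expect two entries, or one if the `setup` service is gone.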

### Write the proxy and client configs

The tunnel stack needs at least one [route to a server](https://platform.claude.com/docs/en/agents-and-tools/mcp-tunnels/claude-enterprise/overview#how-it-works). Each route follows these rules:

* **Name:** Use lowercase letters, digits, and hyphens.
* **Internal URL:** Use the form `scheme://host:port` with no path. An `https://` URL also needs `include_system_cas` or a mounted `ca_file` from the [proxy settings](https://platform.claude.com/docs/en/agents-and-tools/mcp-tunnels/claude-enterprise/configuration#proxy-settings).
* **Server:** Route only to MCP servers that [require OAuth](https://platform.claude.com/docs/en/agents-and-tools/mcp-tunnels/claude-enterprise/security#require-authentication) and, if sign-in needs it, to their authorization server. That server needs a route for [OAuth sign-in through a tunnel](https://platform.claude.com/docs/en/agents-and-tools/mcp-tunnels/claude-enterprise/oauth) if it’s inside your network or its source-IP allowlist blocks Anthropic.
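
The name and URL rules can be sketched as a format check in a bash script. `valid_route` is a hypothetical helper, and it assumes an `http` or `https` scheme and a hostname or IPv4 address.

```bash
# Hypothetical helper: $1 = route name, $2 = internal URL
valid_route() {
  printf '%s\n' "$1" | grep -Eqx '[a-z0-9-]+' &&
    # Assumption: http or https only, and no IPv6 literals
    printf '%s\n' "$2" | grep -Eqx 'https?://[A-Za-z0-9.-]+:[0-9]+'
}

valid_route docs http://docs-mcp.example.corp:8080 && echo "Valid route"
valid_route docs http://docs-mcp.example.corp:8080/mcp || echo "Invalid route: the URL has a path"
```

The server’s path, such as `/mcp`, belongs in the connector URL, not in the route.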

For another install of an existing tunnel, use the same routes.

From the deployment directory, create the config files with these edits:

* Replace `docs` and `search` with your routes. List each one twice: under `routes` in the proxy config and by name under `servers` in the tunnel client config.
* To protect against server-side request forgery, set `upstream.allowed_ips` to the narrowest ranges that cover the servers that you route to.
* Leave `${TUNNEL_ID}` as written.

```bash
cat > config/mcp-proxy.yaml <<'EOF'
listen_addr: ":8080"
log_level: info
shutdown_timeout: 30s
# With this setting, the proxy refuses unknown keys in this file.
local_tunnel_client: true
tls:
  cert_file: /data/tls.crt
  key_file: /data/tls.key
routes:
  docs: http://docs-mcp.example.corp:8080
  search: http://10.0.12.7:9000
upstream:
  allowed_ips:
    - 10.0.0.0/8
EOF

cat > config/tunnel-client.yaml <<'EOF'
relay:
  tunnel_id: ${TUNNEL_ID}
  token_file: /etc/tunnel-client/connect-token
proxy:
  url: http://mcp-proxy:8080
  allow_non_loopback: true
drain_timeout: 60s
servers:
  - name: docs
  - name: search
EOF

chmod 644 config/*.yaml
```
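
Because each route appears in both files, it’s easy to update only one. This bash script is a sketch that compares the two lists: the three functions are hypothetical helpers, and they assume the one-entry-per-line layout of these configs instead of parsing YAML.

```bash
# Hypothetical helper: sorted keys under the top-level routes key of file $1
route_names() {
  awk '/^routes:/ {on = 1; next}
       /^[^ #]/ {on = 0}
       on && /^ +[a-z0-9-]+:/ {sub(/:.*/, "", $1); print $1}' "$1" | sort
}

# Hypothetical helper: sorted names under the top-level servers key of file $1
server_names() {
  awk '/^servers:/ {on = 1; next}
       /^[^ #-]/ {on = 0}
       on && $2 == "name:" {print $3}' "$1" | sort
}

# Succeeds when there is at least one route and both lists are the same
routes_match() {
  local routes servers
  routes=$(route_names "$1")
  servers=$(server_names "$2")
  [ -n "$routes" ] && [ "$routes" = "$servers" ]
}

if routes_match config/mcp-proxy.yaml config/tunnel-client.yaml; then
  echo "Routes and servers match"
else
  echo "Routes and servers differ"
fi
```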

## Set up the certificates

If you use your own certificates and the tunnel already has a setup token, first [revoke the setup token](https://platform.claude.com/docs/en/agents-and-tools/mcp-tunnels/claude-enterprise/setup-docker-compose#revoke-the-setup-token) and check the tunnel’s CAs. Then, return here, and skip that step when you reach it.

<Tabs>
  <Tab title="Setup token">
    From the deployment directory, run the setup component, which writes its CA and the proxy’s server certificate to `data/` and keeps a CA that it finds there. Paste the setup token at the prompt.

    ```bash
    (
      printf 'Setup token: '; read -rs API_TOKEN; echo
      export API_TOKEN
      docker compose run --rm -T -e API_TOKEN setup </dev/null
    )
    ```

    The log ends with `init completed successfully`.

    If setup fails, keep `data/`, correct the [setup error](https://platform.claude.com/docs/en/agents-and-tools/mcp-tunnels/claude-enterprise/troubleshooting#setup-errors), and run the command again.
  </Tab>

  <Tab title="Your own CA">
    The CA lasts 5 years. [Replace your own CA](https://platform.claude.com/docs/en/agents-and-tools/mcp-tunnels/claude-enterprise/replace-the-ca#replace-your-own-ca) more than 90 days before it expires.

    If you already created a CA for this option, such as one that several clusters share, reuse it as long as it’s active on the tunnel and setup hasn’t refused it. In that case, use its files (`ca.crt` and `ca.key`) and skip the first two steps.

    <Steps>
      <Step title="Create the CA">
        <Warning>
          Keep your company CA out of the deployment. Anyone who can read the namespace’s Secrets (Kubernetes) or `data/` (Docker Compose) can read the CA key.
        </Warning>

        In a new, empty directory, create a CA for this tunnel only.

        ```bash
        (umask 077; openssl req -x509 -newkey ec -pkeyopt ec_paramgen_curve:secp384r1 \
          -pkeyopt ec_param_enc:named_curve -nodes -sha384 -days 1825 -keyout ca.key -out ca.crt \
          -config <(printf '%s\n' '[req]' prompt=no distinguished_name=dn x509_extensions=ca \
            '[dn]' 'CN=MCP Tunnel CA' '[ca]' basicConstraints=critical,CA:TRUE,pathlen:0 \
            keyUsage=critical,keyCertSign,cRLSign subjectKeyIdentifier=hash))
        ```
      </Step>

      <Step title="Add the CA to the tunnel">
        With an Owner, [add the CA to the tunnel](https://platform.claude.com/docs/en/agents-and-tools/mcp-tunnels/claude-enterprise/manage-your-certificates#add-a-ca-to-the-tunnel).
      </Step>

      <Step title="Point the setup component at the CA">
        In `docker-compose.yaml`, replace the `--register-ca` line with this one.

        ```yaml docker-compose.yaml
              - --ca-dir=/data/own-ca
        ```
      </Step>

      <Step title="Copy the CA and run setup">
        From the deployment directory, copy the CA into `data/` and run setup.

        ```bash
        sudo install -d -m 0700 -o 65532 -g 65532 data/own-ca &&
          sudo install -m 0400 -o 65532 -g 65532 /path/to/ca.crt /path/to/ca.key data/own-ca/ &&
          docker compose run --rm -T setup
        ```

        The log ends with `init completed successfully`. If it doesn’t, correct the [setup error](https://platform.claude.com/docs/en/agents-and-tools/mcp-tunnels/claude-enterprise/troubleshooting#setup-errors).
      </Step>

      <Step title="Secure the CA key">
        Move the CA’s `ca.key` from the directory where you created it to your secrets manager. If you reused a CA, delete your working copy of `ca.key`.

        Keep the copy in `data/own-ca`, which setup reads.
      </Step>
    </Steps>
  </Tab>

  <Tab title="Your own server certificate">
    The deployment runs no setup component and no renewal job, so [renew your server certificate](https://platform.claude.com/docs/en/agents-and-tools/mcp-tunnels/claude-enterprise/manage-your-certificates#renew-your-server-certificate) before it expires.

    <Warning>
      Dedicate the CA to the tunnel. Anyone who holds a connect token can impersonate your proxy if they can get a certificate for your tunnel domain from your CA.
    </Warning>

    If you already created a CA for this option and it’s active on the tunnel, use its `ca.crt` and skip steps 1 and 3, because a new CA takes one of the tunnel’s two places for CAs.

    Create and check the certificates before you deploy:

    <Steps>
      <Step title="Create the CA">
        In your certificate system, create a self-signed root CA that meets all the [CA certificate requirements](https://platform.claude.com/docs/en/agents-and-tools/mcp-tunnels/claude-enterprise/certificate-requirements#ca-certificate-requirements). Save its certificate as `ca.crt`.
      </Step>

      <Step title="Issue the server certificate">
        Directly from that CA, issue `tls.crt` and `tls.key` that meet all the [server certificate requirements](https://platform.claude.com/docs/en/agents-and-tools/mcp-tunnels/claude-enterprise/certificate-requirements#server-certificate-requirements). With the domain from the tunnel’s page, name one of these:

        * The wildcard `*.<your-tunnel-domain>`
        * Each route’s hostname, such as `docs.abc123.tunnel.anthropic.com`
      </Step>

      <Step title="Add the CA to the tunnel">
        With an Owner, [add the CA to the tunnel](https://platform.claude.com/docs/en/agents-and-tools/mcp-tunnels/claude-enterprise/manage-your-certificates#add-a-ca-to-the-tunnel).
      </Step>

      <Step title="Check the server certificate">
        [Check the server certificate](https://platform.claude.com/docs/en/agents-and-tools/mcp-tunnels/claude-enterprise/manage-your-certificates#check-a-server-certificate), and continue only if it passes.
      </Step>

      <Step title="Remove the setup component">
        Delete the `setup` service from `docker-compose.yaml`.
      </Step>

      <Step title="Give the certificate to the proxy">
        From the deployment directory, copy the certificate and its key into `data/`.

        ```bash
        sudo install -m 0600 -o 65532 -g 65532 /path/to/tls.crt /path/to/tls.key data/
        ```
      </Step>
    </Steps>
  </Tab>
</Tabs>
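
If you use your own server certificate, this bash script sketches three basic properties of your working copies: the CA issued `tls.crt`, the certificate covers a route’s hostname, and `tls.key` belongs to it. `check_server_cert` is a hypothetical helper that assumes all three files are in one directory, and it doesn’t replace the full server certificate check.

```bash
# Hypothetical helper: $1 = directory with ca.crt, tls.crt, and tls.key; $2 = route hostname
check_server_cert() {
  # -trusted uses only this CA, not the system trust store
  openssl verify -trusted "$1/ca.crt" -verify_hostname "$2" "$1/tls.crt" &&
    # The certificate and the key must hold the same public key
    [ "$(openssl x509 -in "$1/tls.crt" -noout -pubkey)" = "$(openssl pkey -in "$1/tls.key" -pubout)" ]
}

if check_server_cert /path/to docs.abc123.tunnel.anthropic.com; then
  echo "Chain, hostname, and key match"
else
  echo "Check failed"
fi
```

Without a wildcard certificate, run the check once for each route’s hostname.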

### Revoke the setup token

With the **Setup token** option, revoke the token as soon as setup succeeds. A running install and its renewals don’t need it.

If no setup token was created for the tunnel, skip the following steps.

<Warning>
  Until the setup token is revoked or expires, its holder can add or revoke a CA on the tunnel.
</Warning>

To revoke a setup token and check the tunnel’s CAs, do these steps once for each token:

<Steps>
  <Step title="Revoke the token">
    If the token isn’t revoked yet, ask an Owner to revoke it under **Setup tokens** on the tunnel’s page.
  </Step>

  <Step title="Print the CA fingerprints">
    [Print the CA fingerprint](https://platform.claude.com/docs/en/agents-and-tools/mcp-tunnels/claude-enterprise/check-a-tunnel#print-the-ca-fingerprint) of each install of the tunnel, including stopped ones and any that share a cluster or host. Use each install’s own name and cluster context on Helm or its own deployment directory on Docker Compose. An added host uses its first host’s CA.
  </Step>

  <Step title="Compare the fingerprints with the tunnel’s page">
    Ask the Owner to compare the fingerprints with **Certificates** on the tunnel’s page, because revoking the token doesn’t remove a CA that it added. Don’t expect a forward proxy’s CA among them.
  </Step>
</Steps>
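
The comparison looks for a CA that the page lists and no install holds. This bash script is a sketch of that set difference: the helpers, the file names, and the short sample values are hypothetical, and it assumes that both lists hold hexadecimal fingerprints from the same hash algorithm, one per line.

```bash
# Hypothetical helper: drops any "label=" prefix, colons, spaces, and blank lines, then lowercases and sorts
normalize() {
  sed 's/.*=//' | tr -d ': ' | tr 'A-F' 'a-f' | sed '/^$/d' | sort -u
}

# Hypothetical helper: prints fingerprints that are in file $1 (page) but not in file $2 (installs)
unexplained() {
  comm -23 <(normalize < "$1") <(normalize < "$2")
}

# Made-up sample values, shorter than real fingerprints
dir=$(mktemp -d)
printf '%s\n' 'aabb01' 'ccdd02' > "$dir/page.txt"
printf '%s\n' 'Fingerprint=AA:BB:01' > "$dir/installs.txt"

# Prints ccdd02
unexplained "$dir/page.txt" "$dir/installs.txt"
```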

If nobody can account for a listed CA, work with an Owner to follow [Revoke an unused certificate](https://platform.claude.com/docs/en/agents-and-tools/mcp-tunnels/claude-enterprise/repairs#revoke-an-unused-certificate), which first rules out an old CA that an install still serves. If the CA is still unexplained after that check, also [respond to a compromised MCP tunnel](https://platform.claude.com/docs/en/agents-and-tools/mcp-tunnels/claude-enterprise/respond-to-a-compromise), even if the Owner revoked it.

## Start the stack

From the deployment directory, store the connect token in `data/connect-token`.

```bash
(
  sudo -v && printf 'Connect token: ' && read -rs TOKEN; echo
  [ -n "$TOKEN" ] && printf %s "$TOKEN" |
    sudo install -m 0400 -o 65532 -g 65532 /dev/stdin data/connect-token &&
    sudo ls -l data/connect-token
)
```

The listing shows the current time and a size above zero.

Then, start the stack.

```bash
docker compose up -d
```

### Schedule certificate renewal

Skip this section only if you use your own server certificate.

The server certificate lasts 90 days. A daily command [renews the server certificate](https://platform.claude.com/docs/en/agents-and-tools/mcp-tunnels/claude-enterprise/maintain#renew-the-server-certificate) when 30 or fewer days remain. To test and schedule the command, follow these steps:

<Steps>
  <Step title="Test the command">
    Put the deployment directory’s path in this command and run it once.

    ```bash
    cd /path/to/mcp-tunnel && docker compose run --rm -T setup renew-cert --output=dir:/data --renew-before=720h
    ```

    On a new install, the log shows `server certificate not yet due for renewal; skipping`.
  </Step>

  <Step title="Schedule the command">
    Schedule the command daily as a user with access to Docker, for example with cron, and alert when it fails.
  </Step>
</Steps>
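
With cron, the schedule could look like the entry that this bash script prints. It’s a minimal sketch: `cron_line` is a hypothetical helper, the 03:17 start time is arbitrary, and `logger` stands in for your alerting, on the assumption that you monitor syslog errors.

```bash
# Hypothetical helper: prints a daily crontab entry for deployment directory $1
# Assumptions: the path has no spaces or % signs, and docker is on cron's PATH
cron_line() {
  # 720h is 30 days; logger runs when cd or the renewal fails
  printf '17 3 * * * cd %s && docker compose run --rm -T setup renew-cert --output=dir:/data --renew-before=720h || logger -p user.err -t mcp-tunnel "Certificate renewal failed"\n' "$1"
}

cron_line /path/to/mcp-tunnel
```

Add the printed line with `crontab -e` as the user with access to Docker.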

### Protect the data directory

The `data/` directory holds the TLS key, the connect token, and, unless you use your own server certificate, the CA key. Protect it with your file-permission and encryption-at-rest controls, and treat access to Docker as root access. Keep an encrypted backup of the directory, and update it after each new CA or token.
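
If you have no backup tool for secrets, one option is to stream an archive through OpenSSL so that no unencrypted copy reaches the disk. These bash functions are a sketch: their names and the cipher settings are assumptions, and the passphrase file is one that you fetch from your secrets manager.

```bash
# Hypothetical helpers: stream filters keyed by the passphrase in file $1
# Assumption: AES-256-CBC with PBKDF2 meets your requirements
encrypt() { openssl enc -aes-256-cbc -pbkdf2 -iter 600000 -salt -pass "file:$1"; }
decrypt() { openssl enc -d -aes-256-cbc -pbkdf2 -iter 600000 -pass "file:$1"; }

# Hypothetical helper: writes an encrypted archive of data/ to file $2
backup_data() (
  set -o pipefail  # Fail when tar fails, not only when openssl does
  umask 077        # Only the current user can read the backup
  sudo tar --numeric-owner -cf - data | encrypt "$1" > "$2"
)
```

From the deployment directory, run `backup_data /path/to/passphrase data.tar.enc`, and move the file off the host. `openssl enc` doesn’t detect tampering, so store the backup where only administrators can write.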

### Check the connection

Search the tunnel client’s log for `relay authenticated`, which shows that Anthropic accepted the [connect token](https://platform.claude.com/docs/en/agents-and-tools/mcp-tunnels/claude-enterprise/limits#tunnel-credentials).

```bash
docker compose logs tunnel-client | grep -E "relay authenticated|at capacity"
```

The `relay authenticated` lines list your route names, and no `at capacity` line appears.

If your output differs, find your case in [Check an MCP tunnel](https://platform.claude.com/docs/en/agents-and-tools/mcp-tunnels/claude-enterprise/check-a-tunnel#check-the-connection). Only the tool call in [Verify](https://platform.claude.com/docs/en/agents-and-tools/mcp-tunnels/claude-enterprise/setup-docker-compose#verify) proves that the domain and the certificate are correct.
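
For a deployment script, the two log conditions can be reduced to an exit status. This bash sketch uses a hypothetical helper, `connection_ok`, that matches only the two phrases and doesn’t check the route names.

```bash
# Hypothetical helper: succeeds when the log on standard input has
# "relay authenticated" and has no "at capacity"
connection_ok() {
  case "$(cat)" in
    *"at capacity"*) return 1 ;;
    *"relay authenticated"*) return 0 ;;
    *) return 1 ;;
  esac
}

if docker compose logs tunnel-client | connection_ok; then
  echo "Connected"
else
  echo "Read the tunnel-client log"
fi
```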

## Add your servers as connectors

For another install of an existing tunnel, skip each server that already has a connector.

Each MCP server needs one custom connector. Its URL joins the route name, the tunnel domain from the tunnel’s page, and the server’s path, as in `https://docs.abc123.tunnel.anthropic.com/mcp`.
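
With several routes, you can print the URLs to hand to the Owner. This bash sketch uses a hypothetical helper, `connector_url`, with the example routes and domain, and it assumes that both servers use the path `/mcp`.

```bash
# Hypothetical helper: $1 = route name, $2 = tunnel domain, $3 = server path
connector_url() {
  printf 'https://%s.%s/%s\n' "$1" "$2" "${3#/}"  # ${3#/} drops a leading slash
}

# Assumption: both example servers listen on /mcp
for route in docs search; do
  connector_url "$route" abc123.tunnel.anthropic.com /mcp
done
```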

If the OAuth authorization server is inside your network or its source-IP allowlist blocks Anthropic, first find its case:

* **No route on the tunnel:** [Set up OAuth sign-in](https://platform.claude.com/docs/en/agents-and-tools/mcp-tunnels/claude-enterprise/oauth) in place of the following steps.
* **A route and no [split metadata](https://platform.claude.com/docs/en/agents-and-tools/mcp-tunnels/claude-enterprise/oauth#publish-split-metadata):** [Set the Tunnel OAuth configuration](https://platform.claude.com/docs/en/agents-and-tools/mcp-tunnels/claude-enterprise/oauth#set-the-tunnel-oauth-configuration) in place of the following steps.
* **A route and split metadata:** Check that `authorization_servers` in this MCP server’s `/.well-known/oauth-protected-resource` lists that route’s hostname, or sign-in can fail. If it does, continue. If it doesn’t, edit that document as step 4 of [Publish split metadata](https://platform.claude.com/docs/en/agents-and-tools/mcp-tunnels/claude-enterprise/oauth#publish-split-metadata) shows.
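
For the split metadata case, the check on `authorization_servers` can be sketched as a bash script. `lists_host`, the route name `auth`, and the sample document are hypothetical, and the text match assumes `https://` URLs with unescaped slashes.

```bash
# Hypothetical helper: succeeds when the JSON on standard input lists host $1 in authorization_servers
lists_host() {
  tr -d ' \t\r\n' |
    grep -o '"authorization_servers":\[[^]]*\]' |
    grep -Fq -e "\"https://$1\"" -e "\"https://$1/"
}

# Hypothetical sample document for a route named auth
sample='{
  "resource": "https://docs.abc123.tunnel.anthropic.com/mcp",
  "authorization_servers": ["https://auth.abc123.tunnel.anthropic.com"]
}'

printf '%s\n' "$sample" | lists_host auth.abc123.tunnel.anthropic.com && echo "Listed"
```

To check a real server, pipe in its document, for example from `curl -fsS http://docs-mcp.example.corp:8080/.well-known/oauth-protected-resource`.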

Give an Owner the connector URL, the [authentication settings](https://claude.com/docs/connectors/custom/add-unlisted#choose-authentication-settings) to choose, and any OAuth client ID. To add the connector, the Owner then follows these steps:

<Steps>
  <Step title="Start a custom connector">
    In claude.ai, go to **Organization settings > Connectors** and click **Add** or **Add connector**. Select the custom connector option. If the dialog asks for a type, select **Web**.
  </Step>

  <Step title="Enter the URL, name, and authentication settings">
    Enter the connector URL, check or enter the name, and then choose the authentication settings.
  </Step>

  <Step title="Add the connector">
    Leave **Tunnel OAuth configuration** off and click **Add**.
  </Step>
</Steps>

## Verify

For another install of an existing tunnel, repeat the following test until this install’s `mcp-proxy` log shows `request completed` with status `200` or `202`.

Test the tunnel with a member of your organization. The member finds the connector in their connector settings in claude.ai and clicks **Connect** to sign in, as [Add a connector by URL](https://claude.com/docs/connectors/custom/add-unlisted#add-a-connector-by-url) describes. Then, the member asks Claude to use one of the connector’s tools.

Within 2 minutes of the call, run the following command.

```bash
docker compose logs --since 2m mcp-proxy | grep "request completed"
```

Find the line with the connector’s hostname in `request_host`. Your MCP server’s response is in `status`:

* **`200` or `202` at the time of the request:** The tunnel works.
* **`401` before sign-in:** This is normal.
* **No line or another status for the call:** [Find where the request failed](https://platform.claude.com/docs/en/agents-and-tools/mcp-tunnels/claude-enterprise/check-a-tunnel#find-where-a-request-failed).

With several clusters or hosts, read the log on each, and repeat the call until each one shows a new line, unless your procedure names the install to test.

## Clean up

[Remove the tunnel](https://platform.claude.com/docs/en/agents-and-tools/mcp-tunnels/claude-enterprise/remove-a-tunnel) only when you no longer need it.

## More on MCP tunnels

<CardGroup cols={2}>
  <Card title="How MCP tunnels work" icon="link" href="https://platform.claude.com/docs/en/agents-and-tools/mcp-tunnels/claude-enterprise/overview">
    Get access and follow a request’s path.
  </Card>

  <Card title="Set up with Helm" icon="rocket" href="https://platform.claude.com/docs/en/agents-and-tools/mcp-tunnels/claude-enterprise/setup">
    Deploy on Kubernetes and test a tool call.
  </Card>

  <Card title="Migration" icon="code" href="https://platform.claude.com/docs/en/agents-and-tools/mcp-tunnels/claude-enterprise/migration">
    Upgrade a release or leave research preview.
  </Card>

  <Card title="Troubleshooting" icon="tool" href="https://platform.claude.com/docs/en/agents-and-tools/mcp-tunnels/claude-enterprise/troubleshooting">
    Match a symptom or an error to its fix.
  </Card>
</CardGroup>

## Reference

<CardGroup cols={2}>
  <Card title="Configuration" icon="settings" href="https://platform.claude.com/docs/en/agents-and-tools/mcp-tunnels/claude-enterprise/configuration">
    Proxy settings and chart values.
  </Card>

  <Card title="Network requirements" icon="link" href="https://platform.claude.com/docs/en/agents-and-tools/mcp-tunnels/claude-enterprise/network-requirements">
    Hostnames, ports, and forward proxy settings.
  </Card>

  <Card title="Limits and credentials" icon="list" href="https://platform.claude.com/docs/en/agents-and-tools/mcp-tunnels/claude-enterprise/limits">
    Credential lifetimes and maximums.
  </Card>

  <Card title="Security model" icon="shield" href="https://platform.claude.com/docs/en/agents-and-tools/mcp-tunnels/claude-enterprise/security">
    What a tunnel protects and what remains.
  </Card>

  <Card title="Setup repairs" icon="tool" href="https://platform.claude.com/docs/en/agents-and-tools/mcp-tunnels/claude-enterprise/repairs">
    Run setup again or revoke an unused CA.
  </Card>

  <Card title="Releases" icon="list" href="https://platform.claude.com/docs/en/agents-and-tools/mcp-tunnels/claude-enterprise/releases">
    Versions and digests.
  </Card>

  <Card title="Wrong domain or ID" icon="tool" href="https://platform.claude.com/docs/en/agents-and-tools/mcp-tunnels/claude-enterprise/correct-a-domain-or-id">
    Correct the value that setup stored.
  </Card>

  <Card title="Certificate requirements" icon="lock" href="https://platform.claude.com/docs/en/agents-and-tools/mcp-tunnels/claude-enterprise/certificate-requirements">
    Rules for your CA and server certificate.
  </Card>
</CardGroup>