---
title: Set up an MCP tunnel in Claude Enterprise with Helm
url: https://platform.claude.com/docs/en/agents-and-tools/mcp-tunnels/claude-enterprise/setup
description: Create a tunnel in claude.ai, deploy the tunnel stack to Kubernetes with Helm, Argo CD, or kubectl, and add your MCP servers as connectors.
---

You, the engineer, deploy the [tunnel stack](https://platform.claude.com/docs/en/agents-and-tools/mcp-tunnels/claude-enterprise/overview#how-it-works) with Helm, Argo CD, `kubectl apply`, or Kustomize. An Owner (someone with the Owner or Primary Owner role) does the steps in claude.ai. Run the commands in bash or zsh. For a Linux host, [set up the tunnel with Docker Compose](https://platform.claude.com/docs/en/agents-and-tools/mcp-tunnels/claude-enterprise/setup-docker-compose) instead.

If you already have a research preview tunnel in claude.ai, first read [Upgrading from research preview](https://platform.claude.com/docs/en/agents-and-tools/mcp-tunnels/claude-enterprise/migration#upgrading-from-research-preview). The page for such a tunnel shows a **Beta** badge or **Beta token**, or has no **Connect tokens** section.

## Prerequisites

You need the following for the deployment:

* A Kubernetes cluster with room for three pods that each request 1 CPU and 1 GiB of memory (two run by default, and a rollout adds a third)
* `kubectl` and Helm 3.19 or later
* [cosign 3 or later](https://docs.sigstore.dev/cosign/system_config/installation/)
* OpenSSL 3
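
One way to check these tool versions is the following sketch. The function names are hypothetical, and it assumes that your `sort` supports `-V` and that each tool prints its version in the usual format.

```bash
# Hypothetical helper: succeeds when version $1 is at least version $2.
version_at_least() {
  [ "$(printf '%s\n%s\n' "$1" "$2" | sort -V | head -n 1)" = "$2" ]
}

# Hypothetical helper: takes a tool name, a minimum version, and the tool's version output.
check_tool() {
  have=$(printf '%s\n' "$3" | grep -Eo '[0-9]+\.[0-9]+(\.[0-9]+)?' | head -n 1)
  if [ -n "$have" ] && version_at_least "$have" "$2"; then
    echo "ok: $1 $have"
  else
    echo "needs $2 or later: $1 ${have:-not found}"
  fi
}

check_prerequisites() {
  check_tool helm 3.19 "$(helm version --short 2>/dev/null)"
  # Assumption: cosign prints its version on a GitVersion line.
  check_tool cosign 3.0 "$(cosign version 2>&1 | grep GitVersion)"
  # Match the OpenSSL name so that a LibreSSL build doesn't pass.
  check_tool openssl 3.0 "$(openssl version 2>/dev/null | grep '^OpenSSL')"
}
```

Save the functions to a file, `source` it, and run `check_prerequisites`.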

You also need the following in your organization and its network:

* [Access to MCP tunnels](https://platform.claude.com/docs/en/agents-and-tools/mcp-tunnels/claude-enterprise/overview#get-access), which you request from your Anthropic account team
* The Enterprise plan, an Owner, and a location in one of the [supported regions](https://platform.claude.com/docs/en/api/supported-regions)
* API key creation turned on, because an Owner [can’t create the tunnel’s tokens](https://platform.claude.com/docs/en/agents-and-tools/mcp-tunnels/claude-enterprise/troubleshooting#creating-tunnel-tokens-is-turned-off-for-this-organization) without it
* If you have an [IP allowlist](https://platform.claude.com/docs/en/agents-and-tools/mcp-tunnels/claude-enterprise/network-requirements#ip-allowlist), an entry that an Owner adds for the egress address of the deployment or its forward proxy
* A firewall that allows DNS and [outbound connections](https://platform.claude.com/docs/en/agents-and-tools/mcp-tunnels/claude-enterprise/network-requirements#outbound-connections) on TCP 443 to the required hostnames
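
A rough way to test the firewall rule is to try an HTTPS connection to each required hostname and read the `curl` exit code. This sketch assumes that `curl` is installed and that you run it from a machine with the same egress path as the cluster. The `check_host` name is hypothetical.

```bash
# Hypothetical helper: reports whether DNS and TCP 443 appear to work for host $1.
check_host() {
  rc=0
  # Without -f, any HTTP response counts as success, because only the connection matters here.
  curl -s -o /dev/null --connect-timeout 5 --max-time 15 "https://$1/" || rc=$?
  case $rc in
    0) echo "$1: reachable" ;;
    6) echo "$1: DNS lookup failed" ;;
    7|28) echo "$1: connection refused or timed out" ;;
    *) echo "$1: curl exit code $rc" ;;
  esac
}
```

After you `source` the function, run it once for each hostname on the network requirements page, for example `check_host api.anthropic.com`.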

Your MCP servers must use the Streamable HTTP transport, [require OAuth](https://platform.claude.com/docs/en/agents-and-tools/mcp-tunnels/claude-enterprise/security#require-authentication), and fit the [limits for MCP servers](https://platform.claude.com/docs/en/agents-and-tools/mcp-tunnels/claude-enterprise/limits#limits-to-design-for).

If your network has a forward proxy, first [set up the forward proxy](https://platform.claude.com/docs/en/agents-and-tools/mcp-tunnels/claude-enterprise/forward-proxy). Skip that setup if you already did it for this install, or if you’re following [Add a host](https://platform.claude.com/docs/en/agents-and-tools/mcp-tunnels/claude-enterprise/several-installs#add-a-host), which copies the first host’s files.

## Choose who creates the certificates

The stack’s proxy (`mcp-proxy`) needs a server certificate from a certificate authority (CA) that the tunnel trusts. The stack’s setup component can create both the CA and the server certificate. It uses an Owner’s setup token to add the CA through the [tunnel certificate API](https://platform.claude.com/docs/en/agents-and-tools/mcp-tunnels/claude-enterprise/limits#tunnel-certificate-api), which is in beta.

`kubectl apply` and Kustomize need the **Your own server certificate** option. If several clusters share one CA, you need one of the first two options in the following table.

Choose the first option that fits, and tell the Owner whether you need a setup token.

| Option | Use when | Trade-off |
| ----- | ----- | ----- |
| Your own server certificate | The CA key must stay out of the deployment | You create a dedicated CA, and you issue and renew the certificate |
| Your own CA | The deployment can’t have a setup token or access to `api.anthropic.com` | You create the CA, and its key is in the deployment |
| Setup token | Neither of the others fits | The CA key is in the deployment |

The first two options use [your own certificates](https://platform.claude.com/docs/en/agents-and-tools/mcp-tunnels/claude-enterprise/certificates).

## Create a tunnel and its tokens

For another install of an existing tunnel, the Owner opens that tunnel’s page in place of step 1 and names the new connect token for this install.

After your organization has [access to MCP tunnels](https://platform.claude.com/docs/en/agents-and-tools/mcp-tunnels/claude-enterprise/overview#get-access), an Owner creates the tunnel and its tokens with these steps:

<Steps>
  <Step title="Create the tunnel">
    In claude.ai, go to [**Organization settings > Tunnels**](https://claude.ai/admin-settings/tunnels) and click **Create tunnel**. Enter a name, which can’t be changed later.
  </Step>

  <Step title="Create a connect token">
    <Warning>
      Any tunnel client that connects with this token can receive any request for the tunnel.
    </Warning>

    On the tunnel’s page, under **Connect tokens**, click **Create connect token**. Enter a name and select a lifetime under **Expires in**. Copy the token, which is shown once, and record when it expires to [track expiry dates](https://platform.claude.com/docs/en/agents-and-tools/mcp-tunnels/claude-enterprise/maintain#track-expiry-dates).
  </Step>

  <Step title="Copy the ID and the domain">
    Copy the **Tunnel ID**, which starts with `tnl_`, and the **Domain**, which looks like `abc123.tunnel.anthropic.com`.
  </Step>

  <Step title="Create a setup token">
    <Warning>
      A setup token’s holder can add or revoke a CA on the tunnel.
    </Warning>

    Skip this step if the engineer uses their own certificates.

    Under **Setup tokens**, click **Create setup token** and enter a name. The token expires after 1 day unless you select 7 days under **Expires in**. Copy the token, which is shown once.
  </Step>

  <Step title="Hand over the values">
    Give the engineer the ID and the domain, and send the tokens through your organization’s secrets manager.
  </Step>
</Steps>

## Verify the release

If you built images for a forward proxy on a different release from the one that you verify here, [build the images again](https://platform.claude.com/docs/en/agents-and-tools/mcp-tunnels/claude-enterprise/forward-proxy#add-the-ca-to-the-images) on the release that you verify.

Anthropic’s release workflow signs the Helm chart and both images, `tunnel-gateway` (the proxy) and `tunnel-client`. Helm, Argo CD, and Docker don’t check these signatures, so check them before each install or upgrade.

Take the chart version and the three digests from [MCP tunnel releases](https://platform.claude.com/docs/en/agents-and-tools/mcp-tunnels/claude-enterprise/releases), not from the registry, because older signed releases also pass the signature check. Use the version and digests in place of the placeholders in each command, here and in later steps. Each digest starts with `sha256:`. If the signing identity changes, the releases page gives the new value for `--certificate-identity-regexp`.
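
A copied digest can lose characters, so you might check its format before you use it. This sketch, with a hypothetical `check_digests` name, checks only the shape of a SHA-256 digest (`sha256:` and 64 hexadecimal characters), not whether it matches the releases page.

```bash
# Hypothetical helper: prints a verdict for each argument and fails if any is malformed.
check_digests() {
  failed=0
  for digest in "$@"; do
    if printf '%s\n' "$digest" | grep -Eqx 'sha256:[0-9a-f]{64}'; then
      echo "well-formed: $digest"
    else
      echo "malformed: $digest"
      failed=1
    fi
  done
  return "$failed"
}
```

After you `source` the function, pass it the chart, gateway, and client digests as three arguments.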

With cosign 3 or later, check the signatures and the provenance.

```bash
(
  set -- \
    --certificate-identity-regexp '^https://github\.com/anthropics/(mcp-gateway|tunnel)/\.github/workflows/publish\.yml@refs/heads/main$' \
    --certificate-oidc-issuer https://token.actions.githubusercontent.com
  for REF in \
    us-docker.pkg.dev/anthropic-public-registry/charts/tunnel@<chart-digest> \
    us-docker.pkg.dev/anthropic-public-registry/images/tunnel-gateway@<gateway-digest> \
    us-docker.pkg.dev/anthropic-public-registry/images/tunnel-client@<client-digest>
  do
    cosign verify "$@" "$REF" > /dev/null &&
      cosign verify-attestation --type slsaprovenance1 "$@" "$REF" > /dev/null &&
      echo "Verified $REF" || exit 1
  done
)
```

Count the `Verified` lines:

* **Three:** Deploy by these digests. To use a [private registry](https://platform.claude.com/docs/en/agents-and-tools/mcp-tunnels/claude-enterprise/configuration#use-your-own-registry), copy the release to it.
* **Fewer:** Don’t deploy the release. Find the fix under [Verification fails](https://platform.claude.com/docs/en/agents-and-tools/mcp-tunnels/claude-enterprise/troubleshooting#verification-fails).

## Prepare the install

For [several clusters or hosts](https://platform.claude.com/docs/en/agents-and-tools/mcp-tunnels/claude-enterprise/several-installs), set up the first one here, and start each later one from that page. Each pod runs the tunnel client and the proxy, and the chart calls both the pods and the proxy `gateway`.

### Write values.yaml

<Warning>
  The proxy doesn’t authenticate its caller, so any process that can reach it can reach your MCP servers.

  The chart’s NetworkPolicy blocks all ingress to the pods only if your cluster’s network plugin enforces it, so check that it does.
</Warning>
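
One way to check enforcement is to probe a test pod before and after you apply a deny-all ingress policy. This is a sketch: the `np-test` namespace, the pod and function names, and the public `nginx` and `busybox` images are assumptions, and your cluster must be able to pull those images.

```bash
# Hypothetical helper: starts a one-off pod named $1 that fetches http://$2 and returns its exit code.
np_probe() {
  kubectl -n np-test run "$1" --rm -i --restart=Never --image=busybox:1.36 \
    --command -- wget -q -T 5 -O /dev/null "http://$2" > /dev/null 2>&1
}

check_network_policy() {
  # np-test is a hypothetical scratch namespace that this function creates and deletes.
  kubectl create namespace np-test > /dev/null || return 1
  kubectl -n np-test run web --image=nginx:stable > /dev/null
  kubectl -n np-test wait --for=condition=Ready pod/web --timeout=120s > /dev/null
  ip=$(kubectl -n np-test get pod web -o jsonpath='{.status.podIP}')
  # The first probe must succeed, or a later failure proves nothing.
  if np_probe probe-before "$ip"; then
    kubectl -n np-test apply -f - > /dev/null <<'EOF'
apiVersion: networking.k8s.io/v1
kind: NetworkPolicy
metadata:
  name: deny-all-ingress
spec:
  podSelector: {}
  policyTypes: [Ingress]
EOF
    # Assumption: 10 seconds is enough for the plugin to apply the policy.
    sleep 10
    if np_probe probe-after "$ip"; then echo "not enforced"; else echo "enforced"; fi
  else
    echo "inconclusive: the probe failed before the policy"
  fi
  kubectl delete namespace np-test > /dev/null
}
```

After you `source` the functions, run `check_network_policy`. The second probe can also fail for unrelated reasons, so confirm an `enforced` result against your network plugin’s documentation.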

The tunnel stack needs at least one [route to a server](https://platform.claude.com/docs/en/agents-and-tools/mcp-tunnels/claude-enterprise/overview#how-it-works). Each route follows these rules:

* **Name:** Use lowercase letters, digits, and hyphens.
* **Internal URL:** Use the form `scheme://host:port` with no path. An `https://` URL also needs `include_system_cas` or a mounted `ca_file` from the [proxy settings](https://platform.claude.com/docs/en/agents-and-tools/mcp-tunnels/claude-enterprise/configuration#proxy-settings).
* **Server:** Route only to MCP servers that [require OAuth](https://platform.claude.com/docs/en/agents-and-tools/mcp-tunnels/claude-enterprise/security#require-authentication) and, if sign-in needs it, to their authorization server. That server needs a route for [OAuth sign-in through a tunnel](https://platform.claude.com/docs/en/agents-and-tools/mcp-tunnels/claude-enterprise/oauth) if it’s inside your network or its source-IP allowlist blocks Anthropic.
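
The name and URL rules can be sketched as a quick local check. The `check_route` name is hypothetical, and the sketch assumes that the scheme is `http` or `https` and that the host is a name or an IPv4 address. The chart might apply stricter rules.

```bash
# Hypothetical helper: checks route name $1 and internal URL $2.
check_route() {
  printf '%s\n' "$1" | LC_ALL=C grep -Eqx '[a-z0-9-]+' ||
    { echo "bad name: $1"; return 1; }
  # Assumption: scheme is http or https. A port is required and a path is rejected.
  printf '%s\n' "$2" | LC_ALL=C grep -Eqx 'https?://[^/:]+:[0-9]+' ||
    { echo "bad URL: $2"; return 1; }
  case $2 in
    https://*) echo "ok: $1 (also needs include_system_cas or ca_file)" ;;
    *) echo "ok: $1" ;;
  esac
}
```

For example, `check_route docs http://docs-mcp.example.corp:8080` passes, and the same URL with `/mcp` at the end fails.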

To write `values.yaml`, follow these steps:

<Steps>
  <Step title="Choose a directory">
    If you keep an existing install, work in a new directory so that you don’t overwrite that install’s files.
  </Step>

  <Step title="Create the file">
    Create `values.yaml` with your tunnel ID, tunnel domain, and routes. It holds no token.

    For another install of an existing tunnel, use the same ID, domain, and routes. Add a `gateway.replicaCount` (2 by default) that keeps the total across all installs at three tunnel clients or fewer.

    ```yaml values.yaml
    tunnel:
      id: tnl_01...
      domain: abc123.tunnel.anthropic.com
      connectTokenSecret: tunnel-connect
    certificates:
      setupTokenSecret: tunnel-setup
    gateway:
      config:
        routes:
          docs: http://docs-mcp.example.corp:8080
          search: http://10.0.12.7:9000
    ```
  </Step>

  <Step title="Limit the addresses that the proxy can reach">
    Beside `routes`, add an `upstream` key with an `allowed_ips` list under it, which replaces the [default private ranges](https://platform.claude.com/docs/en/agents-and-tools/mcp-tunnels/claude-enterprise/configuration#proxy-settings). To protect against server-side request forgery, list the narrowest IPv4 ranges that cover the servers that you route to.
  </Step>

  <Step title="Check the ID and the domain">
    Ask an Owner to compare the tunnel ID and domain in `values.yaml` (Helm) or `.env` (Docker Compose) with the tunnel’s page, because the setup component can’t detect a wrong domain.
  </Step>

  <Step title="Add other chart values">
    Add any [Helm chart values](https://platform.claude.com/docs/en/agents-and-tools/mcp-tunnels/claude-enterprise/configuration#helm-chart-values) that you need for tainted nodes, restricted egress, or a private registry.
  </Step>
</Steps>
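
With the address limit in place, the `gateway` block might look like this sketch. It assumes that `allowed_ips` takes CIDR notation, and the range for `docs-mcp.example.corp` is hypothetical. Check the exact format in the proxy settings.

```yaml values.yaml
gateway:
  config:
    routes:
      docs: http://docs-mcp.example.corp:8080
      search: http://10.0.12.7:9000
    upstream:
      allowed_ips:          # Assumption: entries use CIDR notation
        - 10.0.12.7/32      # The search server only
        - 10.0.14.0/28      # Hypothetical range that covers docs-mcp.example.corp
```

Because the list replaces the default ranges, it must cover every address that a route’s hostname resolves to.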

### Add forward proxy values

Skip this section unless your network has a forward proxy.

<Steps>
  <Step title="Prepare the forward proxy’s address">
    Give the setup component and the tunnel client the forward proxy’s address in the `HTTPS_PROXY` environment variable:

    * Start the address with `http://`.
    * Don’t set `HTTP_PROXY`. You don’t need `NO_PROXY`, because only connections to Anthropic use the forward proxy.
    * If the forward proxy requires credentials, prefer a rule that lets the stack through without them.
  </Step>

  <Step title="Merge the values">
    Merge the following values into `values.yaml`, and reuse existing keys, such as `tunnel`. Keep credentials out of the address, because the pod spec and the Helm history store it.

    Leave out `networkPolicy` unless you use the [chart’s egress policy](https://platform.claude.com/docs/en/agents-and-tools/mcp-tunnels/claude-enterprise/configuration#egress-policy). If you do, list your own MCP servers, including those in the release’s namespace, because the first `mcpServers` entry ends the default rule that allows pods there.

    With that policy, also give `anthropic` the forward proxy’s IP ranges and port, as in the sample.

    ```yaml values.yaml
    setup:
      extraEnv:
        - {name: HTTPS_PROXY, value: "http://proxy.example.corp:3128"}
    tunnel:
      client:
        extraEnv:
          - {name: HTTPS_PROXY, value: "http://proxy.example.corp:3128"}
    networkPolicy:
      egress:
        enabled: true
        anthropic: {port: 3128, cidrs: [10.20.0.15/32]}
        mcpServers:
          - {labels: {app: docs-mcp}, namespace: docs, port: 8080}
          - {cidr: 10.0.12.7/32, port: 9000}
    ```
  </Step>

  <Step title="Use any images that you built">
    Point the deployment at each image that you built for the forward proxy, if any.

    In `values.yaml`, reuse the existing `gateway` and `tunnel` keys. Set `repository` and `digest` under each image’s key: `gateway.image` for `tunnel-gateway` and `tunnel.client.image` for `tunnel-client`.

    List a pull Secret under `imagePullSecrets`, and create it before you deploy. When you render the chart, check that the images have your digests.
  </Step>
</Steps>
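
If you built both images, the image values might look like this sketch. The registry paths and the digest placeholders are hypothetical.

```yaml values.yaml
gateway:
  image:
    repository: registry.example.corp/tunnel-gateway   # Hypothetical registry path
    digest: <your-gateway-digest>
tunnel:
  client:
    image:
      repository: registry.example.corp/tunnel-client  # Hypothetical registry path
      digest: <your-client-digest>
```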

### Store the connect token

These steps name the install `mcp-tunnel`. Leave any existing install as it is, because reusing its name can replace the running stack. Choose another [install name](https://platform.claude.com/docs/en/agents-and-tools/mcp-tunnels/claude-enterprise/configuration#use-another-name) that contains `mcp-tunnel` in these cases:

* A tunnel stack already runs in the `mcp-tunnel` namespace.
* With Argo CD, an Application or an earlier install’s namespace already has that name, unless you [reuse your files after a compromise](https://platform.claude.com/docs/en/agents-and-tools/mcp-tunnels/claude-enterprise/respond-to-a-compromise#if-you-reuse-your-files).
* You want a different release name.

For this install only, use that name in each step and command, including as the namespace and on linked pages.

Create a dedicated namespace and the connect token’s Secret, and paste the token at the prompt.

```bash
kubectl create namespace mcp-tunnel
(
  printf 'Connect token: '; read -rs TOKEN; echo
  [ -n "$TOKEN" ] && printf %s "$TOKEN" |
    kubectl -n mcp-tunnel create secret generic tunnel-connect \
      --from-file=connect-token=/dev/stdin
)
```

`kubectl` prints `secret/tunnel-connect created`.

If you reuse the namespace of a removed install, `kubectl` reports an `AlreadyExists` error for the namespace. That error is harmless only if `kubectl -n mcp-tunnel get secrets` shows no Secret that the removed install left behind, because setup keeps a CA that it finds there. If the list shows such a Secret, use another [install name](https://platform.claude.com/docs/en/agents-and-tools/mcp-tunnels/claude-enterprise/configuration#use-another-name) and repeat this step. If this step created `tunnel-connect` in the old namespace, delete that Secret.
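
To tell older Secrets from the one that you just created, you could list them by creation time, as in this sketch. The `list_secrets_by_age` name is hypothetical.

```bash
# Hypothetical helper: lists the Secrets in namespace $1, oldest first.
list_secrets_by_age() {
  kubectl -n "$1" get secrets \
    --sort-by=.metadata.creationTimestamp \
    -o 'custom-columns=NAME:.metadata.name,CREATED:.metadata.creationTimestamp'
}
```

After you `source` the function, run `list_secrets_by_age mcp-tunnel` and look for entries that predate this step.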

### Set up the certificates

If you use your own certificates and the tunnel already has a setup token, first [revoke the setup token](https://platform.claude.com/docs/en/agents-and-tools/mcp-tunnels/claude-enterprise/setup#revoke-the-setup-token) and check the tunnel’s CAs. Then, return here, and skip that section when you reach it later.

<Tabs>
  <Tab title="Setup token">
    The install first runs the setup component, which stores its CA and the server certificate in the `mcp-tunnel` Secret. Anyone who can read the namespace’s Secrets can read the CA key.

    Create the setup token’s Secret, and paste the token at the prompt.

    ```bash
    kubectl -n mcp-tunnel delete secret tunnel-setup --ignore-not-found
    (
      printf 'Setup token: '; read -rs TOKEN; echo
      [ -n "$TOKEN" ] && printf %s "$TOKEN" |
        kubectl -n mcp-tunnel create secret generic tunnel-setup \
          --from-file=setup-token=/dev/stdin
    )
    ```

    `kubectl` prints `secret/tunnel-setup created`.
  </Tab>

  <Tab title="Your own CA">
    Reuse a CA that you already created for this option if it’s active on the tunnel and setup hasn’t refused it, as when several clusters share it. In that case, use its files (`ca.crt` and `ca.key`) and skip the first two steps.

    <Steps>
      <Step title="Create the CA">
        <Warning>
          Keep your company CA out of the deployment. Anyone who can read the namespace’s Secrets (Kubernetes) or `data/` (Docker Compose) can read the CA key.
        </Warning>

        In a new, empty directory, create a CA for this tunnel only.

        ```bash
        (umask 077; openssl req -x509 -newkey ec -pkeyopt ec_paramgen_curve:secp384r1 \
          -pkeyopt ec_param_enc:named_curve -nodes -sha384 -days 1825 -keyout ca.key -out ca.crt \
          -config <(printf '%s\n' '[req]' prompt=no distinguished_name=dn x509_extensions=ca \
            '[dn]' 'CN=MCP Tunnel CA' '[ca]' basicConstraints=critical,CA:TRUE,pathlen:0 \
            keyUsage=critical,keyCertSign,cRLSign subjectKeyIdentifier=hash))
        ```
      </Step>

      <Step title="Add the CA to the tunnel">
        With an Owner, [add the CA to the tunnel](https://platform.claude.com/docs/en/agents-and-tools/mcp-tunnels/claude-enterprise/manage-your-certificates#add-a-ca-to-the-tunnel).
      </Step>

      <Step title="Give the CA to the setup component">
        In `values.yaml`, replace the `certificates` block with this one.

        ```yaml values.yaml
        certificates:
          caSecret: tunnel-ca
        ```

        From the directory that holds the `ca.crt` and `ca.key` to deploy, create the CA’s Secret.

        ```bash
        kubectl -n mcp-tunnel create secret generic tunnel-ca \
          --from-file=ca.crt --from-file=ca.key
        ```
      </Step>

      <Step title="Secure the CA key">
        Move the CA’s `ca.key` from the directory where you created it to your secrets manager. If you reused a CA, delete your working copy of `ca.key`.
      </Step>
    </Steps>

    The CA lasts 5 years. [Replace your own CA](https://platform.claude.com/docs/en/agents-and-tools/mcp-tunnels/claude-enterprise/replace-the-ca#replace-your-own-ca) more than 90 days before it expires.
  </Tab>

  <Tab title="Your own server certificate">
    The deployment runs no setup component and no renewal job, so [renew your server certificate](https://platform.claude.com/docs/en/agents-and-tools/mcp-tunnels/claude-enterprise/manage-your-certificates#renew-your-server-certificate) before it expires.

    <Warning>
      Dedicate the CA to the tunnel. Anyone who holds a connect token can impersonate your proxy if they can get a certificate for your tunnel domain from your CA.
    </Warning>

    If you already created a CA for this option and it’s active on the tunnel, use its `ca.crt` and skip steps 1 and 3, because a new CA takes one of the tunnel’s two places for CAs.

    Create and check the certificates before you deploy:

    <Steps>
      <Step title="Create the CA">
        In your certificate system, create a self-signed root CA that meets all the [CA certificate requirements](https://platform.claude.com/docs/en/agents-and-tools/mcp-tunnels/claude-enterprise/certificate-requirements#ca-certificate-requirements). Save its certificate as `ca.crt`.
      </Step>

      <Step title="Issue the server certificate">
        Directly from that CA, issue `tls.crt` and `tls.key` that meet all the [server certificate requirements](https://platform.claude.com/docs/en/agents-and-tools/mcp-tunnels/claude-enterprise/certificate-requirements#server-certificate-requirements). With the domain from the tunnel’s page, name one of these:

        * The wildcard `*.<your-tunnel-domain>`
        * Each route’s hostname, such as `docs.abc123.tunnel.anthropic.com`
      </Step>

      <Step title="Add the CA to the tunnel">
        With an Owner, [add the CA to the tunnel](https://platform.claude.com/docs/en/agents-and-tools/mcp-tunnels/claude-enterprise/manage-your-certificates#add-a-ca-to-the-tunnel).
      </Step>

      <Step title="Check the server certificate">
        [Check the server certificate](https://platform.claude.com/docs/en/agents-and-tools/mcp-tunnels/claude-enterprise/manage-your-certificates#check-a-server-certificate), and continue only if it passes.
      </Step>

      <Step title="Give the certificate to the proxy">
        In `values.yaml`, replace the `certificates` block with this one.

        ```yaml values.yaml
        certificates:
          serverCertSecret: tunnel-tls
        ```

        From the directory that holds the certificate and its key, create that Secret.

        ```bash
        kubectl -n mcp-tunnel create secret generic tunnel-tls \
          --from-file=tls.crt --from-file=tls.key
        ```
      </Step>
    </Steps>
  </Tab>
</Tabs>
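
With your own certificates, a few local OpenSSL 3 checks can catch common mistakes early. This sketch assumes that the files are in the current directory, and both function names are hypothetical. It doesn’t cover all the certificate requirements, so it doesn’t replace the linked server certificate check.

```bash
# Hypothetical helper: checks that tls.crt chains to ca.crt, covers host $1, and matches tls.key.
check_server_cert() {
  # Ignore the system trust locations so that only ca.crt counts.
  openssl verify -CAfile ca.crt -no-CApath -no-CAstore \
    -verify_hostname "$1" tls.crt > /dev/null 2>&1 ||
    { echo "chain or hostname check failed: $1"; return 1; }
  [ "$(openssl x509 -in tls.crt -noout -pubkey)" = "$(openssl pkey -in tls.key -pubout)" ] ||
    { echo "tls.key does not match tls.crt"; return 1; }
  echo "ok: $1"
}

# Hypothetical helper: reports whether ca.crt is still valid 90 days from now.
check_ca_expiry() {
  if openssl x509 -in ca.crt -noout -checkend $((90 * 86400)) > /dev/null; then
    echo "more than 90 days left"
  else
    echo "90 days or fewer left"
  fi
}
```

After you `source` the functions, run `check_server_cert` once for each route’s hostname, such as `docs.abc123.tunnel.anthropic.com`. `check_ca_expiry` needs only `ca.crt`.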

## Deploy the chart

These steps give you a reference deployment, and you are responsible for adapting it to your organization’s security requirements.

### Review the rendered manifests

From the directory that holds `values.yaml`, render the chart to `rendered.yaml` with the chart version and digest that you verified.

```bash
helm template mcp-tunnel \
  oci://us-docker.pkg.dev/anthropic-public-registry/charts/tunnel:<chart-version>@<chart-digest> \
  -n mcp-tunnel \
  -f values.yaml > rendered.yaml
```

Review `rendered.yaml`, and check that each `image` has a digest that you verified. If you built an image for a forward proxy on top of a verified image, expect your own digest for it instead.
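
The image review can be sketched as a comparison against the digests that you expect. The `check_images` name is hypothetical, and the sketch assumes that each image reference is on a single `image:` line.

```bash
# Hypothetical helper: $1 is the rendered file, and the other arguments are the expected digests.
check_images() {
  file=$1
  shift
  grep -E '^[[:space:]-]*image:' "$file" |
    sed -E 's/.*image:[[:space:]]*//' | tr -d "\"'" | sort -u |
    while read -r image; do
      # An image without @digest keeps its full reference here, so it never matches.
      digest=${image##*@}
      case " $* " in
        *" $digest "*) echo "expected: $image" ;;
        *) echo "UNEXPECTED: $image" ;;
      esac
    done
}
```

After you `source` the function, run `check_images rendered.yaml` followed by the gateway and client digests, and stop if any line starts with `UNEXPECTED`.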

### Install the chart

<Tabs>
  <Tab title="Helm">
    Keep `mcp-tunnel` in the release name. If a script supplies the digest, make the script stop on an empty value, because without a digest Helm installs whichever chart the registry serves.

    ```bash
    helm install mcp-tunnel \
      oci://us-docker.pkg.dev/anthropic-public-registry/charts/tunnel:<chart-version>@<chart-digest> \
      -n mcp-tunnel \
      -f values.yaml &&
      kubectl -n mcp-tunnel rollout status deployment/mcp-tunnel
    ```

    If the install fails, find the fix under [Helm install fails with a hook error](https://platform.claude.com/docs/en/agents-and-tools/mcp-tunnels/claude-enterprise/troubleshooting#helm-install-fails-with-a-hook-error).
  </Tab>

  <Tab title="Argo CD">
    <Steps>
      <Step title="Create the Application">
        <Warning>
          Reusing the Application of a running tunnel stack replaces that stack.
        </Warning>

        Give the Application the install’s name from [Store the connect token](https://platform.claude.com/docs/en/agents-and-tools/mcp-tunnels/claude-enterprise/setup#store-the-connect-token), and set its destination to the namespace with that name.

        Keep the setup token’s Secret out of the Application’s manifests, because the setup component runs before Argo CD applies them. With your own CA, keep `tunnel-ca` out too, so that a prune can’t remove it.
      </Step>

      <Step title="Pin the chart that you verified">
        **Argo CD 3.1 or later:** Use this `oci://` source, and keep the chart digest in `targetRevision`. With a version there, Argo CD deploys whichever chart the registry serves.

        ```yaml
        source:
          repoURL: oci://us-docker.pkg.dev/anthropic-public-registry/charts/tunnel
          path: .
          targetRevision: <chart-digest>
        ```

        **Before Argo CD 3.1:** Use a source with a `chart` field, which accepts only a version. Copy the verified chart to a registry that you control and that has immutable tags, and set the exact version.
      </Step>

      <Step title="Add your values and sync">
        Add your values under `helm.valuesObject` in the `source` block. If you reuse values that set `setup.skip: true`, set it to `false` for this sync. Then, sync.

        If the sync fails, find the fix under [An Argo CD sync fails at setup](https://platform.claude.com/docs/en/agents-and-tools/mcp-tunnels/claude-enterprise/troubleshooting#an-argo-cd-sync-fails-at-setup).
      </Step>

      <Step title="Finish the deployment">
        With your own CA, set `setup.skip: true` after the first sync, and sync again. Without that value, later [setup runs on Argo CD](https://platform.claude.com/docs/en/agents-and-tools/mcp-tunnels/claude-enterprise/configuration#argo-cd) can give running pods a certificate that the tunnel doesn’t trust. Continue when the pods are Ready.
      </Step>
    </Steps>
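
    Put together for Argo CD 3.1 or later, these steps might produce an Application like this sketch. The `argocd` namespace, the `default` project, and the in-cluster destination server are assumptions, and the values are the sample ones for the **Setup token** option.

    ```yaml
    apiVersion: argoproj.io/v1alpha1
    kind: Application
    metadata:
      name: mcp-tunnel        # The install's name
      namespace: argocd       # Assumption: where Argo CD runs
    spec:
      project: default        # Assumption: use your own project
      destination:
        server: https://kubernetes.default.svc  # Assumption: the cluster that runs Argo CD
        namespace: mcp-tunnel
      source:
        repoURL: oci://us-docker.pkg.dev/anthropic-public-registry/charts/tunnel
        path: .
        targetRevision: <chart-digest>
        helm:
          valuesObject:
            tunnel:
              id: tnl_01...
              domain: abc123.tunnel.anthropic.com
              connectTokenSecret: tunnel-connect
            certificates:
              setupTokenSecret: tunnel-setup
            gateway:
              config:
                routes:
                  docs: http://docs-mcp.example.corp:8080
    ```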
  </Tab>

  <Tab title="kubectl apply">
    Apply `rendered.yaml` with `kubectl apply -f rendered.yaml` or Kustomize. Then, run `kubectl -n mcp-tunnel rollout status deployment/mcp-tunnel`.
  </Tab>
</Tabs>
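
If you script the Helm install, a minimal sketch of the stop on an empty value could look like this. The `install_tunnel` function and the `CHART_VERSION` and `CHART_DIGEST` variables are hypothetical names.

```bash
# Hypothetical wrapper. The parentheses run it in a subshell, so a failed check
# ends the function without closing your shell.
install_tunnel() (
  # ${VAR:?message} stops here if the variable is unset or empty.
  : "${CHART_VERSION:?set CHART_VERSION to the verified chart version}"
  : "${CHART_DIGEST:?set CHART_DIGEST to the verified chart digest}"
  helm install mcp-tunnel \
    "oci://us-docker.pkg.dev/anthropic-public-registry/charts/tunnel:${CHART_VERSION}@${CHART_DIGEST}" \
    -n mcp-tunnel \
    -f values.yaml &&
    kubectl -n mcp-tunnel rollout status deployment/mcp-tunnel
)
```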

If the pods don’t become Ready, find the fix under [A rollout doesn’t finish](https://platform.claude.com/docs/en/agents-and-tools/mcp-tunnels/claude-enterprise/troubleshooting#a-rollout-does-not-finish).

Record the chart version and digest beside `values.yaml`, because each later change needs them. Don’t delete these Secrets:

* `tunnel-connect`
* `tunnel-ca` or `tunnel-tls`, while `values.yaml` names it
* With a setup token or your own CA, `mcp-tunnel`, which holds the CA key that [renews the server certificate](https://platform.claude.com/docs/en/agents-and-tools/mcp-tunnels/claude-enterprise/maintain#renew-the-server-certificate)

### Revoke the setup token

With the **Setup token** option, revoke the token as soon as setup passes.

A running install doesn’t need the token. If you stored one for this install, first delete its Secret. Deleting the Secret doesn’t revoke the token. Leave the install’s `certificates.setupTokenSecret` value in place, because later upgrades and syncs work without the Secret.

```bash
kubectl -n mcp-tunnel delete secret tunnel-setup
```

If no setup token was created for the tunnel, skip the following steps.

<Warning>
  Until the setup token is revoked or expires, its holder can add or revoke a CA on the tunnel.
</Warning>

To revoke a setup token and check the tunnel’s CAs, do these steps once for each token:

<Steps>
  <Step title="Revoke the token">
    If the token isn’t revoked yet, ask an Owner to revoke it under **Setup tokens** on the tunnel’s page.
  </Step>

  <Step title="Print the CA fingerprints">
    [Print the CA fingerprint](https://platform.claude.com/docs/en/agents-and-tools/mcp-tunnels/claude-enterprise/check-a-tunnel#print-the-ca-fingerprint) of each install of the tunnel, including stopped ones and any that share a cluster or host. Use each install’s own name and cluster context on Helm or its own deployment directory on Docker Compose. An added host uses its first host’s CA.
  </Step>

  <Step title="Compare the fingerprints with the tunnel’s page">
    Ask the Owner to compare the fingerprints with **Certificates** on the tunnel’s page, because revoking the token doesn’t remove a CA that it added. Don’t expect a forward proxy’s CA among them.
  </Step>
</Steps>
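
With many installs, the comparison can be sketched as a set difference. This assumes two hypothetical text files with one fingerprint on each line, both from the same hash algorithm: `installs.txt` from your installs and `page.txt` from the tunnel’s page. The function name is also hypothetical.

```bash
# Hypothetical helper: prints each fingerprint in file $2 that is missing from file $1.
unexplained_cas() {
  awk '
    # Drop any "label=" prefix, colons, and spaces, and ignore case.
    function norm(s) { sub(/.*=/, "", s); gsub(/[: ]/, "", s); return tolower(s) }
    FILENAME == ARGV[1] { known[norm($0)] = 1; next }
    { f = norm($0); if (f != "" && !(f in known)) print }
  ' "$1" "$2"
}
```

After you `source` the function, run `unexplained_cas installs.txt page.txt`. Each line that it prints is a CA to account for.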

If nobody can account for a listed CA, work with an Owner to follow [Revoke an unused certificate](https://platform.claude.com/docs/en/agents-and-tools/mcp-tunnels/claude-enterprise/repairs#revoke-an-unused-certificate), which first rules out an old CA that an install still serves. If the CA is still unexplained after that check, also [respond to a compromised MCP tunnel](https://platform.claude.com/docs/en/agents-and-tools/mcp-tunnels/claude-enterprise/respond-to-a-compromise), even if the Owner revoked it.

### Check the connection

Search the tunnel client’s log for `relay authenticated`, which shows that Anthropic accepted the [connect token](https://platform.claude.com/docs/en/agents-and-tools/mcp-tunnels/claude-enterprise/limits#tunnel-credentials).

```bash
kubectl -n mcp-tunnel get pods -l app.kubernetes.io/component=gateway
kubectl -n mcp-tunnel logs -l app.kubernetes.io/component=gateway -c tunnel-client --prefix --tail=-1 |
  grep -E "relay authenticated|at capacity"
```

When the connection works, each pod shows `2/2` under `READY`, the `relay authenticated` lines list your route names, and no `at capacity` line appears.
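
To confirm that every pod authenticated, and not one pod several times, you could summarize the log by pod. This sketch has a hypothetical name and assumes that `--prefix` puts the pod and container in the first field of each line.

```bash
# Hypothetical helper: reads prefixed tunnel client logs on standard input.
summarize_clients() {
  awk '
    # Assumption: the first field is the --prefix label, which is unique for each pod.
    /relay authenticated/ { ok[$1] = 1 }
    /at capacity/ { full++ }
    END {
      n = 0
      for (p in ok) n++
      printf "%d pods authenticated, %d at capacity lines\n", n, full
    }
  '
}
```

After you `source` the function, pipe the same `kubectl logs` command into `summarize_clients`, and compare the pod count with the output of `kubectl get pods`.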

If your output differs, find your case in [Check an MCP tunnel](https://platform.claude.com/docs/en/agents-and-tools/mcp-tunnels/claude-enterprise/check-a-tunnel#check-the-connection). Only the tool call in [Verify the tunnel](https://platform.claude.com/docs/en/agents-and-tools/mcp-tunnels/claude-enterprise/setup#verify) proves that the domain and the certificate are correct.

## Add your servers as connectors

For another install of an existing tunnel, skip each server that already has a connector.

Each MCP server needs one custom connector. Its URL joins the route name, the tunnel domain from the tunnel’s page, and the server’s path, as in `https://docs.abc123.tunnel.anthropic.com/mcp`.
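
As a small sketch with a hypothetical function name, the three parts join like this:

```bash
# Hypothetical helper: joins route name $1, tunnel domain $2, and server path $3.
connector_url() {
  # ${3#/} drops a leading slash from the path so that the URL has only one.
  printf 'https://%s.%s/%s\n' "$1" "$2" "${3#/}"
}

connector_url docs abc123.tunnel.anthropic.com /mcp
```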

If the OAuth authorization server is inside your network or its source-IP allowlist blocks Anthropic, first find its case:

* **No route on the tunnel:** [Set up OAuth sign-in](https://platform.claude.com/docs/en/agents-and-tools/mcp-tunnels/claude-enterprise/oauth) in place of the following steps.
* **A route and no [split metadata](https://platform.claude.com/docs/en/agents-and-tools/mcp-tunnels/claude-enterprise/oauth#publish-split-metadata):** [Set the Tunnel OAuth configuration](https://platform.claude.com/docs/en/agents-and-tools/mcp-tunnels/claude-enterprise/oauth#set-the-tunnel-oauth-configuration) in place of the following steps.
* **A route and split metadata:** Check that `authorization_servers` in this MCP server’s `/.well-known/oauth-protected-resource` lists that route’s hostname, or sign-in can fail. If it does, continue. If it doesn’t, edit that document as step 4 of [Publish split metadata](https://platform.claude.com/docs/en/agents-and-tools/mcp-tunnels/claude-enterprise/oauth#publish-split-metadata) shows.
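
For the split metadata case, the `authorization_servers` check might look like this sketch. It assumes that `jq` is installed and that each entry is a URL with no port. The function name and the `auth` route in the usage line are hypothetical.

```bash
# Hypothetical helper: reads the metadata JSON on standard input and
# succeeds if an authorization_servers URL has hostname $1.
lists_auth_host() {
  # Splitting https://host/path on "/" puts the host at index 2.
  jq -e --arg host "$1" \
    'any(.authorization_servers[]?; split("/")[2] == $host)' > /dev/null
}
```

From a machine that can reach the MCP server, run, for example, `curl -fsS http://docs-mcp.example.corp:8080/.well-known/oauth-protected-resource | lists_auth_host auth.abc123.tunnel.anthropic.com && echo listed`.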

Give an Owner the connector URL, the [authentication settings](https://claude.com/docs/connectors/custom/add-unlisted#choose-authentication-settings) to choose, and any OAuth client ID. To add the connector, the Owner then follows these steps:

<Steps>
  <Step title="Start a custom connector">
    In claude.ai, go to **Organization settings > Connectors** and click **Add** or **Add connector**. Select the custom connector option. If the dialog asks for a type, select **Web**.
  </Step>

  <Step title="Enter the URL, name, and authentication settings">
    Enter the connector URL, check or enter the name, and then choose the authentication settings.
  </Step>

  <Step title="Add the connector">
    Leave **Tunnel OAuth configuration** off and click **Add**.
  </Step>
</Steps>

## Verify

For another install of an existing tunnel, repeat the test until the `mcp-proxy` log of this install shows `request completed` with status `200` or `202`.

Test the tunnel with a member of your organization. The member finds the connector in their connector settings in claude.ai and clicks **Connect** to sign in, as [Add a connector by URL](https://claude.com/docs/connectors/custom/add-unlisted#add-a-connector-by-url) describes. Then, the member asks Claude to use one of the connector’s tools.

Within 2 minutes of the call, run the following command.

```bash
kubectl -n mcp-tunnel logs -l app.kubernetes.io/component=gateway \
  -c mcp-proxy --prefix --tail=-1 --since=2m | grep "request completed"
```

Find the line with the connector’s hostname in `request_host`. Your MCP server’s response is in `status`:

* **`200` or `202` at the time of the request:** The tunnel works.
* **`401` before sign-in:** This is normal.
* **No line or another status for the call:** [Find where the request failed](https://platform.claude.com/docs/en/agents-and-tools/mcp-tunnels/claude-enterprise/check-a-tunnel#find-where-a-request-failed).

With several clusters or hosts, read the log on each, and repeat the call until each one shows a new line, unless your procedure names the install to test.
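
For several Kubernetes clusters, one way to read each log is to loop over your `kubectl` contexts. This sketch assumes that every install uses the `mcp-tunnel` namespace, and the function and context names are hypothetical.

```bash
# Hypothetical helper: $1 is the connector's hostname, and the other arguments are kubectl contexts.
check_installs() {
  connector_host=$1
  shift
  for ctx in "$@"; do
    echo "== $ctx"
    # Assumption: each install uses the mcp-tunnel namespace.
    kubectl --context "$ctx" -n mcp-tunnel logs -l app.kubernetes.io/component=gateway \
      -c mcp-proxy --prefix --tail=-1 --since=2m |
      grep "request completed" | grep -F "$connector_host" || echo "no line yet"
  done
}
```

After you `source` the function, run, for example, `check_installs docs.abc123.tunnel.anthropic.com cluster-a cluster-b` within 2 minutes of each call.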

## Clean up

[Remove the tunnel](https://platform.claude.com/docs/en/agents-and-tools/mcp-tunnels/claude-enterprise/remove-a-tunnel) only when you no longer need it.

## More on MCP tunnels

<CardGroup cols={2}>
  <Card title="How MCP tunnels work" icon="link" href="https://platform.claude.com/docs/en/agents-and-tools/mcp-tunnels/claude-enterprise/overview">
    Get access and follow a request’s path.
  </Card>

  <Card title="Set up with Docker Compose" icon="rocket" href="https://platform.claude.com/docs/en/agents-and-tools/mcp-tunnels/claude-enterprise/setup-docker-compose">
    Deploy on a Linux host and test a tool call.
  </Card>

  <Card title="Migration" icon="code" href="https://platform.claude.com/docs/en/agents-and-tools/mcp-tunnels/claude-enterprise/migration">
    Upgrade a release or leave research preview.
  </Card>

  <Card title="Troubleshooting" icon="tool" href="https://platform.claude.com/docs/en/agents-and-tools/mcp-tunnels/claude-enterprise/troubleshooting">
    Match a symptom or an error to its fix.
  </Card>
</CardGroup>

## Reference

<CardGroup cols={2}>
  <Card title="Configuration" icon="settings" href="https://platform.claude.com/docs/en/agents-and-tools/mcp-tunnels/claude-enterprise/configuration">
    Proxy settings and chart values.
  </Card>

  <Card title="Network requirements" icon="link" href="https://platform.claude.com/docs/en/agents-and-tools/mcp-tunnels/claude-enterprise/network-requirements">
    Hostnames, ports, and forward proxy settings.
  </Card>

  <Card title="Limits and credentials" icon="list" href="https://platform.claude.com/docs/en/agents-and-tools/mcp-tunnels/claude-enterprise/limits">
    Credential lifetimes and maximums.
  </Card>

  <Card title="Security model" icon="shield" href="https://platform.claude.com/docs/en/agents-and-tools/mcp-tunnels/claude-enterprise/security">
    What a tunnel protects and what remains.
  </Card>

  <Card title="Setup repairs" icon="tool" href="https://platform.claude.com/docs/en/agents-and-tools/mcp-tunnels/claude-enterprise/repairs">
    Run setup again or revoke an unused CA.
  </Card>

  <Card title="Releases" icon="list" href="https://platform.claude.com/docs/en/agents-and-tools/mcp-tunnels/claude-enterprise/releases">
    Versions and digests.
  </Card>

  <Card title="Wrong domain or ID" icon="tool" href="https://platform.claude.com/docs/en/agents-and-tools/mcp-tunnels/claude-enterprise/correct-a-domain-or-id">
    Correct the value that setup stored.
  </Card>

  <Card title="Certificate requirements" icon="lock" href="https://platform.claude.com/docs/en/agents-and-tools/mcp-tunnels/claude-enterprise/certificate-requirements">
    Rules for your CA and server certificate.
  </Card>
</CardGroup>