---
title: Your own certificates for MCP tunnels in Claude Enterprise
url: https://platform.claude.com/docs/en/agents-and-tools/mcp-tunnels/claude-enterprise/certificates
description: Use your own certificate authority or server certificate with an MCP tunnel.
---

With your own certificates, you create the certificate authority (CA) and, optionally, the server certificate for the proxy in the [tunnel stack](https://platform.claude.com/docs/en/agents-and-tools/mcp-tunnels/claude-enterprise/overview#how-it-works). An Owner (someone with the Owner or Primary Owner role) adds the CA in claude.ai, so the stack needs a connect token but no setup token and no access to `api.anthropic.com`.

## When to use your own certificates

Use your own certificates when you:

* Can’t give a deployment a setup token or access to `api.anthropic.com`
* Must keep the CA key out of the deployment, which requires your own server certificate
* Deploy with `kubectl apply` or Kustomize, which also requires your own server certificate
* Want several clusters to share one CA, which a setup token doesn’t allow

Use a [setup token](https://platform.claude.com/docs/en/agents-and-tools/mcp-tunnels/claude-enterprise/limits#tunnel-credentials) when none of these applies.
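
These conditions can be read as a short decision rule. The following is a minimal sketch of that rule. The `Needs` class, its field names, and `choose_option` are hypothetical and aren’t part of any product API. The sketch assumes you want the option that leaves the most work to the stack’s setup component.

```python
from dataclasses import dataclass


# Hypothetical names: each field mirrors one condition from the list.
@dataclass(frozen=True)
class Needs:
    no_setup_token_or_api_access: bool = False
    ca_key_outside_deployment: bool = False
    kubectl_apply_or_kustomize: bool = False
    shared_ca_across_clusters: bool = False


def choose_option(needs: Needs) -> str:
    """Return the certificate option that meets every stated need."""
    # These two conditions require your own server certificate, so check them first.
    if needs.ca_key_outside_deployment or needs.kubectl_apply_or_kustomize:
        return "Your own server certificate"
    # These rule out a setup token. Assumption: prefer your own CA here because
    # the setup component still issues and renews the server certificate.
    if needs.no_setup_token_or_api_access or needs.shared_ca_across_clusters:
        return "Your own CA"
    return "Setup token"


print(choose_option(Needs(shared_ca_across_clusters=True)))  # Your own CA
```

The order of the checks matters. If you share one CA across clusters and also deploy with Kustomize, the stricter requirement wins and you need your own server certificate.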

## How your own certificates work

The three options differ in which tasks you leave to the stack’s setup component.

| Option | Who creates and adds the CA | Where the CA key is | Who issues and renews the server certificate |
| ----- | ----- | ----- | ----- |
| Setup token | The setup component | In the deployment | The setup component |
| Your own CA | You create it, then an Owner adds it | In the deployment | The setup component |
| Your own server certificate | You create it, then an Owner adds it | In your own certificate system | You |
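
The CA key can stay out of the deployment under the last option because it’s needed only to sign the server certificate, not to serve it. The following minimal sketch shows that signing step with the third-party Python `cryptography` package. Replace the placeholder with your tunnel domain, and check the result against the [certificate requirements](https://platform.claude.com/docs/en/agents-and-tools/mcp-tunnels/claude-enterprise/certificate-requirements) before you issue real certificates.

```python
from datetime import datetime, timedelta, timezone

from cryptography import x509
from cryptography.hazmat.primitives import hashes, serialization
from cryptography.hazmat.primitives.asymmetric import rsa
from cryptography.x509.oid import ExtendedKeyUsageOID, NameOID

TUNNEL_DOMAIN = "YOUR_TUNNEL_DOMAIN"  # Placeholder for your tunnel domain.
now = datetime.now(timezone.utc)


def start_cert(subject, issuer, public_key, days):
    """Hypothetical helper: fill in the fields both certificates share."""
    return (
        x509.CertificateBuilder()
        .subject_name(subject)
        .issuer_name(issuer)
        .public_key(public_key)
        .serial_number(x509.random_serial_number())
        .not_valid_before(now)
        .not_valid_after(now + timedelta(days=days))
    )


# Self-signed CA: RSA 2048 key, 3650-day lifetime.
ca_key = rsa.generate_private_key(public_exponent=65537, key_size=2048)
ca_name = x509.Name([x509.NameAttribute(NameOID.COMMON_NAME, "mcp-tunnel-ca")])
ca_cert = (
    start_cert(ca_name, ca_name, ca_key.public_key(), days=3650)
    .add_extension(x509.BasicConstraints(ca=True, path_length=None), critical=True)
    .add_extension(
        x509.KeyUsage(
            digital_signature=False,
            content_commitment=False,
            key_encipherment=False,
            data_encipherment=False,
            key_agreement=False,
            key_cert_sign=True,
            crl_sign=True,
            encipher_only=False,
            decipher_only=False,
        ),
        critical=True,
    )
    .add_extension(
        x509.SubjectKeyIdentifier.from_public_key(ca_key.public_key()), critical=False
    )
    .sign(ca_key, hashes.SHA256())
)

# Server certificate signed by the CA key: RSA 2048 key, 90-day lifetime.
server_key = rsa.generate_private_key(public_exponent=65537, key_size=2048)
server_name = x509.Name([x509.NameAttribute(NameOID.COMMON_NAME, TUNNEL_DOMAIN)])
server_cert = (
    start_cert(server_name, ca_name, server_key.public_key(), days=90)
    .add_extension(x509.BasicConstraints(ca=False, path_length=None), critical=True)
    .add_extension(
        x509.SubjectAlternativeName(
            [x509.DNSName(TUNNEL_DOMAIN), x509.DNSName(f"*.{TUNNEL_DOMAIN}")]
        ),
        critical=False,
    )
    .add_extension(x509.ExtendedKeyUsage([ExtendedKeyUsageOID.SERVER_AUTH]), critical=False)
    .add_extension(
        x509.AuthorityKeyIdentifier.from_issuer_public_key(ca_key.public_key()),
        critical=False,
    )
    .sign(ca_key, hashes.SHA256())
)

# The CA certificate holds no private key. This is what an Owner adds in claude.ai.
ca_cert_pem = ca_cert.public_bytes(serialization.Encoding.PEM)

# The proxy needs the server certificate and its key. The CA key is never exported.
server_cert_pem = server_cert.public_bytes(serialization.Encoding.PEM)
server_key_pem = server_key.private_bytes(
    serialization.Encoding.PEM,
    serialization.PrivateFormat.PKCS8,
    serialization.NoEncryption(),
)
```

This sketch keeps `ca_key` only in memory. In practice, you store the CA key in your own certificate system so you can sign renewals with it.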

For a new install, follow one of these setup pages from the beginning.

<CardGroup cols={2}>
  <Card title="Set up with Helm" icon="rocket" href="https://platform.claude.com/docs/en/agents-and-tools/mcp-tunnels/claude-enterprise/setup">
    Use Helm, Argo CD, `kubectl apply`, or Kustomize.
  </Card>

  <Card title="Set up with Docker Compose" icon="rocket" href="https://platform.claude.com/docs/en/agents-and-tools/mcp-tunnels/claude-enterprise/setup-docker-compose">
    Deploy on a Linux host.
  </Card>
</CardGroup>

## Considerations

* **Server certificate:** If you issue it, you [check and renew the certificate](https://platform.claude.com/docs/en/agents-and-tools/mcp-tunnels/claude-enterprise/manage-your-certificates).
* **CA expiry:** Under any option, you must [replace the CA](https://platform.claude.com/docs/en/agents-and-tools/mcp-tunnels/claude-enterprise/replace-the-ca) before its replacement deadline. To find that deadline, see [Track expiry dates](https://platform.claude.com/docs/en/agents-and-tools/mcp-tunnels/claude-enterprise/maintain#track-expiry-dates).
* **Running installs:** To [change the certificate option](https://platform.claude.com/docs/en/agents-and-tools/mcp-tunnels/claude-enterprise/manage-your-certificates#change-the-certificate-option), you set up a second install that replaces the first.
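
Both the server certificate and the CA have an end date you can monitor. The following minimal sketch reports the days left on each certificate file you pass to it. It assumes the certificates are PEM files and that the `openssl` CLI is installed. The function names and the 30-day warning window are hypothetical, so set the window from the deadlines that apply to your install.

```python
import ssl
import subprocess
import sys
import time
from typing import Optional

WARN_DAYS = 30  # Hypothetical window, not a documented deadline.


def read_not_after(path: str) -> str:
    """Return the certificate's end date as printed by openssl."""
    result = subprocess.run(
        ["openssl", "x509", "-noout", "-enddate", "-in", path],
        check=True,
        capture_output=True,
        text=True,
    )
    # Drop the "notAfter=" prefix and keep the date.
    return result.stdout.strip().split("=", 1)[1]


def days_left(not_after: str, now: Optional[float] = None) -> int:
    """Return whole days until expiry. The result is negative after expiry."""
    now = time.time() if now is None else now
    return int((ssl.cert_time_to_seconds(not_after) - now) // 86400)


if __name__ == "__main__":
    for cert_path in sys.argv[1:]:
        remaining = days_left(read_not_after(cert_path))
        status = "act now" if remaining <= WARN_DAYS else "ok"
        print(f"{cert_path}: {remaining} days left ({status})")
```

For example, run it on a schedule with the CA certificate and the server certificate as arguments.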

## Availability

Your own certificates have the same [availability as MCP tunnels](https://platform.claude.com/docs/en/agents-and-tools/mcp-tunnels/claude-enterprise/overview#availability).

## Reference

<CardGroup cols={2}>
  <Card title="Certificate requirements" icon="lock" href="https://platform.claude.com/docs/en/agents-and-tools/mcp-tunnels/claude-enterprise/certificate-requirements">
    Rules for your CA and server certificate.
  </Card>

  <Card title="Limits and credentials" icon="list" href="https://platform.claude.com/docs/en/agents-and-tools/mcp-tunnels/claude-enterprise/limits">
    Credential lifetimes and maximums.
  </Card>
</CardGroup>
