---
title: Add an MCP server to a tunnel in Claude Enterprise
url: https://platform.claude.com/docs/en/agents-and-tools/mcp-tunnels/claude-enterprise/add-a-server
description: Add a route for another MCP server to a running tunnel, and add the server as a custom connector.
---

To serve another MCP server, you add a route to your [tunnel stack](https://platform.claude.com/docs/en/agents-and-tools/mcp-tunnels/claude-enterprise/overview#how-it-works), and an Owner (someone with the Owner or Primary Owner role) adds a connector in claude.ai. If the server already has a route but no connector, skip ahead and [add the connector](https://platform.claude.com/docs/en/agents-and-tools/mcp-tunnels/claude-enterprise/add-a-server#add-the-connector).

If you already have a research preview tunnel in claude.ai, first read [Upgrading from research preview](https://platform.claude.com/docs/en/agents-and-tools/mcp-tunnels/claude-enterprise/migration#upgrading-from-research-preview). You can recognize such a tunnel by its page, which shows a **Beta** badge or **Beta token**, or has no **Connect tokens** section.

## Add the route

The tunnel stack needs at least one [route to a server](https://platform.claude.com/docs/en/agents-and-tools/mcp-tunnels/claude-enterprise/overview#how-it-works). Each route follows these rules:

* **Name:** Use lowercase letters, digits, and hyphens.
* **Internal URL:** Use the form `scheme://host:port` with no path. An `https://` URL also needs `include_system_cas` or a mounted `ca_file` from the [proxy settings](https://platform.claude.com/docs/en/agents-and-tools/mcp-tunnels/claude-enterprise/configuration#proxy-settings).
* **Server:** Route only to MCP servers that [require OAuth](https://platform.claude.com/docs/en/agents-and-tools/mcp-tunnels/claude-enterprise/security#require-authentication) and, if sign-in needs it, to their authorization server. The authorization server needs a route for [OAuth sign-in through a tunnel](https://platform.claude.com/docs/en/agents-and-tools/mcp-tunnels/claude-enterprise/oauth) if it’s inside your network or its source-IP allowlist blocks Anthropic.
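
As a rough illustration of the name and URL rules, this sketch lists routes that follow them and, commented out, routes that break them. Only the `docs` route appears elsewhere on this page; every other name, host, and port is a hypothetical placeholder.

```yaml
routes:
  # Valid: lowercase name, scheme://host:port, no path.
  docs: http://docs-mcp.example.corp:8080
  # Valid (hypothetical): digits and hyphens are allowed in the name.
  # The https:// scheme also needs include_system_cas or a mounted ca_file.
  tickets-v2: https://tickets-mcp.example.corp:8443

  # Invalid (hypothetical): uppercase letters and an underscore in the name.
  # Docs_MCP: http://docs-mcp.example.corp:8080
  # Invalid (hypothetical): the URL includes a path.
  # wiki: http://wiki-mcp.example.corp:8080/mcp
  # Invalid (hypothetical): the URL has no port.
  # search: http://search-mcp.example.corp
```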

With [more than 100 routes](https://platform.claude.com/docs/en/agents-and-tools/mcp-tunnels/claude-enterprise/limits#tunnel-limits), the tunnel client can’t connect, and none of its routes work.

To add the route, follow these steps on each cluster or host that runs the tunnel stack. If you use Argo CD, turn off automated sync while you follow them.

<Steps>
  <Step title="Check the proxy’s server certificate">
    A wildcard certificate, such as the one from the setup component, already covers the route’s new hostname. If you use any other kind of certificate, [renew your server certificate](https://platform.claude.com/docs/en/agents-and-tools/mcp-tunnels/claude-enterprise/manage-your-certificates#renew-your-server-certificate) with one that also covers the new hostname.
  </Step>

  <Step title="Map the name to the server">
    The route is one line that maps its name to the server’s internal URL, as in `docs: http://docs-mcp.example.corp:8080`.

    <Warning>
      A route exposes every path on its internal host and port to Claude and to any process that can reach the proxy.
    </Warning>

    Add the route for your deployment:

    * **Helm, Argo CD, or `kubectl apply`:** Add it under `gateway.config.routes` in your chart values.
    * **Docker Compose:** Add it under `routes` in `config/mcp-proxy.yaml`, and add its name under `servers` in `config/tunnel-client.yaml`, as in `- name: docs`.
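
    A minimal sketch of where the `docs` route might go for each deployment. Each section between `---` separators belongs in a different file, and only the relevant keys are shown. The `wiki` route is a hypothetical stand-in for a route you already have, and the sketch assumes that `routes` and `servers` are top-level keys in the Docker Compose files.

    ```yaml
    # Helm, Argo CD, or kubectl apply: chart values
    gateway:
      config:
        routes:
          wiki: http://wiki-mcp.example.corp:8080  # Hypothetical existing route; keep it.
          docs: http://docs-mcp.example.corp:8080  # New route.
    ---
    # Docker Compose: config/mcp-proxy.yaml (assumes routes is a top-level key)
    routes:
      wiki: http://wiki-mcp.example.corp:8080  # Hypothetical existing route; keep it.
      docs: http://docs-mcp.example.corp:8080  # New route.
    ---
    # Docker Compose: config/tunnel-client.yaml (assumes servers is a top-level key)
    servers:
      - name: wiki  # Hypothetical existing server; keep it.
      - name: docs  # Same name as the new route.
    ```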
  </Step>

  <Step title="Check the proxy settings">
    All routes share the [proxy settings](https://platform.claude.com/docs/en/agents-and-tools/mcp-tunnels/claude-enterprise/configuration#proxy-settings), so keep the settings that your other servers need. If an `upstream` key already exists, add to it instead of creating a second one. In the following table, each dot in a setting name marks a nested key. Make each change that applies under `gateway.config` in your chart values, or in `config/mcp-proxy.yaml` on Docker Compose:

    | If the route uses | Change |
    | ----- | ----- |
    | `https://` with a public certificate authority (CA) or one that you added to the proxy’s image | Set `upstream.tls.include_system_cas` to `true`. |
    | `https://` with any other private CA | Set `upstream.tls.ca_file` to a bundle that holds this CA, mounted in the proxy’s container as the proxy settings show. Keep any CA that’s already in the bundle. |
    | An address outside the allowed ranges, by default the RFC 1918 private ranges | Add the narrowest range that covers it to `upstream.allowed_ips`. The list replaces the default, so include the ranges that your other servers use. |
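
    To show how the dotted names in the table nest, here is one possible set of chart values that applies all three rows. The file path and both address ranges are hypothetical. Keep only the keys that your routes need.

    ```yaml
    gateway:
      config:
        upstream:  # One upstream key, shared by all routes.
          tls:
            # For https:// routes with a public CA or one added to the proxy's image.
            include_system_cas: true
            # For https:// routes with any other private CA.
            # Hypothetical path; use the path where the bundle is mounted.
            ca_file: /etc/mcp-proxy/ca-bundle.pem
          # This list replaces the RFC 1918 default.
          allowed_ips:
            - 10.20.0.0/16     # Hypothetical range that the other servers use.
            - 203.0.113.10/32  # Hypothetical single address of the new server.
    ```

    On Docker Compose, the `upstream` block would go in `config/mcp-proxy.yaml` without the `gateway` and `config` parent keys.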

    If the Helm chart’s [egress policy](https://platform.claude.com/docs/en/agents-and-tools/mcp-tunnels/claude-enterprise/configuration#egress-policy) is on, also add the server to the top-level value `networkPolicy.egress.mcpServers`. Adding the first entry removes the default rule that allows all pods in the release’s namespace, so if the list is empty, add your other servers too.
  </Step>

  <Step title="Apply the change">
    [Apply the change](https://platform.claude.com/docs/en/agents-and-tools/mcp-tunnels/claude-enterprise/apply-a-change#apply-a-change) to the running tunnel stack.
  </Step>
</Steps>

## Add the connector

Each MCP server needs one custom connector. Its URL joins the route name, the tunnel domain from the tunnel’s page, and the server’s path, as in `https://docs.abc123.tunnel.anthropic.com/mcp`.
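
The following sketch pairs routes with the connector URLs they would produce, assuming the example tunnel domain `abc123.tunnel.anthropic.com`. The `tickets-v2` route and its `/api/mcp` path are hypothetical.

```yaml
routes:
  # Route name docs + tunnel domain + server path /mcp:
  #   https://docs.abc123.tunnel.anthropic.com/mcp
  docs: http://docs-mcp.example.corp:8080
  # Hypothetical: route name tickets-v2 + tunnel domain + server path /api/mcp:
  #   https://tickets-v2.abc123.tunnel.anthropic.com/api/mcp
  tickets-v2: https://tickets-mcp.example.corp:8443
```

The server’s path belongs in the connector URL only, because the route’s internal URL can’t include one.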

If the OAuth authorization server is inside your network or its source-IP allowlist blocks Anthropic, first find the case that describes that server:

* **No route on the tunnel:** [Set up OAuth sign-in](https://platform.claude.com/docs/en/agents-and-tools/mcp-tunnels/claude-enterprise/oauth) in place of the following steps.
* **A route and no [split metadata](https://platform.claude.com/docs/en/agents-and-tools/mcp-tunnels/claude-enterprise/oauth#publish-split-metadata):** [Set the Tunnel OAuth configuration](https://platform.claude.com/docs/en/agents-and-tools/mcp-tunnels/claude-enterprise/oauth#set-the-tunnel-oauth-configuration) in place of the following steps.
* **A route and split metadata:** Check that `authorization_servers` in this MCP server’s `/.well-known/oauth-protected-resource` document lists the hostname of the authorization server’s route. Otherwise, sign-in can fail. If the hostname is listed, continue. If it isn’t, edit that document as shown in step 4 of [Publish split metadata](https://platform.claude.com/docs/en/agents-and-tools/mcp-tunnels/claude-enterprise/oauth#publish-split-metadata).
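
For the split metadata case, the relevant field might look like this sketch. It assumes a hypothetical route named `auth` for the authorization server and the example tunnel domain, and it omits the document’s other fields. The comments are for illustration only, because the served document is JSON.

```yaml
# Excerpt of /.well-known/oauth-protected-resource on the MCP server.
# Hypothetical: auth is the route name of the authorization server.
# The entry uses that route's hostname, not the server's internal hostname.
{
  "authorization_servers": [
    "https://auth.abc123.tunnel.anthropic.com"
  ]
}
```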

Give an Owner the connector URL, the [authentication settings](https://claude.com/docs/connectors/custom/add-unlisted#choose-authentication-settings) to choose, and any OAuth client ID. To add the connector, the Owner then follows these steps:

<Steps>
  <Step title="Start a custom connector">
    In claude.ai, go to **Organization settings > Connectors** and click **Add** or **Add connector**. Select the custom connector option. If the dialog asks for a type, select **Web**.
  </Step>

  <Step title="Enter the URL, name, and authentication settings">
    Enter the connector URL, check or enter the name, and then choose the authentication settings.
  </Step>

  <Step title="Add the connector">
    Leave **Tunnel OAuth configuration** off and click **Add**.
  </Step>
</Steps>

To confirm that the route works, [test the tunnel with a tool call](https://platform.claude.com/docs/en/agents-and-tools/mcp-tunnels/claude-enterprise/check-a-tunnel#test-the-tunnel-with-a-tool-call).

## Reference

<CardGroup cols={2}>
  <Card title="Configuration" icon="settings" href="https://platform.claude.com/docs/en/agents-and-tools/mcp-tunnels/claude-enterprise/configuration">
    Proxy settings and chart values.
  </Card>

  <Card title="Network requirements" icon="link" href="https://platform.claude.com/docs/en/agents-and-tools/mcp-tunnels/claude-enterprise/network-requirements">
    Hostnames, ports, and forward proxy settings.
  </Card>

  <Card title="Limits and credentials" icon="list" href="https://platform.claude.com/docs/en/agents-and-tools/mcp-tunnels/claude-enterprise/limits">
    Credential lifetimes and maximums.
  </Card>

  <Card title="Security model" icon="shield" href="https://platform.claude.com/docs/en/agents-and-tools/mcp-tunnels/claude-enterprise/security">
    What a tunnel protects and what it doesn’t.
  </Card>
</CardGroup>