---
title: Set up OAuth sign-in through an MCP tunnel in Claude Enterprise
url: https://platform.claude.com/docs/en/agents-and-tools/mcp-tunnels/claude-enterprise/oauth
description: Make OAuth sign-in work for MCP servers reached through an MCP tunnel when the authorization server is private or blocks Anthropic.
---

If only your network can reach an MCP server’s OAuth authorization server (your identity provider), members can’t sign in from Claude. To make sign-in work, send Claude’s calls to the authorization server through the tunnel too.

Skip this setup if your authorization server is public, publishes public endpoint URLs, and has no source-IP allowlist that blocks Anthropic.

## Prerequisites

You need the following:

* A running tunnel, [set up with Helm](https://platform.claude.com/docs/en/agents-and-tools/mcp-tunnels/claude-enterprise/setup) or [set up with Docker Compose](https://platform.claude.com/docs/en/agents-and-tools/mcp-tunnels/claude-enterprise/setup-docker-compose), with a configuration that you can edit and a route to the MCP server
* An Owner (a member with the Owner or Primary Owner role) to add the MCP server’s connector
* The authorization server’s metadata, usually at `/.well-known/oauth-authorization-server` or `/.well-known/openid-configuration`
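
To get the metadata, you can build its usual URLs from the issuer identifier. This is a minimal sketch, assuming the server follows the RFC 8414 or OpenID Connect Discovery conventions. The function names and the issuer are hypothetical.

```python
import json
import ssl
from urllib.error import HTTPError
from urllib.parse import urlsplit
from urllib.request import urlopen


def metadata_urls(issuer):
    """Hypothetical helper: list the usual metadata URLs for an issuer."""
    parts = urlsplit(issuer)
    origin = f"{parts.scheme}://{parts.netloc}"
    path = parts.path.rstrip("/")
    return [
        # RFC 8414 inserts the well-known segment between the host and the path.
        f"{origin}/.well-known/oauth-authorization-server{path}",
        # OpenID Connect Discovery appends it to the issuer's path.
        f"{origin}{path}/.well-known/openid-configuration",
    ]


def fetch_metadata(issuer, cafile=None):
    """Hypothetical helper: return the first document that the server publishes."""
    # Pass cafile if a private CA signed the server's certificate.
    context = ssl.create_default_context(cafile=cafile)
    for url in metadata_urls(issuer):
        try:
            with urlopen(url, timeout=10, context=context) as response:
                return json.load(response)
        except HTTPError:
            continue  # This location returned an HTTP error, so try the next one.
    raise LookupError(f"No metadata found for {issuer}")


# Assumed issuer with a path, for illustration only.
for candidate in metadata_urls("https://sso.example.corp:8443/realms/example"):
    print(candidate)
```

If the authorization server is private, call `fetch_metadata` from a device on your network.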

## Register an OAuth client if you need one

You need [your own OAuth client](https://claude.com/docs/connectors/custom/add-unlisted#choose-authentication-settings) if the authorization server supports neither dynamic client registration nor Claude’s OAuth client, which uses a Client ID Metadata Document. Register the client with the authorization server, set the client’s [callback URL](https://claude.com/docs/connectors/building/authentication#callback-urls) to `https://claude.ai/api/mcp/auth_callback`, and record the client ID.

If you use the **Tunnel OAuth configuration** setting, use dynamic client registration or your own OAuth client. When the Owner turns the setting on, the form selects **Your own OAuth client**.
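
The authorization server’s metadata can suggest which case applies. A server that supports dynamic client registration exposes a `registration_endpoint`. Claude normally uses its Client ID Metadata Document only when the metadata advertises both `"client_id_metadata_document_supported": true` and `"none"` in `token_endpoint_auth_methods_supported`. If the metadata lists `private_key_jwt`, Claude can instead present a second metadata document. Confirm the result in your identity provider’s documentation. The function name is hypothetical.

```python
def needs_own_client(metadata, tunnel_oauth_configuration):
    """Hypothetical helper: guess whether you have to register a client yourself."""
    # A listed registration endpoint means that dynamic
    # client registration is available.
    if metadata.get("registration_endpoint"):
        return False
    # With Tunnel OAuth configuration, the only other option is your own client.
    if tunnel_oauth_configuration:
        return True
    # The server advertises Client ID Metadata Document support here.
    auth_methods = metadata.get("token_endpoint_auth_methods_supported", [])
    return not (
        metadata.get("client_id_metadata_document_supported", False)
        and ("none" in auth_methods or "private_key_jwt" in auth_methods)
    )


# Sample metadata: no registration endpoint, but metadata documents are supported.
server_metadata = {
    "client_id_metadata_document_supported": True,
    "token_endpoint_auth_methods_supported": ["none"],
}
print(needs_own_client(server_metadata, tunnel_oauth_configuration=False))  # False
print(needs_own_client(server_metadata, tunnel_oauth_configuration=True))  # True
```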

## Choose how Claude finds the endpoints

A sign-in has two callers:

* **The member’s browser** calls the authorization endpoint, which must be public or on a corporate network that the device is on.
* **Claude** fetches the metadata and calls the token endpoint and any dynamic client registration endpoint. Each URL must be public or on a tunnel hostname.

A [tunnel hostname](https://platform.claude.com/docs/en/agents-and-tools/mcp-tunnels/claude-enterprise/oauth#route-the-authorization-server-through-the-tunnel) accepts connections only from Claude, so a browser can’t load it.
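
These rules can be sketched as a check on the authorization server’s metadata. The sketch assumes that your internal hostnames share a known suffix and that the metadata lives on the `issuer` host. It compares names only and doesn’t test connectivity. The suffix list, function name, and sample values are hypothetical.

```python
from urllib.parse import urlsplit

TUNNEL_SUFFIX = ".tunnel.anthropic.com"
INTERNAL_SUFFIXES = (".corp",)  # Assumption: replace with your internal domains.


def unreachable_endpoints(metadata):
    """Hypothetical helper: name the fields whose caller likely can't reach them."""
    problems = []
    # Browsers can't load a tunnel hostname.
    browser_host = urlsplit(metadata["authorization_endpoint"]).hostname
    if browser_host.endswith(TUNNEL_SUFFIX):
        problems.append("authorization_endpoint")
    # Claude can't reach internal hostnames. The issuer stands in for the metadata URL.
    for field in ("issuer", "token_endpoint", "registration_endpoint"):
        url = metadata.get(field)
        if url and urlsplit(url).hostname.endswith(INTERNAL_SUFFIXES):
            problems.append(field)
    return problems


# Assumed metadata from a private authorization server.
private_metadata = {
    "issuer": "https://sso.example.corp:8443",
    "authorization_endpoint": "https://sso.example.corp/authorize",
    "token_endpoint": "https://sso.example.corp:8443/oauth/token",
}
print(unreachable_endpoints(private_metadata))  # ['issuer', 'token_endpoint']
```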

By default, Claude reads the URLs from two metadata documents: the authorization server’s metadata and the MCP server’s `/.well-known/oauth-protected-resource`. Sign-in then fails if a private authorization server lists internal hostnames, as most do. It also fails if a public authorization server has a source-IP allowlist that blocks Anthropic’s [outbound IP addresses](https://platform.claude.com/docs/en/api/ip-addresses#outbound-ip-addresses). In either case, choose one method:

| Method | Use when | Trade-off |
| ----- | ----- | ----- |
| **Tunnel OAuth configuration:** A connector setting holds the URLs, and the documents stay as they are. | Clients on your own network read either metadata document to sign in, you can’t edit both, or you prefer no tunnel hostnames in them. Also use it if your authorization server adds its own issuer to the redirect after sign-in, as Keycloak does. | You need a new connector, so connected members have to connect again. |
| **Split metadata:** The documents list one hostname for browsers and a tunnel hostname for Claude. | None of the cases for **Tunnel OAuth configuration** applies. | The `issuer` changes for every application that validates it, and connected members might need to connect again. |
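
The table reduces to one rule: any single condition is enough to rule out split metadata. This sketch restates that rule, and the class, field, and function names are hypothetical.

```python
from dataclasses import dataclass


@dataclass
class Environment:
    """Hypothetical summary of the conditions in the table."""

    local_clients_read_metadata: bool
    can_edit_both_documents: bool
    avoid_tunnel_hostnames_in_documents: bool
    server_adds_own_issuer_to_redirect: bool


def choose_method(env):
    """Return the method that fits the environment."""
    use_connector_setting = (
        env.local_clients_read_metadata
        or not env.can_edit_both_documents
        or env.avoid_tunnel_hostnames_in_documents
        or env.server_adds_own_issuer_to_redirect
    )
    return "Tunnel OAuth configuration" if use_connector_setting else "Split metadata"


# Assumed case: a server that adds its own issuer to the redirect, as Keycloak does.
print(choose_method(Environment(False, True, False, True)))  # Tunnel OAuth configuration
```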

## Route the authorization server through the tunnel

Both methods need a route to the authorization server. The route’s name plus the tunnel domain from the tunnel’s page in claude.ai forms a tunnel hostname, such as `https://auth.abc123.tunnel.anthropic.com` for a route named `auth`. The URL has no port, and the route needs no connector.
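
To see how an internal endpoint maps onto the tunnel, swap its host and port for the tunnel hostname and keep its path. This is a minimal sketch, assuming the example tunnel domain `abc123.tunnel.anthropic.com`. The function name is hypothetical.

```python
from urllib.parse import urlsplit, urlunsplit


def tunnel_url(route, tunnel_domain, endpoint=""):
    """Hypothetical helper: move an endpoint onto a route's tunnel hostname."""
    parts = urlsplit(endpoint)
    host = f"{route}.{tunnel_domain}"  # A tunnel URL has no port.
    # Keep the path and query unchanged.
    return urlunsplit(("https", host, parts.path, parts.query, ""))


DOMAIN = "abc123.tunnel.anthropic.com"  # Example value; use your tunnel's domain.
print(tunnel_url("auth", DOMAIN))
# https://auth.abc123.tunnel.anthropic.com
print(tunnel_url("auth", DOMAIN, "https://sso.example.corp:8443/oauth/token"))
# https://auth.abc123.tunnel.anthropic.com/oauth/token
```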

To add the route, follow these steps on each cluster or host that runs the tunnel stack. With Argo CD, turn off automated sync for these steps.

<Steps>
  <Step title="Add the route">
    If you can, route to an address that serves only the OAuth endpoints.

    <Warning>
      A route exposes every path on its internal host and port to Claude and to any process that can reach the proxy.
    </Warning>

    Add the route for your deployment:

    * **Helm, Argo CD, or `kubectl apply`:** Add it under `gateway.config.routes` in your chart values.
    * **Docker Compose:** Add it under `routes` in `config/mcp-proxy.yaml`, and add its name under `servers` in `config/tunnel-client.yaml`, as in `- name: auth`.

    In this excerpt, `docs` is the MCP server and `auth` is the authorization server:

    ```yaml
    routes:
      docs: http://docs-mcp.example.corp:8080
      auth: https://sso.example.corp:8443
    ```
  </Step>

  <Step title="Let the proxy connect to the authorization server">
    All routes share the [proxy settings](https://platform.claude.com/docs/en/agents-and-tools/mcp-tunnels/claude-enterprise/configuration#proxy-settings), so keep the settings that your other servers need. If an `upstream` key already exists, add to it instead of creating a second one. In the following setting names, each dot marks a nested key. Make each change that applies under `gateway.config` in your chart values, or in `config/mcp-proxy.yaml` on Docker Compose:

    | If the route uses | Change |
    | ----- | ----- |
    | `https://` with a public certificate authority (CA) or one that you added to the proxy’s image | Set `upstream.tls.include_system_cas` to `true`. |
    | `https://` with any other private CA | Set `upstream.tls.ca_file` to a bundle that holds this CA, mounted in the proxy’s container as the proxy settings show. Keep any CA that’s already in the bundle. |
    | An address outside the allowed ranges, by default the RFC 1918 private ranges | Add the narrowest range that covers it to `upstream.allowed_ips`. The list replaces the default, so include the ranges that your other servers use. |

    If the Helm chart’s [egress policy](https://platform.claude.com/docs/en/agents-and-tools/mcp-tunnels/claude-enterprise/configuration#egress-policy) is on, also add the authorization server to the top-level value `networkPolicy.egress.mcpServers`. Adding the first entry ends the default rule that allows all pods in the release’s namespace, so if the list is empty, add your other servers too.
  </Step>

  <Step title="Check the proxy’s server certificate">
    A wildcard certificate, such as the one from the setup component, covers the route’s new hostname. With any other kind of certificate, [renew your server certificate](https://platform.claude.com/docs/en/agents-and-tools/mcp-tunnels/claude-enterprise/manage-your-certificates#renew-your-server-certificate) with one that also covers the new hostname.
  </Step>

  <Step title="Apply the change">
    [Apply the change](https://platform.claude.com/docs/en/agents-and-tools/mcp-tunnels/claude-enterprise/apply-a-change#apply-a-change) to the running tunnel stack.
  </Step>
</Steps>
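
The `upstream` changes in these steps can be sketched as follows. The sketch extends `upstream.allowed_ips` without dropping the current ranges and prints the nested keys that the dotted names stand for. It assumes that the list takes CIDR ranges. The function names and the address `203.0.113.10` are hypothetical.

```python
import ipaddress
import json

RFC1918 = ["10.0.0.0/8", "172.16.0.0/12", "192.168.0.0/16"]


def extend_allowed_ips(address, current=None):
    """Hypothetical helper: add a single-host range if no range covers the address."""
    # An explicit list replaces the default, so start from what's allowed today.
    ranges = list(current or RFC1918)
    host = ipaddress.ip_address(address)
    if not any(host in ipaddress.ip_network(cidr) for cidr in ranges):
        # Assumption: CIDR notation. A bare IPv4 address becomes a /32 range.
        ranges.append(str(ipaddress.ip_network(address)))
    return ranges


def nest(settings):
    """Hypothetical helper: expand dotted names into nested keys."""
    tree = {}
    for dotted, value in settings.items():
        *parents, leaf = dotted.split(".")
        node = tree
        for key in parents:
            node = node.setdefault(key, {})  # Reuse a key that already exists.
        node[leaf] = value
    return tree


config = nest({
    "upstream.tls.include_system_cas": True,
    "upstream.allowed_ips": extend_allowed_ips("203.0.113.10"),
})
print(json.dumps(config, indent=2))
```

The output is JSON, so mirror its nesting in your YAML file. If your other servers use only part of the private ranges, pass those narrower ranges as `current`.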

Then, complete only the method that you chose: [set the Tunnel OAuth configuration](https://platform.claude.com/docs/en/agents-and-tools/mcp-tunnels/claude-enterprise/oauth#set-the-tunnel-oauth-configuration) or [publish split metadata](https://platform.claude.com/docs/en/agents-and-tools/mcp-tunnels/claude-enterprise/oauth#publish-split-metadata).

## Set the Tunnel OAuth configuration

After the [authorization server has a route](https://platform.claude.com/docs/en/agents-and-tools/mcp-tunnels/claude-enterprise/oauth#route-the-authorization-server-through-the-tunnel), collect the values for an Owner:

<Steps>
  <Step title="Collect the values">
    Copy each endpoint’s path, such as `/oauth/token`, unchanged from the authorization server’s metadata.

    | Field | What to enter |
    | ----- | ----- |
    | **Issuer** | The `https://` issuer identifier in the server’s metadata and tokens. It can be internal, because Claude uses it for validation and doesn’t connect to it. Example: `https://sso.example.corp:8443` |
    | **Authorization endpoint** | The `https://` sign-in URL, public or on your corporate network, with the host and port that members’ browsers use. It can’t be under `tunnel.anthropic.com`. Example: `https://sso.example.corp/authorize` |
    | **Token endpoint** | The endpoint’s `https://` URL on the route’s tunnel hostname. Example: `https://auth.abc123.tunnel.anthropic.com/oauth/token` |
    | **Registration endpoint (optional)** | The same kind of URL as **Token endpoint**. It’s required for dynamic client registration and must be blank with your own OAuth client. Example: `https://auth.abc123.tunnel.anthropic.com/oauth/register` |
    | **Requested scopes** | The scopes that Claude requests at sign-in, separated by spaces. Include `offline_access` if the authorization server’s metadata lists it, so that members stay connected. With dynamic client registration, Claude registers the scopes that the MCP server’s `401` response names. If the response names none, Claude registers the scopes that the MCP server’s protected-resource document lists in `scopes_supported`. Each scope in this field has to be among the registered scopes. If one isn’t, use your own OAuth client. Example: `openid docs:read docs:write offline_access` |

    The token and registration fields can instead take a public `https://` URL that Claude can reach. That URL must have the same origin (scheme, host, and port) as **Authorization endpoint**. The fields accept only URLs on that origin or under `tunnel.anthropic.com`, because Claude sends the token exchange and the client credentials to them.
  </Step>

  <Step title="Hand the values to an Owner">
    Check the values, because they’re fixed after the Owner adds the connector. Then, hand them to an Owner.

    Also give the Owner the connector URL, the [authentication settings](https://claude.com/docs/connectors/custom/add-unlisted#choose-authentication-settings) to choose, and any OAuth client ID. The connector URL is the MCP server’s tunnel hostname plus its path.
  </Step>
</Steps>
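
Because the values are fixed after the connector exists, a local check before the handoff can catch typos. This sketch restates the rules in these steps and isn’t the form’s own validation. The dictionary keys, function names, and registered scopes are hypothetical.

```python
from urllib.parse import urlsplit


def origin(url):
    """Return the scheme, host, and port, with 443 as the https default."""
    parts = urlsplit(url)
    return parts.scheme, parts.hostname, parts.port or 443


def on_tunnel(url):
    return (urlsplit(url).hostname or "").endswith(".tunnel.anthropic.com")


def check_values(values, own_client, registered_scopes=()):
    """Hypothetical helper: return the rules that the values break."""
    errors = []
    for field in ("issuer", "authorization", "token", "registration"):
        if values.get(field) and urlsplit(values[field]).scheme != "https":
            errors.append(f"{field}: must use https")
    if on_tunnel(values["authorization"]):
        errors.append("authorization: browsers can't load a tunnel hostname")
    # Token and registration URLs need a tunnel hostname or the sign-in origin.
    for field in ("token", "registration"):
        url = values.get(field)
        if url and not on_tunnel(url) and origin(url) != origin(values["authorization"]):
            errors.append(f"{field}: wrong origin")
    if own_client and values.get("registration"):
        errors.append("registration: must be blank with your own OAuth client")
    if not own_client:
        if not values.get("registration"):
            errors.append("registration: required for dynamic client registration")
        # Each requested scope has to be among the scopes that Claude registers.
        for scope in values["scopes"].split():
            if scope not in registered_scopes:
                errors.append(f"scopes: {scope} isn't registered")
    return errors


values = {
    "issuer": "https://sso.example.corp:8443",
    "authorization": "https://sso.example.corp/authorize",
    "token": "https://auth.abc123.tunnel.anthropic.com/oauth/token",
    "registration": "https://auth.abc123.tunnel.anthropic.com/oauth/register",
    "scopes": "openid docs:read docs:write offline_access",
}
# Assumed scopes from the MCP server's 401 response or protected-resource document.
registered = {"openid", "docs:read", "docs:write"}
print(check_values(values, own_client=False, registered_scopes=registered))
# ["scopes: offline_access isn't registered"]
```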

To add the connector with these values, the Owner follows these steps:

<Steps>
  <Step title="Remove any existing connector">
    <Warning>
      After you remove a connector, each member has to connect again.
    </Warning>

    If the MCP server already has a connector, remove it in [**Organization settings > Connectors**](https://claude.ai/admin-settings/connectors).
  </Step>

  <Step title="Start a custom connector">
    In claude.ai, go to **Organization settings > Connectors** and click **Add** or **Add connector**. Select the custom connector option. If the dialog asks for a type, select **Web**.
  </Step>

  <Step title="Enter the URL, name, and authentication settings">
    Enter the connector URL, check or enter the name, and then choose the authentication settings.
  </Step>

  <Step title="Turn on the setting">
    If the dialog has **Advanced**, open it. With OAuth as the **Sign-in method**, turn on **Tunnel OAuth configuration** under **OAuth client**.
  </Step>

  <Step title="Enter the values">
    <Warning>
      You can’t change these values later. To correct one, remove the connector and add it again.
    </Warning>

    Enter the values and any client ID. Then, click **Add** and [verify the sign-in](https://platform.claude.com/docs/en/agents-and-tools/mcp-tunnels/claude-enterprise/oauth#verify).
  </Step>
</Steps>

## Publish split metadata

After the [authorization server has a route](https://platform.claude.com/docs/en/agents-and-tools/mcp-tunnels/claude-enterprise/oauth#route-the-authorization-server-through-the-tunnel), edit both metadata documents to send Claude to it.

<Steps>
  <Step title="Check what the edits affect">
    <Warning>
      After these edits, every client that reads the two documents gets tunnel hostnames. Clients on your own network, such as Claude Code on a member’s computer, then can’t sign in.
    </Warning>

    If you have such clients, [set the Tunnel OAuth configuration](https://platform.claude.com/docs/en/agents-and-tools/mcp-tunnels/claude-enterprise/oauth#set-the-tunnel-oauth-configuration) instead of following these steps. The edits also change `issuer` to the route’s tunnel hostname, so check every other application that validates it.
  </Step>

  <Step title="Prepare for the new issuer">
    To prepare for the new `issuer`, make each change that applies:

    * **The MCP server:** If the authorization server puts `issuer` in its tokens, make the MCP server accept both the old and the new value.
    * **The redirect after sign-in:** Make any `iss` value ([RFC 9207](https://www.rfc-editor.org/rfc/rfc9207)) in the redirect exactly match the new `issuer`. Otherwise, Claude refuses the sign-in.
  </Step>

  <Step title="Edit the authorization server’s document">
    Edit `/.well-known/oauth-authorization-server`. If the server publishes only `/.well-known/openid-configuration`, edit that instead. If the new `issuer` has a path, such as `/realms/example`, edit `/.well-known/oauth-authorization-server/realms/example`. Choose each hostname by who calls it:

    * **Claude:** Use the route’s tunnel hostname for `issuer`, the token and registration endpoints, and any revocation or userinfo endpoint.
    * **Browsers:** For `authorization_endpoint`, use a hostname that browsers can reach.
    * **The MCP server:** Keep `jwks_uri` and any introspection endpoint on a hostname that the MCP server can reach.

    Keep `S256` in `code_challenge_methods_supported`, as in this excerpt:

    ```json
    {
      "issuer": "https://auth.abc123.tunnel.anthropic.com",
      "authorization_endpoint": "https://sso.example.corp/authorize",
      "token_endpoint": "https://auth.abc123.tunnel.anthropic.com/oauth/token",
      "registration_endpoint": "https://auth.abc123.tunnel.anthropic.com/oauth/register",
      "code_challenge_methods_supported": ["S256"]
    }
    ```
  </Step>

  <Step title="Edit the MCP server’s document">
    In `/.well-known/oauth-protected-resource`, point `authorization_servers` at the same tunnel hostname. Use the new `issuer` exactly, including any path, as in this excerpt:

    ```json
    {
      "resource": "https://docs.abc123.tunnel.anthropic.com/mcp",
      "authorization_servers": ["https://auth.abc123.tunnel.anthropic.com"]
    }
    ```
  </Step>

  <Step title="Have Claude read the documents">
    Find the case for the MCP server’s connector:

    * **No connector:** Ask an Owner to [add the connector](https://platform.claude.com/docs/en/agents-and-tools/mcp-tunnels/claude-enterprise/add-a-server#add-the-connector) with **Tunnel OAuth configuration** off.
    * **A connector with Tunnel OAuth configuration on:** Members have to connect again after this change. Ask an Owner to remove the connector and add it again with the setting off.
    * **Any other connector:** Wait 5 minutes, so that Claude [reads the metadata again](https://platform.claude.com/docs/en/agents-and-tools/mcp-tunnels/claude-enterprise/troubleshooting#metadata-changes) at the next sign-in.
  </Step>
</Steps>
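
The two documents and the redirect have to agree on the new `issuer`. This sketch checks them against the rules in these steps and isn’t Claude’s own validation. It assumes the standard metadata field names, such as `revocation_endpoint` and `introspection_endpoint`. The function name and the sample redirect are hypothetical.

```python
from urllib.parse import parse_qs, urlsplit

TUNNEL_SUFFIX = ".tunnel.anthropic.com"
CLAUDE_FIELDS = ("token_endpoint", "registration_endpoint",
                 "revocation_endpoint", "userinfo_endpoint")
OTHER_FIELDS = ("authorization_endpoint", "jwks_uri", "introspection_endpoint")


def check_split_metadata(server, resource, redirect=""):
    """Hypothetical helper: return the mismatches between the documents."""
    errors = []
    issuer = server["issuer"]
    tunnel_host = urlsplit(issuer).hostname
    if not tunnel_host.endswith(TUNNEL_SUFFIX):
        errors.append("issuer isn't on a tunnel hostname")
    # Claude calls these, so they share the issuer's tunnel hostname.
    for field in CLAUDE_FIELDS:
        if field in server and urlsplit(server[field]).hostname != tunnel_host:
            errors.append(f"{field} isn't on the tunnel hostname")
    # Browsers and the MCP server call these and can't use a tunnel hostname.
    for field in OTHER_FIELDS:
        if field in server and urlsplit(server[field]).hostname.endswith(TUNNEL_SUFFIX):
            errors.append(f"{field} is on a tunnel hostname")
    if "S256" not in server.get("code_challenge_methods_supported", []):
        errors.append("S256 is missing")
    if issuer not in resource.get("authorization_servers", []):
        errors.append("authorization_servers doesn't list the issuer")
    # Any RFC 9207 iss parameter has to match the issuer exactly.
    for iss in parse_qs(urlsplit(redirect).query).get("iss", []):
        if iss != issuer:
            errors.append("iss doesn't match the issuer")
    return errors


server = {
    "issuer": "https://auth.abc123.tunnel.anthropic.com",
    "authorization_endpoint": "https://sso.example.corp/authorize",
    "token_endpoint": "https://auth.abc123.tunnel.anthropic.com/oauth/token",
    "code_challenge_methods_supported": ["S256"],
}
resource = {"authorization_servers": ["https://auth.abc123.tunnel.anthropic.com"]}
# Assumed redirect that still carries the old, internal issuer.
redirect = ("https://claude.ai/api/mcp/auth_callback"
            "?code=example&iss=https%3A%2F%2Fsso.example.corp%3A8443")
print(check_split_metadata(server, resource))  # []
print(check_split_metadata(server, resource, redirect))
# ["iss doesn't match the issuer"]
```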

## Verify

On a device that can reach the authorization endpoint, [connect the connector](https://claude.com/docs/connectors/custom/add-unlisted#add-a-connector-by-url) from your own connector settings in claude.ai. After you sign in and approve access, the connector shows as connected. If it doesn’t, find the symptom in the [sign-in troubleshooting entries](https://platform.claude.com/docs/en/agents-and-tools/mcp-tunnels/claude-enterprise/troubleshooting#oauth-sign-in).
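
To check whether a device can reach the authorization endpoint, you can try a TLS handshake from it. This is a rough sketch, assuming a direct connection. A browser might use a forward proxy or a different certificate store, so its result can differ. The function names are hypothetical.

```python
import socket
import ssl
from urllib.parse import urlsplit


def host_and_port(url):
    """Hypothetical helper: read the host and port, with 443 as the default."""
    parts = urlsplit(url)
    return parts.hostname, parts.port or 443


def handshake_error(url, timeout=5):
    """Hypothetical helper: return None on success, or the error as text."""
    host, port = host_and_port(url)
    context = ssl.create_default_context()
    try:
        # Assumption: the device connects directly, without a forward proxy.
        with socket.create_connection((host, port), timeout=timeout) as sock:
            with context.wrap_socket(sock, server_hostname=host):
                return None
    except OSError as error:  # Covers DNS, connection, timeout, and TLS errors.
        return str(error)
```

For example, call `handshake_error("https://sso.example.corp/authorize")` with your own endpoint. A result of `None` shows only that the host accepts TLS connections, not that sign-in works.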

To check the server’s tools too, [test the tunnel with a tool call](https://platform.claude.com/docs/en/agents-and-tools/mcp-tunnels/claude-enterprise/check-a-tunnel#test-the-tunnel-with-a-tool-call).

## Reference

<CardGroup cols={2}>
  <Card title="Configuration" icon="settings" href="https://platform.claude.com/docs/en/agents-and-tools/mcp-tunnels/claude-enterprise/configuration">
    Proxy settings and chart values.
  </Card>

  <Card title="Network requirements" icon="link" href="https://platform.claude.com/docs/en/agents-and-tools/mcp-tunnels/claude-enterprise/network-requirements">
    Hostnames, ports, and forward proxy settings.
  </Card>

  <Card title="Limits and credentials" icon="list" href="https://platform.claude.com/docs/en/agents-and-tools/mcp-tunnels/claude-enterprise/limits">
    Credential lifetimes and maximums.
  </Card>

  <Card title="Security model" icon="shield" href="https://platform.claude.com/docs/en/agents-and-tools/mcp-tunnels/claude-enterprise/security">
    What a tunnel protects and what remains.
  </Card>
</CardGroup>
