---
title: Apply a change to an MCP tunnel in Claude Enterprise
url: https://platform.claude.com/docs/en/agents-and-tools/mcp-tunnels/claude-enterprise/apply-a-change
description: Deploy edited values or config files to a running MCP tunnel, and avoid a gap on a single Docker Compose host.
---

Follow these steps to roll out an edit to a running [tunnel stack](https://platform.claude.com/docs/en/agents-and-tools/mcp-tunnels/claude-enterprise/overview#how-it-works) while interrupting as few calls as possible.

## Deploy the change

If you already have a research preview tunnel in claude.ai, first read [Upgrading from research preview](https://platform.claude.com/docs/en/agents-and-tools/mcp-tunnels/claude-enterprise/migration#upgrading-from-research-preview). You can recognize such a tunnel by its page, which shows a **Beta** badge or **Beta token**, or has no **Connect tokens** section.

For a new release, start at [Upgrade to a new release](https://platform.claude.com/docs/en/agents-and-tools/mcp-tunnels/claude-enterprise/migration#upgrade-to-a-new-release), which verifies and prepares the release before it sends you here.

<Warning>
  On Kubernetes, a change to the [egress policy](https://platform.claude.com/docs/en/agents-and-tools/mcp-tunnels/claude-enterprise/configuration#egress-policy) or another `networkPolicy` value applies to the running pods immediately. A wrong egress rule cuts their connections before any rollout check can catch it, so review the change before you apply it.
</Warning>
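One way to review a Kubernetes change is to render the chart and compare it with the live objects. The following is a minimal sketch, assuming the install name `mcp-tunnel` and a `values.yaml` in the current directory. The function name `preview_change` is hypothetical.

```bash
# Hypothetical helper: show how the edited values differ from the live cluster.
# Usage: preview_change <chart-version> <chart-digest>
preview_change() {
  chart="oci://us-docker.pkg.dev/anthropic-public-registry/charts/tunnel:$1@$2"

  # Stop if rendering fails, so that a partial manifest is never compared.
  rendered=$(helm template mcp-tunnel "$chart" -n mcp-tunnel -f values.yaml) || return 2

  # kubectl diff exits 0 for no differences, 1 for differences, and above 1 on error.
  printf '%s\n' "$rendered" | kubectl -n mcp-tunnel diff -f -
}
```

`kubectl diff` uses a server-side dry run, so it changes nothing in the cluster. Read any `NetworkPolicy` section of the output line by line.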

When a tunnel client stops, it takes no new requests and gives open calls up to 60 seconds to finish.

Unless a step says otherwise, these rules apply:

* **Helm:** Commands use `values.yaml` and the name `mcp-tunnel`.
* **Docker Compose:** Commands run in the install’s deployment directory.
* **An install with [another install name](https://platform.claude.com/docs/en/agents-and-tools/mcp-tunnels/claude-enterprise/configuration#use-another-name):** Use that name in place of `mcp-tunnel` in every step and command, including those on linked pages.
* **Argo CD or `kubectl apply` (including Kustomize):** Follow the Helm instructions wherever your tool has none of its own.

<Tabs>
  <Tab title="Helm">
    Make any edits in `values.yaml`, then upgrade with the chart version and digest that you recorded. Pass the complete file instead of using `--reuse-values`, because that flag merges in the previous release’s values and can keep a route that you deleted.

    ```bash
    helm upgrade mcp-tunnel \
      oci://us-docker.pkg.dev/anthropic-public-registry/charts/tunnel:<chart-version>@<chart-digest> \
      -n mcp-tunnel \
      -f values.yaml &&
      kubectl -n mcp-tunnel rollout status deployment/mcp-tunnel &&
      kubectl -n mcp-tunnel get pods -l app.kubernetes.io/component=gateway
    ```

    If you lost the digest or want to give open calls more time, see [Helm upgrade options](https://platform.claude.com/docs/en/agents-and-tools/mcp-tunnels/claude-enterprise/configuration#helm-upgrade-options).
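
    After you delete a route, you can check that the release no longer carries it. This is a minimal sketch, assuming that the route’s name appears as plain text in the values and nowhere else in them. The function name `route_removed` is hypothetical.

    ```bash
    # Hypothetical helper: succeed only if the release's values no longer contain the given text.
    # Usage: route_removed <route-name>
    route_removed() {
      route=${1:?pass the route name}

      # Read the values that were supplied to the current release.
      values=$(helm get values mcp-tunnel -n mcp-tunnel -o yaml) || return 2

      # Assumption: the route name appears literally in the values.
      case $values in
        *"$route"*) return 1 ;;
        *) return 0 ;;
      esac
    }
    ```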
  </Tab>

  <Tab title="Argo CD">
    <Steps>
      <Step title="Edit the Application">
        Edit the values in the Application. For a new release, update the chart reference only after the upgrade’s checks pass:

        * **Argo CD 3.1 or later:** Set the chart’s digest in `targetRevision`.
        * **Earlier versions:** Copy the verified chart to a registry that you control and that has immutable tags, then point the Application at that copy’s exact version.
      </Step>

      <Step title="Sync the Application">
        Start a manual sync.
      </Step>

      <Step title="Watch the rollout">
        Run `kubectl -n mcp-tunnel rollout status deployment/mcp-tunnel`.

        Then, run `kubectl -n mcp-tunnel get pods -l app.kubernetes.io/component=gateway`.
      </Step>
    </Steps>
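
    For a new release on Argo CD 3.1 or later, the steps above can be sketched with the `argocd` CLI. This assumes a single-source Application named `mcp-tunnel` that you edit directly. If the Application manifest lives in Git, change `targetRevision` there instead. The function name `deploy_argocd` is hypothetical.

    ```bash
    # Hypothetical helper: pin the chart digest, sync, and watch the rollout.
    # Assumption: the Application is named mcp-tunnel and has a single source.
    # Usage: deploy_argocd <chart-digest>
    deploy_argocd() {
      digest=${1:?pass the verified chart digest}

      # Each command runs only if the previous one succeeded.
      argocd app set mcp-tunnel --revision "$digest" &&
        argocd app sync mcp-tunnel &&
        kubectl -n mcp-tunnel rollout status deployment/mcp-tunnel &&
        kubectl -n mcp-tunnel get pods -l app.kubernetes.io/component=gateway
    }
    ```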
  </Tab>

  <Tab title="kubectl apply">
    <Steps>
      <Step title="Edit the values">
        Make any edits in `values.yaml`.
      </Step>

      <Step title="Render the chart">
        From the directory that holds `values.yaml`, render the chart to `rendered.yaml` with the chart version and digest that you verified.

        ```bash
        helm template mcp-tunnel \
          oci://us-docker.pkg.dev/anthropic-public-registry/charts/tunnel:<chart-version>@<chart-digest> \
          -n mcp-tunnel \
          -f values.yaml > rendered.yaml
        ```
      </Step>

      <Step title="Deploy the output">
        Run `kubectl apply -f rendered.yaml`, or use Kustomize.
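
        For Kustomize, a minimal sketch lists the rendered file as a resource and applies the directory. It assumes that you run it where `rendered.yaml` is and that no Kustomization exists there under another file name. The function name `apply_with_kustomize` is hypothetical.

        ```bash
        # Hypothetical helper: apply rendered.yaml through Kustomize.
        apply_with_kustomize() {
          # Write a minimal kustomization.yaml only if there isn't one yet.
          if [ ! -e kustomization.yaml ]; then
            printf '%s\n' \
              'apiVersion: kustomize.config.k8s.io/v1beta1' \
              'kind: Kustomization' \
              'resources:' \
              '  - rendered.yaml' > kustomization.yaml
          fi

          # -k builds the Kustomization in this directory and applies the result.
          kubectl apply -k .
        }
        ```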
      </Step>

      <Step title="Watch the rollout">
        Run `kubectl -n mcp-tunnel rollout status deployment/mcp-tunnel`.

        Then, run `kubectl -n mcp-tunnel get pods -l app.kubernetes.io/component=gateway`.
      </Step>
    </Steps>
  </Tab>

  <Tab title="Docker Compose">
    The host takes no new requests until the open calls end and the new tunnel client connects, unless you [apply the change with no gap](https://platform.claude.com/docs/en/agents-and-tools/mcp-tunnels/claude-enterprise/apply-a-change#apply-a-change-with-no-gap).

    <Steps>
      <Step title="Recreate both containers">
        Make any edits in `config/`, then recreate the proxy and tunnel client containers together, because restarting the proxy alone can cut open calls.

        ```bash
        docker compose stop tunnel-client &&
          docker compose up -d --force-recreate mcp-proxy tunnel-client &&
          sleep 5 && docker compose logs mcp-proxy
        ```
      </Step>

      <Step title="Check the proxy’s log">
        Check that the proxy’s log in the output shows `mcp-proxy listening`. If it doesn’t, run `docker compose stop tunnel-client` so that this host takes no requests. Then, correct the error and repeat the full command in step 1.
      </Step>

      <Step title="Check the tunnel client’s log">
        Check that `docker compose logs tunnel-client` shows `relay authenticated` and no `at capacity` line. If either check fails, find the cause in [Tunnel client errors](https://platform.claude.com/docs/en/agents-and-tools/mcp-tunnels/claude-enterprise/troubleshooting#tunnel-client-connection).
      </Step>
    </Steps>
  </Tab>
</Tabs>
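
On Docker Compose, the three steps can be scripted. The following is a minimal sketch that swaps the fixed `sleep 5` for polling. The 30 attempts at one-second intervals are an assumption, and the function names are hypothetical.

```bash
# Hypothetical helper: succeed if a service's log contains the given text.
log_has() {
  case $(docker compose logs "$1" 2>&1) in
    *"$2"*) return 0 ;;
    *) return 1 ;;
  esac
}

# Hypothetical helper: poll a service's log (assumed limit: 30 attempts, 1 second apart).
wait_for_log() {
  tries=30
  while [ "$tries" -gt 0 ]; do
    log_has "$1" "$2" && return 0
    tries=$((tries - 1))
    sleep 1
  done
  return 1
}

# Hypothetical helper: recreate both containers and run both log checks.
recreate_stack() {
  docker compose stop tunnel-client || return 1

  if ! { docker compose up -d --force-recreate mcp-proxy tunnel-client &&
    wait_for_log mcp-proxy 'mcp-proxy listening'; }; then
    # The proxy isn't serving, so stop the client to keep requests off this host.
    docker compose stop tunnel-client
    return 1
  fi

  wait_for_log tunnel-client 'relay authenticated' || return 1
  ! log_has tunnel-client 'at capacity'
}
```

`--force-recreate` replaces the containers, so the checks read only the new containers’ logs.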

On Kubernetes, the change is complete when no old pod is left and each new pod is Ready (connected to Anthropic). If the new pods don’t become Ready, [correct what stalled the rollout](https://platform.claude.com/docs/en/agents-and-tools/mcp-tunnels/claude-enterprise/troubleshooting#a-rollout-does-not-finish) immediately, because the remaining old pods serve only until they restart.
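
That completion rule can be sketched as a single check. It assumes the default column layout of `kubectl get pods` and a five-minute timeout. The function name `rollout_complete` is hypothetical.

```bash
# Hypothetical helper: succeed only if the rollout finished and every gateway pod is Ready.
# Usage: rollout_complete [install-name]
rollout_complete() {
  name=${1:-mcp-tunnel}

  # Assumed timeout: 5 minutes.
  kubectl -n "$name" rollout status "deployment/$name" --timeout=5m || return 1

  pods=$(kubectl -n "$name" get pods -l app.kubernetes.io/component=gateway --no-headers) || return 1

  # Column 2 is READY (such as 2/2) and column 3 is STATUS.
  # Fail on an empty list, an unready pod, or a pod that is still Terminating.
  printf '%s\n' "$pods" | awk '
    NF { n++; split($2, r, "/"); if (r[1] != r[2] || $3 != "Running") bad++ }
    END { exit (n == 0 || bad > 0) }'
}
```

An old pod can stay in `Terminating` while its open calls finish, so run the check again if it fails right after the rollout.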

After the change, [test the tunnel with a tool call](https://platform.claude.com/docs/en/agents-and-tools/mcp-tunnels/claude-enterprise/check-a-tunnel#test-the-tunnel-with-a-tool-call), unless another page’s steps sent you here.

## Apply a change with no gap on Docker Compose

To keep a single host serving requests during a change, start a second Compose project from the same directory before you stop the first. All four of these conditions must hold:

* The tunnel is below its [tunnel client limit](https://platform.claude.com/docs/en/agents-and-tools/mcp-tunnels/claude-enterprise/limits#tunnel-limits).
* `docker-compose.yaml` has no service other than `setup`, `mcp-proxy`, and `tunnel-client`.
* The file has no `name`, `networks`, `ports`, `container_name`, or named volume.
* Your MCP servers don’t use the first project’s Docker network, because the new project gets its own.

If any condition doesn’t hold, [deploy the change](https://platform.claude.com/docs/en/agents-and-tools/mcp-tunnels/claude-enterprise/apply-a-change#apply-a-change) with a gap.
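
The two conditions on `docker-compose.yaml` can be partly checked with a script. This is a minimal sketch that matches text instead of parsing YAML, so it assumes block-style keys and can flag a nested key with the same name. The function name `compose_file_allows_no_gap` is hypothetical.

```bash
# Hypothetical helper: check the service list and the disallowed keys.
compose_file_allows_no_gap() {
  services=$(docker compose config --services) || return 1

  # Keep any service name other than the three allowed ones.
  extra=$(printf '%s\n' "$services" | grep -vxE 'setup|mcp-proxy|tunnel-client' || true)
  if [ -n "$extra" ]; then
    printf 'Extra service: %s\n' "$extra" >&2
    return 1
  fi

  # Named volumes are declared under a top-level volumes key.
  # Print each matching line, then fail.
  if grep -nE '^[[:space:]]*(name|networks|ports|container_name):|^volumes:' docker-compose.yaml; then
    return 1
  fi
  return 0
}
```

`docker compose config --services` omits services whose profile isn’t active, so also read the file. Check the tunnel client limit and your MCP servers’ network separately.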

If a check in steps 2–4 fails, remove the new project with `docker compose -p "${NEW:?}" down` before you try again. Undo or correct the edit immediately, because the first project reads the same files when it restarts.

To move the host to a second Compose project without a gap, run all steps in the install’s deployment directory and in one shell, because later steps read the `OLD` and `NEW` variables that step 2 sets.

<Steps>
  <Step title="Make the change">
    Unless you already did, edit the files in `config/`. For new images, start at [Upgrade to a new release](https://platform.claude.com/docs/en/agents-and-tools/mcp-tunnels/claude-enterprise/migration#upgrade-to-a-new-release), which sets them before it sends you here.
  </Step>

  <Step title="Start the new proxy">
    Record the project names as `OLD` and `NEW`, and start the proxy.

    ```bash
    OLD=$(docker compose config | sed -n 's/^name: //p'); NEW=mcp-tunnel-$(date +%s)
    docker compose -p "$NEW" up -d mcp-proxy && sleep 5 && docker compose -p "$NEW" logs mcp-proxy
    ```

    Continue only if the log shows `mcp-proxy listening`.
  </Step>

  <Step title="Start the new tunnel client">
    Start the rest of the new project. After the new tunnel client connects, either project can take a member’s call.

    ```bash
    docker compose -p "${NEW:?}" up -d && sleep 5 && docker compose -p "$NEW" logs tunnel-client
    ```

    Continue only if the log shows `relay authenticated` and no `at capacity` line.
  </Step>

  <Step title="Test the new project">
    Make tool calls from Claude until `docker compose -p "${NEW:?}" logs mcp-proxy` shows `request completed` with status `200` or `202`. Continue only if no call fails.
  </Step>

  <Step title="Stop the first project">
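    This command stops the first project’s tunnel client, removes that project, and records the new project’s name in `.env` so that later `docker compose` commands target the new project.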

    ```bash
    docker compose -p "${OLD:?}" stop tunnel-client && docker compose -p "${OLD:?}" down &&
      sed -i."${NEW:?}" '/^COMPOSE_PROJECT_NAME=/d' .env && rm ".env.$NEW" &&
      printf '\nCOMPOSE_PROJECT_NAME=%s\n' "$NEW" >> .env && unset OLD NEW
    ```

    `docker compose ps` then lists the new project’s containers.
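
    To confirm that Compose picked up the new name, you can compare `.env` with the name that Compose resolves. This is a minimal sketch, and the function name `project_name_ok` is hypothetical.

    ```bash
    # Hypothetical helper: succeed if .env names one project and Compose resolves to it.
    project_name_ok() {
      [ "$(grep -c '^COMPOSE_PROJECT_NAME=' .env)" -eq 1 ] || return 1

      recorded=$(sed -n 's/^COMPOSE_PROJECT_NAME=//p' .env)
      active=$(docker compose config | sed -n 's/^name: //p')
      [ "$recorded" = "$active" ]
    }
    ```

    A mismatch can mean that your shell exports `COMPOSE_PROJECT_NAME`, which takes precedence over `.env`.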
  </Step>
</Steps>
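
Steps 2 and 3 can be combined with the cleanup rule so that a failed check removes the new project automatically. This is a minimal sketch that keeps the five-second waits from the steps. The function names are hypothetical.

```bash
# Hypothetical helper: succeed if a service's log in the new project contains the given text.
new_log_has() {
  case $(docker compose -p "$NEW" logs "$1" 2>&1) in
    *"$2"*) return 0 ;;
    *) return 1 ;;
  esac
}

# Hypothetical helper: run steps 2 and 3, leaving OLD and NEW set for steps 4 and 5.
start_new_project() {
  OLD=$(docker compose config | sed -n 's/^name: //p')
  NEW=mcp-tunnel-$(date +%s)
  [ -n "$OLD" ] || return 1

  # Start the tunnel client only after the proxy is listening.
  if docker compose -p "$NEW" up -d mcp-proxy && sleep 5 &&
    new_log_has mcp-proxy 'mcp-proxy listening' &&
    docker compose -p "$NEW" up -d && sleep 5 &&
    new_log_has tunnel-client 'relay authenticated' &&
    ! new_log_has tunnel-client 'at capacity'; then
    return 0
  fi

  # A check failed: remove the new project and leave the first one running.
  docker compose -p "$NEW" down
  return 1
}
```

The cleanup also discards the new containers’ logs, so run the steps by hand when you need to read the error. After a failure, you still need to undo or correct the edit.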

## Reference

<CardGroup cols={2}>
  <Card title="Configuration" icon="settings" href="https://platform.claude.com/docs/en/agents-and-tools/mcp-tunnels/claude-enterprise/configuration">
    Proxy settings and chart values.
  </Card>

  <Card title="Limits and credentials" icon="list" href="https://platform.claude.com/docs/en/agents-and-tools/mcp-tunnels/claude-enterprise/limits">
    Credential lifetimes and maximums.
  </Card>

  <Card title="Releases" icon="list" href="https://platform.claude.com/docs/en/agents-and-tools/mcp-tunnels/claude-enterprise/releases">
    Versions and digests.
  </Card>

  <Card title="Troubleshooting" icon="tool" href="https://platform.claude.com/docs/en/agents-and-tools/mcp-tunnels/claude-enterprise/troubleshooting">
    Match a symptom or an error to its fix.
  </Card>
</CardGroup>