---
title: Check an MCP tunnel in Claude Enterprise
url: https://platform.claude.com/docs/en/agents-and-tools/mcp-tunnels/claude-enterprise/check-a-tunnel
description: Check a tunnel's connection, test it with a tool call, find where a request failed, and print its CA fingerprint.
---

A few commands on each install of the [tunnel stack](https://platform.claude.com/docs/en/agents-and-tools/mcp-tunnels/claude-enterprise/overview#how-it-works) show whether a failure comes from the connection, the certificate, or your MCP server.

A tunnel in claude.ai is a research preview tunnel if its page shows a **Beta** badge or **Beta token**, or has no **Connect tokens** section. For such a tunnel, these instructions apply only on release 3.0.0 or later. On an earlier release, follow [Upgrading from research preview](https://platform.claude.com/docs/en/agents-and-tools/mcp-tunnels/claude-enterprise/migration#upgrading-from-research-preview) or contact your Anthropic account team.

Unless a step says otherwise, these rules apply:

* **Helm:** Commands use `values.yaml` and the name `mcp-tunnel`.
* **Docker Compose:** Commands run in the install’s deployment directory.
* **An install with [another install name](https://platform.claude.com/docs/en/agents-and-tools/mcp-tunnels/claude-enterprise/configuration#use-another-name):** Use that name in place of `mcp-tunnel` in each of its steps and commands, including on linked pages.
* **Argo CD or `kubectl apply` (including Kustomize):** Follow the Helm instructions wherever your tool has none of its own.
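
If your Helm install has another name, a shell variable can save you from editing every log command. This is a minimal sketch that assumes the namespace has the same name as the install. `INSTALL_NAME` and `gateway_logs` are hypothetical names.

```bash
# Hypothetical variable: your install name, or the default mcp-tunnel.
INSTALL_NAME="${INSTALL_NAME:-mcp-tunnel}"

# Hypothetical helper: print one container's log from every gateway pod.
# Assumption: the namespace has the same name as the install.
# Usage: gateway_logs <container> [extra kubectl logs flags]
gateway_logs() {
  local container="$1"
  shift
  kubectl -n "$INSTALL_NAME" logs -l app.kubernetes.io/component=gateway \
    -c "$container" --prefix --tail=-1 "$@"
}
```

For example, `gateway_logs mcp-proxy --since=2m` prints the last 2 minutes of the proxy’s log.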

## Check the connection

Search the tunnel client’s log for `relay authenticated`, which shows that Anthropic accepted the [connect token](https://platform.claude.com/docs/en/agents-and-tools/mcp-tunnels/claude-enterprise/limits#tunnel-credentials).

<Tabs>
  <Tab title="Helm">
    ```bash
    kubectl -n mcp-tunnel get pods -l app.kubernetes.io/component=gateway
    kubectl -n mcp-tunnel logs -l app.kubernetes.io/component=gateway -c tunnel-client --prefix --tail=-1 |
      grep -E "relay authenticated|at capacity"
    ```

    On a healthy install, each pod shows `2/2` under `READY`, the `relay authenticated` lines list your route names, and no `at capacity` line appears.
  </Tab>

  <Tab title="Docker Compose">
    ```bash
    docker compose logs tunnel-client | grep -E "relay authenticated|at capacity"
    ```

    On a healthy install, the `relay authenticated` lines list your route names, and no `at capacity` line appears.
  </Tab>
</Tabs>

If your output differs, find your case:

* **No log lines in the first seconds after startup:** Wait a moment, then run the search again.
* **Still no `relay authenticated` line:** Follow [The tunnel client never connects](https://platform.claude.com/docs/en/agents-and-tools/mcp-tunnels/claude-enterprise/troubleshooting#the-tunnel-client-never-connects).
* **An `at capacity` line:** Follow [The tunnel is at capacity](https://platform.claude.com/docs/en/agents-and-tools/mcp-tunnels/claude-enterprise/troubleshooting#the-tunnel-is-at-capacity), unless it’s an older line from a Helm pod that shows `2/2`.
* **A pod that stays below `2/2`:** Follow [A rollout doesn’t finish](https://platform.claude.com/docs/en/agents-and-tools/mcp-tunnels/claude-enterprise/troubleshooting#a-rollout-does-not-finish).
* **A missing route name:** [Add the route](https://platform.claude.com/docs/en/agents-and-tools/mcp-tunnels/claude-enterprise/add-a-server#add-the-route).
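
To sort your output into these cases, you can script the same checks. This is a minimal sketch that assumes each route name appears as plain text on a `relay authenticated` line. `check_connection` and `unready_pods` are hypothetical names.

```bash
# Hypothetical helper: read the tunnel client's log on stdin and print each problem found.
# It prints nothing when every check passes.
# Usage: <log command> | check_connection <route name>...
check_connection() {
  local log auth route
  log=$(cat)
  auth=$(printf '%s\n' "$log" | grep "relay authenticated" || true)

  case "$log" in
    *"at capacity"*) echo "at capacity line found" ;;
  esac

  if [ -z "$auth" ]; then
    echo "no relay authenticated line"
    return
  fi

  # Assumption: route names appear as plain text on these lines.
  # -w treats a hyphen as a word boundary, so "wiki" also matches "wiki-staging".
  for route in "$@"; do
    printf '%s\n' "$auth" | grep -wF -- "$route" > /dev/null || echo "missing route: $route"
  done
}

# Hypothetical helper: read `kubectl get pods --no-headers` output on stdin
# and print the name of each pod whose READY column isn't 2/2.
unready_pods() {
  awk '$2 != "2/2" { print $1 }'
}
```

For example, run `docker compose logs tunnel-client | check_connection wiki tickets`, where `wiki` and `tickets` stand in for your own route names. The sketch can’t tell an older `at capacity` line from a current one, so follow the `at capacity` case above unless it’s an older line from a Helm pod that shows `2/2`.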

The `relay authenticated` lines don’t prove that the connection is still open or that the domain and certificate are correct. When a server has a connector, [test the tunnel with a tool call](https://platform.claude.com/docs/en/agents-and-tools/mcp-tunnels/claude-enterprise/check-a-tunnel#test-the-tunnel-with-a-tool-call).

## Test the tunnel with a tool call

Ask a member of your organization to make the test call. The member finds the connector in their connector settings in claude.ai and clicks **Connect** to sign in, as [Add a connector by URL](https://claude.com/docs/connectors/custom/add-unlisted#add-a-connector-by-url) describes. The member then asks Claude to use one of the connector’s tools.

Run the following command within 2 minutes of the call, because it reads only the last 2 minutes of the proxy’s log.

<Tabs>
  <Tab title="Helm">
    ```bash
    kubectl -n mcp-tunnel logs -l app.kubernetes.io/component=gateway \
      -c mcp-proxy --prefix --tail=-1 --since=2m | grep "request completed"
    ```
  </Tab>

  <Tab title="Docker Compose">
    ```bash
    docker compose logs --since 2m mcp-proxy | grep "request completed"
    ```
  </Tab>
</Tabs>

Find the line with the connector’s hostname in `request_host`. The `status` field on that line holds the HTTP status code of your MCP server’s response:

* **`200` or `202` at the time of the request:** The tunnel works.
* **`401` before sign-in:** This is normal.
* **No line or another status for the call:** [Find where the request failed](https://platform.claude.com/docs/en/agents-and-tools/mcp-tunnels/claude-enterprise/check-a-tunnel#find-where-a-request-failed).

If the tunnel runs on several clusters or hosts, read the log on each one and repeat the call until every one shows a new line. If your procedure names the install to test, check only that install.
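
For several Helm clusters, a loop over `kubectl` contexts can show which installs have handled a call. This is a minimal sketch that assumes one context per cluster and the default install name. `calls_per_cluster` is a hypothetical name.

```bash
# Hypothetical helper: count recent completed requests for one hostname on each cluster.
# Assumptions: one kubectl context per cluster, and the default name mcp-tunnel.
# Usage: calls_per_cluster <connector hostname> <context>...
calls_per_cluster() {
  local host="$1" context count
  shift
  for context in "$@"; do
    # grep -c prints 0 and exits nonzero when nothing matches.
    count=$(kubectl --context "$context" -n mcp-tunnel logs \
      -l app.kubernetes.io/component=gateway -c mcp-proxy --prefix --tail=-1 --since=2m |
      grep "request completed" | grep -cF -- "$host" || true)
    echo "$context: $count"
  done
}
```

For example, run `calls_per_cluster wiki.example.com cluster-a cluster-b` with your own hostname and context names. A count of `0` means that cluster logged no call to the hostname in the last 2 minutes.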

## Find where a request failed

Read the last 15 minutes of the tunnel client’s and the proxy’s logs.

<Tabs>
  <Tab title="Helm">
    ```bash
    kubectl -n mcp-tunnel logs -l app.kubernetes.io/component=gateway -c tunnel-client --prefix --tail=-1 --since=15m
    kubectl -n mcp-tunnel logs -l app.kubernetes.io/component=gateway -c mcp-proxy --prefix --tail=-1 --since=15m
    ```
  </Tab>

  <Tab title="Docker Compose">
    ```bash
    docker compose logs --since 15m tunnel-client
    docker compose logs --since 15m mcp-proxy
    ```
  </Tab>
</Tabs>

Then check each point of failure in order:

<Steps>
  <Step title="Check the tunnel client’s connection to Anthropic">
    * **Helm:** [Check that each pod is Ready](https://platform.claude.com/docs/en/agents-and-tools/mcp-tunnels/claude-enterprise/check-a-tunnel#check-the-connection), which requires at least one connection.
    * **Docker Compose:** Run the `doctor` command in [The tunnel client never connects](https://platform.claude.com/docs/en/agents-and-tools/mcp-tunnels/claude-enterprise/troubleshooting#the-tunnel-client-never-connects), and follow the case for its result, even if it passes.
  </Step>

  <Step title="Check the TLS handshake between Anthropic and the proxy">
    When the handshake fails, the proxy logs [`tls handshake failed`](https://platform.claude.com/docs/en/agents-and-tools/mcp-tunnels/claude-enterprise/troubleshooting#proxy-logs-tls-handshake-failed) or [`refused inner TLS handshake`](https://platform.claude.com/docs/en/agents-and-tools/mcp-tunnels/claude-enterprise/troubleshooting#proxy-logs-refused-inner-tls-handshake).
  </Step>

  <Step title="Check the proxy’s routing to your MCP server">
    The proxy logs either `request completed` with your server’s status or one of the [Proxy errors](https://platform.claude.com/docs/en/agents-and-tools/mcp-tunnels/claude-enterprise/troubleshooting#routes-and-certificates), which cover `421` and redirects. A `404` can mean a wrong path in the connector URL.
  </Step>
</Steps>
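
The handshake and routing steps both read the proxy’s log, so labeling each line can show which step a request reached. This is a minimal sketch that matches only the messages named in those steps. `label_proxy_log` and its labels are hypothetical names.

```bash
# Hypothetical helper: read the proxy's log on stdin and prefix each line with a label.
# Lines that match neither pattern, including other proxy errors, are labeled "other".
label_proxy_log() {
  awk '
    /tls handshake failed|refused inner TLS handshake/ { print "handshake: " $0; next }
    /request completed/                                { print "routing: " $0; next }
                                                       { print "other: " $0 }
  '
}
```

For example, run `docker compose logs --since 15m mcp-proxy | label_proxy_log`. Read the `other` lines too, because they can hold a proxy error.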

If the logs show nothing for the request, complete the organization, certificate, and route checks in [Adding the connector fails, or no tools appear](https://platform.claude.com/docs/en/agents-and-tools/mcp-tunnels/claude-enterprise/troubleshooting#connector-fails).

## Print the CA fingerprint

On a release before 3.0.0, ask your Anthropic account team for the fingerprint of the certificate authority (CA), and don’t revoke any certificate until you have it.

<Warning>
  When a CA is revoked, requests fail immediately on any install that still uses it, until an Owner adds it again or you replace it.
</Warning>

Print the fingerprint for each install before you ask an Owner (Owner or Primary Owner) to revoke a CA. The 64 hexadecimal characters identify which CA under **Certificates** on the tunnel’s page belongs to the install. If you use your own server certificate, follow the **Your own server certificate** tab, whichever way you deployed.

<Tabs>
  <Tab title="Helm">
    ```bash
    kubectl -n mcp-tunnel get secret mcp-tunnel -o jsonpath='{.data.ca\.crt}' | base64 -d |
      openssl x509 -noout -fingerprint -sha256 | cut -d= -f2 | tr -d : | tr A-F a-f
    ```
  </Tab>

  <Tab title="Docker Compose">
    Run this command in the deployment directory (on the [first host](https://platform.claude.com/docs/en/agents-and-tools/mcp-tunnels/claude-enterprise/several-installs#first-host) if you added hosts).

    ```bash
    sudo cat data/ca.crt | openssl x509 -noout -fingerprint -sha256 | cut -d= -f2 | tr -d : | tr A-F a-f
    ```
  </Tab>

  <Tab title="Your own server certificate">
    Use the `ca.crt` of the CA that signed this install’s deployed `tls.crt`, which might not be your newest CA.

    From the directory that holds `ca.crt`, print its SHA-256 fingerprint.

    ```bash
    openssl x509 -in ca.crt -noout -fingerprint -sha256 | cut -d= -f2 | tr -d : | tr A-F a-f
    ```
  </Tab>
</Tabs>
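
If you use your own server certificate and have more than one CA file, you can test which one signed the deployed `tls.crt`. This is a minimal sketch that assumes OpenSSL 1.1.0 or later and a CA that signed `tls.crt` directly. `find_signing_ca` is a hypothetical name.

```bash
# Hypothetical helper: print the path and SHA-256 fingerprint of each CA that verifies the certificate.
# Assumptions: OpenSSL 1.1.0 or later, and the CA signed the certificate directly.
# Usage: find_signing_ca <tls.crt> <candidate CA file>...
find_signing_ca() {
  local cert="$1" ca
  shift
  for ca in "$@"; do
    # -trusted trusts only this file, -partial_chain accepts an intermediate CA,
    # and -no_check_time ignores expiry because only the signer matters here.
    if openssl verify -trusted "$ca" -partial_chain -no_check_time "$cert" > /dev/null 2>&1; then
      printf '%s ' "$ca"
      openssl x509 -in "$ca" -noout -fingerprint -sha256 | cut -d= -f2 | tr -d : | tr A-F a-f
    fi
  done
}
```

For example, run `find_signing_ca tls.crt old/ca.crt new/ca.crt` with your own paths. No output means that none of the files verified the certificate.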

## Reference

<CardGroup cols={2}>
  <Card title="Configuration" icon="settings" href="https://platform.claude.com/docs/en/agents-and-tools/mcp-tunnels/claude-enterprise/configuration">
    Proxy settings and chart values.
  </Card>

  <Card title="Setup repairs" icon="tool" href="https://platform.claude.com/docs/en/agents-and-tools/mcp-tunnels/claude-enterprise/repairs">
    Run setup again or revoke an unused CA.
  </Card>
</CardGroup>