---
title: MCP tunnels on several clusters or hosts in Claude Enterprise
url: https://platform.claude.com/docs/en/agents-and-tools/mcp-tunnels/claude-enterprise/several-installs
description: Serve one tunnel from more than one cluster or host, and add or remove an install.
---

One tunnel can run on several clusters or hosts, each with its own install of the [tunnel stack](https://platform.claude.com/docs/en/agents-and-tools/mcp-tunnels/claude-enterprise/overview#how-it-works).

## When to use several clusters or hosts

Use several clusters or hosts when you:

* Want the tunnel to keep serving when one cluster or host stops
* Need to move the tunnel by adding an install and then removing the old one

If you already have a research preview tunnel in claude.ai, first read [Upgrading from research preview](https://platform.claude.com/docs/en/agents-and-tools/mcp-tunnels/claude-enterprise/migration#upgrading-from-research-preview). You can recognize such a tunnel by its page, which shows a **Beta** badge or **Beta token**, or has no **Connect tokens** section.

## How several installs work

With several installs, a request can arrive at any of them, because any connected tunnel client can receive it. As a result, each install needs the same routes, and each MCP server must accept a request for a session that started through another install.

On Docker Compose, the first host is the one that you set up first. It is the host that ran the setup component, unless you use your own server certificate. Each host that you add later (an added host) uses the first host’s server certificate and certificate authority (CA).
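
One way to spot hosts whose copies of `config/` have drifted apart is to compare a digest of each host’s `config/` directory. This minimal sketch assumes that `sha256sum` is available. The `config_digest` function is a hypothetical helper, not part of the tunnel stack.

```bash
# Hypothetical helper: print one digest for all regular files under a directory.
config_digest() {
  (
    cd "$1" &&
      find . -type f -exec sha256sum {} + | # hash each file with its relative path
      LC_ALL=C sort -k 2 |                  # sort by path so the order is stable
      sha256sum | cut -d ' ' -f 1           # hash the list and keep only the digest
  )
}
```

Run `config_digest config` in the deployment directory of each host. Different output means that at least one file name or file content differs.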

## Add a cluster

Read the [best practices for several installs](https://platform.claude.com/docs/en/agents-and-tools/mcp-tunnels/claude-enterprise/several-installs#best-practices), then deploy the Helm chart:

<Steps>
  <Step title="Meet the prerequisites">
    Meet the [Helm prerequisites](https://platform.claude.com/docs/en/agents-and-tools/mcp-tunnels/claude-enterprise/setup#prerequisites), including the new cluster’s IP allowlist entry and outbound connections.
  </Step>

  <Step title="Choose the replica counts">
    Choose `gateway.replicaCount` (2 by default) for each cluster so that all installs together run at most three tunnel clients. Each pod or Docker Compose host counts as one. [Apply the change](https://platform.claude.com/docs/en/agents-and-tools/mcp-tunnels/claude-enterprise/apply-a-change#apply-a-change) in each existing cluster whose count changes.
  </Step>

  <Step title="Follow the Helm setup">
    From a new directory, follow the [Helm setup](https://platform.claude.com/docs/en/agents-and-tools/mcp-tunnels/claude-enterprise/setup) from start to finish, with the replica count from step 2. That page marks each step that differs when you add an install to an existing tunnel.
  </Step>
</Steps>
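
The replica counts in step 2 are a sum across installs. This minimal sketch adds them up against the limit of three tunnel clients. The `check_tunnel_clients` function is a hypothetical helper: pass it `gateway.replicaCount` for each cluster and `1` for each Docker Compose host.

```bash
# Hypothetical helper: add up the tunnel clients and fail above the limit of three.
check_tunnel_clients() {
  local total=0 count
  for count in "$@"; do
    total=$((total + count))
  done
  echo "tunnel clients: $total of 3"
  [ "$total" -le 3 ]
}

# Two clusters at the default of 2 total 4, which is over the limit.
check_tunnel_clients 2 2 || echo "lower a replica count"

# Two replicas in one cluster and one in the other total 3, which fits.
check_tunnel_clients 2 1
```

Two clusters at the default count don’t fit, so at least one of them needs a lower `gateway.replicaCount`.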

## Add a host

An added Docker Compose host runs one tunnel client. Run at most three tunnel clients across all installs, as the [tunnel limits](https://platform.claude.com/docs/en/agents-and-tools/mcp-tunnels/claude-enterprise/limits#tunnel-limits) explain. Meet the [Docker Compose prerequisites](https://platform.claude.com/docs/en/agents-and-tools/mcp-tunnels/claude-enterprise/setup-docker-compose#prerequisites), including the host’s IP allowlist entry and outbound connections.

Then follow these steps on the new host. Don’t run setup or schedule renewal there.

<Steps>
  <Step title="Prepare the deployment directory">
    Use the values from the first host’s `.env` file.

    <Warning>
      If the host already runs a tunnel stack from a directory named `mcp-tunnel`, use another [install name](https://platform.claude.com/docs/en/agents-and-tools/mcp-tunnels/claude-enterprise/configuration#use-another-name). The same name replaces that stack’s containers and can overwrite its files.
    </Warning>

    Create the directory and its `.env` file with your tunnel ID, tunnel domain, and image digests.

    ```bash
    mkdir -p mcp-tunnel/config && cd mcp-tunnel
    cat > .env <<'EOF'
    TUNNEL_ID=tnl_01...
    TUNNEL_DOMAIN=abc123.tunnel.anthropic.com
    PROXY_IMAGE=us-docker.pkg.dev/anthropic-public-registry/images/tunnel-gateway@<gateway-digest>
    TUNNEL_CLIENT_IMAGE=us-docker.pkg.dev/anthropic-public-registry/images/tunnel-client@<client-digest>
    EOF
    sudo install -d -m 0700 -o 65532 -g 65532 data
    ```
  </Step>

  <Step title="Copy the first host’s files">
    Copy `docker-compose.yaml`, `config/`, `data/tls.crt`, and `data/tls.key` from the first host to the same paths in this host’s deployment directory.
  </Step>

  <Step title="Protect the TLS files">
    Give both TLS files owner `65532` and mode `0600`. Delete any transfer copy.
  </Step>

  <Step title="Store a connect token">
    Ask an Owner (a member with the Owner or Primary Owner role) for a connect token named for this host.

    From the deployment directory, store the connect token in `data/connect-token`.

    ```bash
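    (
      # Clear any earlier value, then read the token without echoing it.
      unset TOKEN
      sudo -v && printf 'Connect token: ' && read -rs TOKEN; echo
      # Write the file only if the token isn't empty.
      [ -n "$TOKEN" ] && printf %s "$TOKEN" |
        sudo install -m 0400 -o 65532 -g 65532 /dev/stdin data/connect-token &&
        sudo ls -l data/connect-token
    )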
    ```

    Check that the listing shows the current time and a size above zero.
  </Step>

  <Step title="Start the stack">
    Run `docker compose up -d` and [check the connection](https://platform.claude.com/docs/en/agents-and-tools/mcp-tunnels/claude-enterprise/check-a-tunnel#check-the-connection).

    [Test the tunnel with a tool call](https://platform.claude.com/docs/en/agents-and-tools/mcp-tunnels/claude-enterprise/check-a-tunnel#test-the-tunnel-with-a-tool-call). Because another install can receive the call, repeat the test until this host’s `mcp-proxy` log shows `request completed` with status `200` or `202`.
  </Step>
</Steps>
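
The step that protects the TLS files can be sketched as follows, assuming that you transferred both files to a temporary directory on this host. The `install_tls_files` function and the `SUDO`, `TLS_UID`, and `TLS_GID` variables are hypothetical. The group `65532` is also an assumption, chosen to match the connect token command.

```bash
# Hypothetical helper: install the transferred TLS files, then delete the copies.
# Usage: install_tls_files <transfer directory> <data directory>
# Set SUDO to an empty value if you don't need sudo.
install_tls_files() {
  local from=$1 to=$2 file
  # Check both files first, so that an incomplete transfer changes nothing.
  for file in tls.crt tls.key; do
    [ -s "$from/$file" ] || { echo "missing or empty: $from/$file" >&2; return 1; }
  done
  # Assumption: group 65532, the same as for the connect token.
  for file in tls.crt tls.key; do
    ${SUDO-sudo} install -m 0600 -o "${TLS_UID:-65532}" -g "${TLS_GID:-65532}" \
      "$from/$file" "$to/$file" || return 1
  done
  rm -- "$from/tls.crt" "$from/tls.key"
}
```

For example, run `install_tls_files ~/tls-transfer data` from the deployment directory, where `~/tls-transfer` is a placeholder. The function deletes only the copies on this host, so delete any transfer copy on the first host yourself.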

From now on, [copy each new certificate](https://platform.claude.com/docs/en/agents-and-tools/mcp-tunnels/claude-enterprise/several-installs#copy-a-new-certificate) to this host.

## Copy a new certificate to added hosts

When setup issues the server certificate, only the first host renews it (about every 60 days). Requests fail when a copy expires, so alert on each host’s [certificate expiry date](https://platform.claude.com/docs/en/agents-and-tools/mcp-tunnels/claude-enterprise/maintain#renew-the-server-certificate). After each renewal or new CA, update one added host at a time:

<Steps>
  <Step title="Copy the TLS files">
    Copy `data/tls.crt` and `data/tls.key` from the first host.
  </Step>

  <Step title="Protect the TLS files">
    Give both TLS files owner `65532` and mode `0600`. Delete any transfer copy.
  </Step>

  <Step title="Load the new files">
    [Create both containers again](https://platform.claude.com/docs/en/agents-and-tools/mcp-tunnels/claude-enterprise/apply-a-change#apply-a-change), because a running proxy doesn’t see a file that `mv` or `install` replaced.
  </Step>
</Steps>
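
Before you load the new files, you can check that the certificate and key belong together, which catches a copy that replaced only one of them. This minimal sketch assumes PEM files, an unencrypted key, and an installed `openssl`. The `tls_pair_matches` function and the `SUDO` variable are hypothetical.

```bash
# Hypothetical helper: succeed only if tls.crt and tls.key hold the same public key.
# Assumption: both files are PEM and the key has no passphrase.
# Set SUDO to an empty value if you don't need sudo.
tls_pair_matches() {
  local dir=$1 from_crt from_key
  from_crt=$(${SUDO-sudo} openssl x509 -noout -pubkey -in "$dir/tls.crt") || return 1
  from_key=$(${SUDO-sudo} openssl pkey -pubout -in "$dir/tls.key") || return 1
  [ "$from_crt" = "$from_key" ]
}
```

For example, run `tls_pair_matches data && echo "pair matches"` from the deployment directory.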

If you issue the server certificate yourself, [renew your server certificate](https://platform.claude.com/docs/en/agents-and-tools/mcp-tunnels/claude-enterprise/manage-your-certificates#renew-your-server-certificate) on each host.
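
An expiry alert on each host can start from a check like this minimal sketch, which assumes a PEM certificate and an installed `openssl`. The `cert_valid_for` function and the `SUDO` variable are hypothetical.

```bash
# Hypothetical helper: succeed only if the certificate is still valid in <days> days.
# Usage: cert_valid_for <certificate file> <days>
# It also fails if openssl can't read the file.
# Set SUDO to an empty value if you don't need sudo.
cert_valid_for() {
  # -checkend takes seconds, and a day has 86400 of them.
  ${SUDO-sudo} openssl x509 -noout -checkend "$(($2 * 86400))" -in "$1" > /dev/null
}
```

For example, `cert_valid_for data/tls.crt 14 || echo "check the certificate on $(hostname)"` prints a message in the last 14 days. That threshold is only an illustration, so choose one that leaves you time to copy the files.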

## Remove one cluster or host

If this is the tunnel’s last install, [remove the tunnel](https://platform.claude.com/docs/en/agents-and-tools/mcp-tunnels/claude-enterprise/remove-a-tunnel) instead. Otherwise, follow these steps to remove one install and leave the tunnel and its connectors in place.

Unless a step says otherwise, these rules apply:

* **Helm:** Commands use `values.yaml` and the name `mcp-tunnel`.
* **Docker Compose:** Commands run in the install’s deployment directory.
* **An install with [another install name](https://platform.claude.com/docs/en/agents-and-tools/mcp-tunnels/claude-enterprise/configuration#use-another-name):** Use that name in place of `mcp-tunnel` in each of its steps and commands, including on linked pages.
* **Argo CD or `kubectl apply` (including Kustomize):** Follow the Helm instructions wherever your tool has none of its own.
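
On Helm, small wrappers can pin each command to one install’s cluster context and name. This minimal sketch assumes that the namespace matches the install name, as it does in the commands on this page. The context `cluster-b`, both variables, and the `k` and `h` functions are hypothetical.

```bash
# Hypothetical values: set them for the install that you're working on.
INSTALL_CONTEXT=cluster-b
INSTALL_NAME=mcp-tunnel

# Hypothetical wrappers. Assumption: the namespace matches the install name.
k() { kubectl --context "$INSTALL_CONTEXT" -n "$INSTALL_NAME" "$@"; }
h() { helm --kube-context "$INSTALL_CONTEXT" -n "$INSTALL_NAME" "$@"; }
```

For example, `k get pods` lists that install’s pods, whichever context is current. The wrappers don’t change names inside a command, so still use the install name there, as in `h uninstall "$INSTALL_NAME"`.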

<Steps>
  <Step title="Find out which installs share the CA">
    [Print the CA fingerprint](https://platform.claude.com/docs/en/agents-and-tools/mcp-tunnels/claude-enterprise/check-a-tunnel#print-the-ca-fingerprint) of each install of the tunnel, including stopped ones and any that share a cluster or host. Use each install’s own name and cluster context on Helm or its own deployment directory on Docker Compose. An added host uses its first host’s CA.

    Record each install’s fingerprint. Two cases differ:

    * **An added host:** Record each fingerprint of the first host whose certificate it uses.
    * **An install partway through a CA replacement:** Use the old CA’s fingerprint from your records and any new one that the command prints.

    Also record any CA that is still served in either of two cases: after a return to the old CA, or by an install for which the command prints nothing. The step **Add an old CA that is still served** in [Revoke an unused certificate](https://platform.claude.com/docs/en/agents-and-tools/mcp-tunnels/claude-enterprise/repairs#revoke-an-unused-certificate) describes both cases.
  </Step>

  <Step title="Move the CA if added hosts stay">
    Skip this step unless you’re removing a first host and keeping added hosts that use its certificate.

    To make an added host the new first host, copy everything in the first host’s `data/` except `connect-token` to it, keeping the same owner and mode. Delete any transfer copy, but keep your [backup of `data/`](https://platform.claude.com/docs/en/agents-and-tools/mcp-tunnels/claude-enterprise/setup-docker-compose#protect-the-data-directory).

    Then, move the [daily renewal](https://platform.claude.com/docs/en/agents-and-tools/mcp-tunnels/claude-enterprise/setup-docker-compose#schedule-certificate-renewal) to that host. Finally, [create both containers again](https://platform.claude.com/docs/en/agents-and-tools/mcp-tunnels/claude-enterprise/apply-a-change#apply-a-change) there.
  </Step>

  <Step title="Test a remaining install">
    Skip this test only if calls already fail on every install. Repeat the test until the `mcp-proxy` log of a remaining install shows `request completed` with status `200` or `202`. Run this step’s log command with that install’s own cluster context, name, and directory.

    Test the tunnel with a member of your organization. The member finds the connector in their connector settings in claude.ai and clicks **Connect** to sign in, as [Add a connector by URL](https://claude.com/docs/connectors/custom/add-unlisted#add-a-connector-by-url) describes. Then, the member asks Claude to use one of the connector’s tools.

    Within 2 minutes of the call, run the following command.

    <Tabs>
      <Tab title="Helm">
        ```bash
        kubectl -n mcp-tunnel logs -l app.kubernetes.io/component=gateway \
          -c mcp-proxy --prefix --tail=-1 --since=2m | grep "request completed"
        ```
      </Tab>

      <Tab title="Docker Compose">
        ```bash
        docker compose logs --since 2m mcp-proxy | grep "request completed"
        ```
      </Tab>
    </Tabs>

    Find the line with the connector’s hostname in `request_host`. The `status` value on that line is your MCP server’s response status:

    * **`200` or `202` at the time of the request:** The tunnel works.
    * **`401` before sign-in:** This is normal.
    * **No line or another status for the call:** [Find where the request failed](https://platform.claude.com/docs/en/agents-and-tools/mcp-tunnels/claude-enterprise/check-a-tunnel#find-where-a-request-failed).

    With several clusters or hosts, read the log on each, and repeat the call until each one shows a new line, unless your procedure names the install to test.
  </Step>

  <Step title="Stop the departing install">
    Use the install’s own cluster context, name, and directory.

    <Tabs>
      <Tab title="Helm">
        On Argo CD, turn off automated sync first. On Argo CD or `kubectl apply`, leave out `helm uninstall` and the `&&` before it.

        ```bash
        kubectl -n mcp-tunnel scale deployment/mcp-tunnel --replicas=0
        kubectl -n mcp-tunnel wait --for=delete pod --timeout=330s \
          -l app.kubernetes.io/instance=mcp-tunnel,app.kubernetes.io/component=gateway &&
          helm uninstall mcp-tunnel -n mcp-tunnel
        ```

        If the wait times out, check `kubectl -n mcp-tunnel get pods` for a stuck pod before you run the commands again.

        Without `helm uninstall`, finish the removal when the pods are gone:

        * **Argo CD:** Delete this install’s Application.
        * **`kubectl apply`:** Delete the resources in this install’s manifests from the cluster.
      </Tab>

      <Tab title="Docker Compose">
        Stop the tunnel client and remove the containers.

        ```bash
        docker compose stop tunnel-client && docker compose down
        ```

        Remove any [daily renewal](https://platform.claude.com/docs/en/agents-and-tools/mcp-tunnels/claude-enterprise/setup-docker-compose#schedule-certificate-renewal) of this install from the host’s schedule.

        If `docker compose ls -a` shows other projects from this directory, repeat the stop command for each with `-p <name>` after both uses of `docker compose`.
      </Tab>
    </Tabs>
  </Step>

  <Step title="Revoke its tokens">
    If another install shares the connect token, keep that token until you replace it after the last step.

    Ask an Owner to revoke this install’s own connect token and any setup token that it received. The Owner finds them by name on the tunnel’s page.
  </Step>

  <Step title="Revoke its CA if nothing else uses it">
    <Warning>
      When a CA is revoked, requests fail immediately on any install that still uses it, until an Owner adds it again or you replace it.
    </Warning>

    Keep each CA whose fingerprint you recorded for a remaining install or added host. Also keep any new CA that one of them still has to move to. Give the Owner the departing install’s other fingerprints to match and revoke under **Certificates**.
  </Step>

  <Step title="Delete its credentials">
    Work on the departing install only. If you moved the CA, check that it’s on the new first host before you delete `data/`.

    Delete the credentials so that a new install doesn’t use the CA again. Use the install’s own cluster context, name, and directory.

    <Tabs>
      <Tab title="Helm">
        With `kubectl -n mcp-tunnel get secrets`, find the `mcp-tunnel` Secret and each one that you created for a token, a CA, or a certificate.

        | Secret | What it holds |
        | ----- | ----- |
        | `mcp-tunnel` | CA and server certificate, stored by setup |
        | `tunnel-connect` | Connect token |
        | `tunnel-setup` | Setup token |
        | `tunnel-ca` | Your own CA |
        | `tunnel-tls` | Your own server certificate |

        Change the `delete secret` command to name each Secret that you found. The names can differ from the table, because a name changes when you replace a connect token or your own CA.

        ```bash
        kubectl -n mcp-tunnel delete secret mcp-tunnel tunnel-connect
        kubectl -n mcp-tunnel get pods,secrets
        ```

        Check that the list shows nothing from this install, apart from any renewal pods that stay on Argo CD. If a failed setup Job or its pods remain, remove the Job and its objects.

        ```bash
        kubectl delete job,sa,role,rolebinding,netpol -n mcp-tunnel \
          --field-selector metadata.name=mcp-tunnel-setup
        ```

        With Argo CD, if an object stays, remove its `argocd.argoproj.io/hook-finalizer` finalizer, for example with `kubectl edit`.
      </Tab>

      <Tab title="Docker Compose">
        Delete `data/` by its full path, so that you don’t delete another directory with that name.

        ```bash
        sudo rm -r /path/to/mcp-tunnel/data
        ```
      </Tab>
    </Tabs>

    When no install uses the CA, delete any backup of these credentials.
  </Step>
</Steps>
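
The copy in **Move the CA if added hosts stay** can be sketched with an archive that leaves out `connect-token` and keeps each owner and mode. This minimal sketch assumes GNU `tar`. The `pack_data` and `unpack_data` functions and the `SUDO` variable are hypothetical.

```bash
# Hypothetical helpers. Assumption: GNU tar.
# Set SUDO to an empty value if you don't need sudo.

# Write an archive of the directory, without connect-token, to standard output.
pack_data() {
  ${SUDO-sudo} tar -C "$1" --numeric-owner --exclude=./connect-token -cf - .
}

# Extract an archive from standard input. -p keeps the modes, and
# GNU tar restores the owners when it runs as root.
unpack_data() {
  ${SUDO-sudo} tar -C "$1" --numeric-owner -xpf -
}
```

For example, run `(umask 077 && pack_data data > ~/tunnel-data.tar)` on the first host, transfer the archive, and run `unpack_data data < ~/tunnel-data.tar` on the added host. The archive name is a placeholder. The archive is a transfer copy, so delete it on both hosts.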

If another install shares the connect token, finish by [replacing the connect token](https://platform.claude.com/docs/en/agents-and-tools/mcp-tunnels/claude-enterprise/replace-a-connect-token) there.
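
The choice in **Revoke its CA if nothing else uses it** is a set difference: the departing install’s fingerprints minus every fingerprint to keep. This minimal sketch assumes two text files with one fingerprint on each line. The `cas_to_revoke` function and both files are hypothetical.

```bash
# Hypothetical helper: print the departing fingerprints that aren't in the keep list.
# Usage: cas_to_revoke <keep file> <departing file>
# Assumption: one fingerprint on each line.
cas_to_revoke() {
  # An empty keep list would print every CA, so treat it as an error.
  grep -q '[^[:space:]]' "$1" || { echo "keep list is empty: $1" >&2; return 1; }
  awk '
    # Compare without case, colons, or whitespace.
    { key = toupper($0); gsub(/[ \t\r:]/, "", key) }
    key == "" { next }
    NR == FNR { keep[key] = 1; next }        # first file: remember what to keep
    !(key in keep) && !seen[key]++ { print } # second file: print the rest once
  ' "$1" "$2"
}
```

The output is only as complete as your keep list, so include each CA that you recorded for a remaining install or added host, and any new CA that one of them still has to move to.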

## Best practices

* **Connect tokens:** Give each install its own, so that revoking one keeps the others connected.
* **CAs:** Each install with a setup token adds a CA, and a tunnel holds at most two, so two such installs reach the limit. To keep room for a CA replacement, share [your own CA](https://platform.claude.com/docs/en/agents-and-tools/mcp-tunnels/claude-enterprise/certificates#choose-who-creates-the-certificates) between clusters.
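
To find Docker Compose hosts that share a connect token without printing it, you can compare hashes. This minimal sketch assumes that `sha256sum` is available and that each file holds only the token. The `token_hash` and `find_shared_tokens` functions and the `SUDO` variable are hypothetical.

```bash
# Hypothetical helper: print "<hash> <label>" for one connect token file.
# Usage: token_hash <label without spaces> <token file>
# Set SUDO to an empty value if you don't need sudo.
token_hash() {
  local line
  line=$(${SUDO-sudo} sha256sum "$2") || return 1
  printf '%s %s\n' "${line%% *}" "$1"
}

# Hypothetical helper: read token_hash lines and print the labels that share a hash.
find_shared_tokens() {
  awk '
    { count[$1]++; labels[$1] = labels[$1] " " $2 }
    END { for (hash in count) if (count[hash] > 1) print "shared by:" labels[hash] }
  '
}
```

Run `token_hash "$(hostname)" data/connect-token` on each host, collect the lines in one file, and pass that file to `find_shared_tokens` on standard input. No output means that all the collected hashes differ.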

## Reference

<CardGroup cols={2}>
  <Card title="Configuration" icon="settings" href="https://platform.claude.com/docs/en/agents-and-tools/mcp-tunnels/claude-enterprise/configuration">
    Proxy settings and chart values.
  </Card>

  <Card title="Limits and credentials" icon="list" href="https://platform.claude.com/docs/en/agents-and-tools/mcp-tunnels/claude-enterprise/limits">
    Credential lifetimes and maximums.
  </Card>
</CardGroup>