---
title: Remove an MCP tunnel in Claude Enterprise
url: https://platform.claude.com/docs/en/agents-and-tools/mcp-tunnels/claude-enterprise/remove-a-tunnel
description: Remove a tunnel's connectors, stop its stack, archive it, and delete its credentials.
---

Until you remove a tunnel, its [tunnel stack](https://platform.claude.com/docs/en/agents-and-tools/mcp-tunnels/claude-enterprise/overview#how-it-works) keeps running, and its tokens and certificate authority (CA) stay on your cluster or host.

Removal is permanent. An Owner (Owner or Primary Owner) completes the steps in claude.ai, and you run the commands on every install of the stack. Finish each step before you start the next.

If you suspect a compromise, [respond to a compromised MCP tunnel](https://platform.claude.com/docs/en/agents-and-tools/mcp-tunnels/claude-enterprise/respond-to-a-compromise) instead. If another cluster or host keeps serving the tunnel, [remove one cluster or host](https://platform.claude.com/docs/en/agents-and-tools/mcp-tunnels/claude-enterprise/several-installs#remove-one-cluster-or-host).

If you already have a research preview tunnel in claude.ai, first read [Upgrading from research preview](https://platform.claude.com/docs/en/agents-and-tools/mcp-tunnels/claude-enterprise/migration#upgrading-from-research-preview). The page for such a tunnel shows a **Beta** badge or **Beta token**, or has no **Connect tokens** section.

## Remove the tunnel

Unless a step says otherwise, these rules apply:

* **Helm:** Commands use `values.yaml` and the name `mcp-tunnel`.
* **Docker Compose:** Commands run in the install’s deployment directory.
* **An install with [another install name](https://platform.claude.com/docs/en/agents-and-tools/mcp-tunnels/claude-enterprise/configuration#use-another-name):** Use that name in place of `mcp-tunnel` in each of its steps and commands, including on linked pages.
* **Argo CD or `kubectl apply` (including Kustomize):** Follow the Helm instructions wherever your tool has none of its own.
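
If you have several installs, it is easy to run a command against the wrong cluster or name. The following is a minimal sketch of one way to set both in one place. The `tunnel_kubectl` helper and the `prod-cluster` context are hypothetical, and the sketch assumes the namespace matches the install name, as it does in the commands on this page.

```bash
# Hypothetical values: replace them with this install's cluster context and name.
CONTEXT="prod-cluster"
INSTALL="mcp-tunnel"

# Hypothetical helper: runs kubectl against this install's context and namespace.
# Assumption: the namespace has the same name as the install.
tunnel_kubectl() {
  kubectl --context "$CONTEXT" -n "$INSTALL" "$@"
}
```

For example, `tunnel_kubectl get pods` lists this install’s pods regardless of your current context. Helm takes the context through `--kube-context` instead.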

<Steps>
  <Step title="Remove the connectors">
    In [**Organization settings > Connectors**](https://claude.ai/admin-settings/connectors), an Owner removes each custom connector that points at the tunnel domain.
  </Step>

  <Step title="Stop the tunnel stack">
    Stop every install, using each install’s own cluster context, name, and directory.

    <Tabs>
      <Tab title="Helm">
        On Argo CD, turn off automated sync first. On Argo CD or `kubectl apply`, leave out the `helm uninstall` line and the `&&` before it.

        ```bash
        # Scale to zero so the gateway pods shut down
        kubectl -n mcp-tunnel scale deployment/mcp-tunnel --replicas=0
        # Uninstall only after the gateway pods are gone
        kubectl -n mcp-tunnel wait --for=delete pod --timeout=330s \
          -l app.kubernetes.io/instance=mcp-tunnel,app.kubernetes.io/component=gateway &&
          helm uninstall mcp-tunnel -n mcp-tunnel
        ```

        If the wait times out, check `kubectl -n mcp-tunnel get pods` for a stuck pod before you run the commands again.
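
        To narrow that check to the pods the wait was watching, you could reuse its label selector. In this sketch, `show_stuck_pods` is a hypothetical helper, and it assumes the namespace matches the install name.

        ```bash
        # Hypothetical helper. Usage: show_stuck_pods INSTALL_NAME
        show_stuck_pods() {
          local name="$1"
          # Same labels as the wait command
          local selector="app.kubernetes.io/instance=$name,app.kubernetes.io/component=gateway"
          # List the remaining gateway pods and the node each one runs on
          kubectl -n "$name" get pods -l "$selector" -o wide
          # Show each remaining pod's status and recent events
          kubectl -n "$name" describe pods -l "$selector"
        }
        ```

        Run `show_stuck_pods mcp-tunnel`, then read the node and events for each pod that remains.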

        If you left out `helm uninstall`, finish the removal after the pods are gone:

        * **Argo CD:** Delete this install’s Application.
        * **`kubectl apply`:** Delete the resources in this install’s manifests from the cluster.
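
        The full sequence for these two tools might look like the following sketch. The function names and arguments are hypothetical. It assumes you are logged in with the `argocd` CLI, or that you still have the manifests you applied.

        ```bash
        # Hypothetical helper: scale to zero, then wait for the gateway pods to go.
        stop_gateway() {
          local name="$1"
          kubectl -n "$name" scale "deployment/$name" --replicas=0 &&
            kubectl -n "$name" wait --for=delete pod --timeout=330s \
              -l "app.kubernetes.io/instance=$name,app.kubernetes.io/component=gateway"
        }

        # Hypothetical helper. Usage: remove_argocd_install APPLICATION INSTALL_NAME
        # Assumption: the argocd CLI is logged in to the server that owns the Application.
        remove_argocd_install() {
          # Turn off automated sync first so Argo CD doesn't undo the scale-down
          argocd app set "$1" --sync-policy none &&
            stop_gateway "$2" &&
            argocd app delete "$1"
        }

        # Hypothetical helper. Usage: remove_applied_install MANIFESTS INSTALL_NAME
        # Assumption: MANIFESTS is the file or directory you passed to kubectl apply -f.
        remove_applied_install() {
          stop_gateway "$2" && kubectl -n "$2" delete -f "$1"
        }
        ```

        Each `&&` stops the sequence at the first failure, so nothing is deleted while pods remain. For Kustomize, use `delete -k` in place of `delete -f`.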
      </Tab>

      <Tab title="Docker Compose">
        Stop the tunnel client and remove the containers.

        ```bash
        docker compose stop tunnel-client && docker compose down
        ```

        Remove any [daily renewal](https://platform.claude.com/docs/en/agents-and-tools/mcp-tunnels/claude-enterprise/setup-docker-compose#schedule-certificate-renewal) of this install from the host’s schedule.
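
        If the host schedules renewal with cron (an assumption; your host might use another scheduler), a sketch like this one can help find the entry. The `find_renewal_entries` helper is hypothetical, and it assumes the entry mentions the deployment directory’s path.

        ```bash
        # Hypothetical helper. Usage: find_renewal_entries DEPLOYMENT_DIRECTORY
        # Assumption: renewal runs from your crontab or root's, and names the directory.
        find_renewal_entries() {
          # Print matching lines only; finding nothing is not treated as an error
          { crontab -l; sudo crontab -l; } 2>/dev/null | grep -F -- "$1" || true
        }
        ```

        The helper changes nothing. Review the matches, because a path can also match a longer one from another install, then delete this install’s line with `crontab -e` or `sudo crontab -e`.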

        If `docker compose ls -a` shows other projects from this directory, repeat the stop command for each one, adding `-p <name>` after both uses of `docker compose`.
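
        As a minimal sketch, a loop can repeat the command for each project. The `stop_projects` helper is hypothetical, and it assumes you run it in the deployment directory with names you copied from `docker compose ls -a`.

        ```bash
        # Hypothetical helper. Usage: stop_projects PROJECT...
        # Assumption: run from the install's deployment directory.
        stop_projects() {
          local project
          for project in "$@"; do
            # -p goes on both commands; stop at the first project that fails
            docker compose -p "$project" stop tunnel-client &&
              docker compose -p "$project" down || return 1
          done
        }
        ```

        For example, `stop_projects tunnel-old tunnel-test` stops two projects with those hypothetical names.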
      </Tab>
    </Tabs>
  </Step>

  <Step title="Archive the tunnel">
    <Warning>
      Archiving is permanent and disconnects the tunnel’s clusters and hosts.
    </Warning>

    To revoke the tokens and archive the tunnel, ask an Owner (Owner or Primary Owner) to open the tunnel’s page from [**Organization settings > Tunnels**](https://claude.ai/admin-settings/tunnels) in claude.ai and do the following:

    1. Under **Connect tokens** and **Setup tokens**, select **Revoke** in each token’s three-dot menu, because archiving doesn’t revoke tokens.
    2. Select **Archive** in the three-dot menu at the top of the page.
  </Step>

  <Step title="Delete the stored credentials">
    On every install, delete the credentials so that a new install doesn’t reuse the CA. Use each install’s own cluster context, name, and directory.

    <Tabs>
      <Tab title="Helm">
        With `kubectl -n mcp-tunnel get secrets`, find the `mcp-tunnel` Secret and each one that you created for a token, a CA, or a certificate.

        | Secret | What it holds |
        | ----- | ----- |
        | `mcp-tunnel` | CA and server certificate, stored by setup |
        | `tunnel-connect` | Connect token |
        | `tunnel-setup` | Setup token |
        | `tunnel-ca` | Your own CA |
        | `tunnel-tls` | Your own server certificate |
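
        One way to work through the list is to separate the names in the table from everything else in the namespace. This sketch deletes nothing. The `list_tunnel_secrets` helper and its `listed` and `review` labels are hypothetical, and it assumes the namespace matches the install name.

        ```bash
        # Hypothetical helper. Usage: list_tunnel_secrets INSTALL_NAME
        list_tunnel_secrets() {
          local name="$1" secret
          kubectl -n "$name" get secrets -o name | while read -r secret; do
            secret="${secret#secret/}"  # -o name prints secret/NAME
            case "$secret" in
              # Names from the table
              "$name" | tunnel-connect | tunnel-setup | tunnel-ca | tunnel-tls)
                echo "listed $secret" ;;
              # Anything else, including credentials stored under another name
              *)
                echo "review $secret" ;;
            esac
          done
        }
        ```

        Check each `review` line by hand, because it might be one of the Secrets you created under another name.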

        Change the `delete secret` command to name each Secret that you found. A Secret’s name changes when you replace a connect token or your own CA, so yours might not match the table.

        ```bash
        kubectl -n mcp-tunnel delete secret mcp-tunnel tunnel-connect
        kubectl -n mcp-tunnel get pods,secrets
        ```

        Check that the list shows nothing from this install, apart from any renewal pods that remain on an Argo CD install. If a failed setup Job or its pods remain, remove the Job and its objects.

        ```bash
        kubectl delete job,sa,role,rolebinding,netpol -n mcp-tunnel \
          --field-selector metadata.name=mcp-tunnel-setup
        ```

        With Argo CD, if an object remains after the delete, remove its `argocd.argoproj.io/hook-finalizer` finalizer, for example with `kubectl edit`.
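
        If you prefer not to open an editor, a JSON Patch can do the same job. This sketch swaps `kubectl patch` in for `kubectl edit` and removes only that finalizer. The `remove_hook_finalizer` helper is hypothetical, and it assumes the namespace matches the install name.

        ```bash
        # Hypothetical helper. Usage: remove_hook_finalizer INSTALL_NAME KIND/OBJECT
        remove_hook_finalizer() {
          local name="$1" object="$2" index=0 finalizer pointer ops
          local target="argocd.argoproj.io/hook-finalizer"
          # jsonpath prints the finalizers separated by spaces, in list order
          for finalizer in $(kubectl -n "$name" get "$object" \
            -o jsonpath='{.metadata.finalizers[*]}'); do
            if [ "$finalizer" = "$target" ]; then
              pointer="/metadata/finalizers/$index"
              # "test" makes the patch fail if the entry moved since it was read
              ops=$(printf '[{"op":"test","path":"%s","value":"%s"},{"op":"remove","path":"%s"}]' \
                "$pointer" "$target" "$pointer")
              kubectl -n "$name" patch "$object" --type=json -p "$ops"
              return
            fi
            index=$((index + 1))
          done
        }
        ```

        For example, run `remove_hook_finalizer mcp-tunnel job/mcp-tunnel-setup`. Removing the entry by index leaves any other finalizers in place.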
      </Tab>

      <Tab title="Docker Compose">
        Delete `data/` by its full path so that you don’t delete another directory with that name by mistake.

        ```bash
        sudo rm -r /path/to/mcp-tunnel/data
        ```
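
        If you script this step, you might enforce the full-path rule before anything is deleted. In this sketch, `delete_tunnel_data` is a hypothetical helper, and it assumes `data/` sits directly inside the deployment directory.

        ```bash
        # Hypothetical helper. Usage: delete_tunnel_data DEPLOYMENT_DIRECTORY
        # Assumption: data/ is directly inside the deployment directory.
        delete_tunnel_data() {
          local dir="${1%/}"  # drop one trailing slash
          # Reject empty, relative, and root paths
          case "$dir" in
            /?*) ;;
            *) echo "Give the deployment directory's full path." >&2; return 1 ;;
          esac
          if [ ! -d "$dir/data" ]; then
            echo "No data directory in $dir." >&2
            return 1
          fi
          sudo rm -r -- "$dir/data"
        }
        ```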
      </Tab>
    </Tabs>

    Once no install uses the CA, delete any backups of these credentials.
  </Step>
</Steps>

## Reference

<CardGroup cols={2}>
  <Card title="Configuration" icon="settings" href="https://platform.claude.com/docs/en/agents-and-tools/mcp-tunnels/claude-enterprise/configuration">
    Proxy settings and chart values.
  </Card>

  <Card title="Limits and credentials" icon="list" href="https://platform.claude.com/docs/en/agents-and-tools/mcp-tunnels/claude-enterprise/limits">
    Credential lifetimes and maximums.
  </Card>
</CardGroup>
