---
title: Add, check, and renew your own MCP tunnel certificates in Claude Enterprise
url: https://platform.claude.com/docs/en/agents-and-tools/mcp-tunnels/claude-enterprise/manage-your-certificates
description: Add a CA to an MCP tunnel, check and renew a server certificate, or change the certificate option.
---

These tasks are for [your own certificates](https://platform.claude.com/docs/en/agents-and-tools/mcp-tunnels/claude-enterprise/certificates). No job renews a server certificate that you issued, and requests fail when it expires.

When the setup component issues the server certificate, [check that renewal runs](https://platform.claude.com/docs/en/agents-and-tools/mcp-tunnels/claude-enterprise/maintain#renew-the-server-certificate) instead.

## Add a CA to the tunnel

Add your certificate authority (CA) before you deploy a certificate from it, because requests fail unless that CA is active on the tunnel.

You need OpenSSL 3, an Owner, and `ca.crt` from a CA that is dedicated to the tunnel and meets the [CA certificate requirements](https://platform.claude.com/docs/en/agents-and-tools/mcp-tunnels/claude-enterprise/certificate-requirements#ca-certificate-requirements). To add the CA, follow these steps:

<Steps>
  <Step title="Print the fingerprint">
    From the directory that holds `ca.crt`, print its SHA-256 fingerprint.

    ```bash
    openssl x509 -in ca.crt -noout -fingerprint -sha256 | cut -d= -f2 | tr -d : | tr A-F a-f
    ```
  </Step>

  <Step title="Have an Owner add the certificate">
    Send `ca.crt` to an Owner (Owner or Primary Owner), and keep the CA key secret. The Owner opens the tunnel’s page from [**Organization settings > Tunnels**](https://claude.ai/admin-settings/tunnels) in claude.ai and adds the file with **Add certificate**.
  </Step>

  <Step title="Compare the fingerprints">
    Have the Owner copy the full fingerprint from the row just added, and compare it with the one that you printed. If the fingerprints differ, the Owner revokes only that row and adds the file again, because revoking a CA in use makes requests fail.
  </Step>

  <Step title="Wait before you deploy">
    Wait 1 minute, because a new CA can take time to apply. Then, continue your task.
  </Step>
</Steps>
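
Two 64-character fingerprints are easy to misread, so you can compare them in the shell. This is a minimal sketch: `compare_fingerprint` is a hypothetical helper, and it assumes the copied value might contain colons, spaces, or uppercase letters.

```bash
# Hypothetical helper. Usage: compare_fingerprint CA_FILE COPIED_FINGERPRINT
compare_fingerprint() {
  local expected copied
  # Same pipeline as the "Print the fingerprint" step.
  expected=$(openssl x509 -in "$1" -noout -fingerprint -sha256 | cut -d= -f2 | tr -d : | tr A-F a-f)
  if [ -z "$expected" ]; then
    echo "could not read $1"
    return 2
  fi
  # Assumption: the copied value might differ only in separators and letter case.
  copied=$(printf '%s' "$2" | tr -d ': \n' | tr A-F a-f)
  if [ "$expected" = "$copied" ]; then
    echo "fingerprints match"
  else
    echo "fingerprints differ"
    return 1
  fi
}
```

Pass `ca.crt` and the value that the Owner copied. An unreadable file gets its own message, so it isn’t mistaken for a mismatch that calls for a revocation.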

## Check a server certificate

Check each server certificate that you issue before you deploy it. The proxy can’t detect a certificate that the tunnel doesn’t trust, so the tunnel stack looks healthy while [each request fails](https://platform.claude.com/docs/en/agents-and-tools/mcp-tunnels/claude-enterprise/troubleshooting#proxy-logs-tls-handshake-failed).

<Steps>
  <Step title="Confirm that the CA is active">
    Skip this step only if you added the CA earlier in the same task, because the next step compares only local files.

    From the directory that holds `ca.crt`, print its SHA-256 fingerprint.

    ```bash
    openssl x509 -in ca.crt -noout -fingerprint -sha256 | cut -d= -f2 | tr -d : | tr A-F a-f
    ```

    Have an Owner find the fingerprint under **Certificates** on the tunnel’s page. If that CA isn’t active, find your case:

    * **Never added:** [Add the CA](https://platform.claude.com/docs/en/agents-and-tools/mcp-tunnels/claude-enterprise/manage-your-certificates#add-a-ca-to-the-tunnel).
    * **Revoked or expired:** [Replace the CA](https://platform.claude.com/docs/en/agents-and-tools/mcp-tunnels/claude-enterprise/replace-the-ca).
  </Step>

  <Step title="Check the certificate and its key">
    With OpenSSL 3, run these commands where you keep `ca.crt`, `tls.crt`, and `tls.key`. Replace `docs.abc123.tunnel.anthropic.com` with one of your routes’ hostnames.

    ```bash
    openssl verify -CAfile ca.crt -no-CApath -no-CAstore -x509_strict -purpose sslserver \
      -auth_level 2 -verify_hostname docs.abc123.tunnel.anthropic.com tls.crt
    openssl x509 -in tls.crt -noout -ext subjectAltName
    [ "$(openssl x509 -in tls.crt -noout -pubkey)" = "$(openssl pkey -in tls.key -pubout)" ] && echo "key matches"
    ```

    The certificate passes only when you see all three results:

    * **Trust:** The first command prints `tls.crt: OK`.
    * **Hostnames:** The second shows each route’s hostname or the wildcard for your tunnel domain as a `DNS:` entry.
    * **Key:** The third prints `key matches` with no passphrase prompt.
  </Step>
</Steps>
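
If the tunnel has several routes, the three local checks can be sketched as one function that covers every hostname. `check_server_cert` is a hypothetical helper. It assumes that each route’s hostname is one label under your tunnel domain and that `tls.key` is in PEM format. It doesn’t confirm that the CA is active.

```bash
# Hypothetical helper. Usage: check_server_cert HOSTNAME...
# Run it where you keep ca.crt, tls.crt, and tls.key.
check_server_cert() {
  local host sans pub status=0
  [ "$#" -gt 0 ] || { echo "pass at least one hostname"; return 2; }

  # One subject alternative name per line, such as DNS:name
  sans=$(openssl x509 -in tls.crt -noout -ext subjectAltName | tr ',' '\n' | tr -d ' ')

  for host in "$@"; do
    openssl verify -CAfile ca.crt -no-CApath -no-CAstore -x509_strict -purpose sslserver \
      -auth_level 2 -verify_hostname "$host" tls.crt > /dev/null 2>&1 ||
      { echo "missing trust: $host"; status=1; }
    # Assumption: dropping the first label of the hostname gives the tunnel domain.
    printf '%s\n' "$sans" | grep -Fxq -e "DNS:$host" -e "DNS:*.${host#*.}" ||
      { echo "missing hostname: $host"; status=1; }
  done

  # Encrypted PEM keys carry an ENCRYPTED marker and would prompt for a passphrase.
  if grep -q ENCRYPTED tls.key; then
    echo "missing key: tls.key has a passphrase"
    status=1
  elif ! pub=$(openssl x509 -in tls.crt -noout -pubkey) ||
    [ "$pub" != "$(openssl pkey -in tls.key -pubout)" ]; then
    echo "missing key: tls.key does not match tls.crt"
    status=1
  fi

  if [ "$status" -eq 0 ]; then echo "certificate passes"; fi
  return "$status"
}
```

For example, `check_server_cert docs.abc123.tunnel.anthropic.com` prints `certificate passes` or one line for each missing result.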

If a result is missing, compare both certificates with the [certificate requirements](https://platform.claude.com/docs/en/agents-and-tools/mcp-tunnels/claude-enterprise/certificate-requirements), and issue a server certificate that passes.
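
One way to issue a server certificate with OpenSSL 3 is sketched here. Both function names are hypothetical. The sketch uses a local `ca.key` file, an RSA 2048 key, and a 90-day lifetime. Compare these and the extension values with the certificate requirements first.

```bash
# Hypothetical helper: prints X.509 extensions with one DNS entry per hostname.
server_extensions() {
  local san="" host
  for host in "$@"; do
    san="${san:+$san,}DNS:$host"
  done
  printf '%s\n' \
    'extendedKeyUsage=serverAuth' \
    'authorityKeyIdentifier=keyid,issuer' \
    "subjectAltName=$san"
}

# Hypothetical helper. Usage: issue_server_cert HOSTNAME...
# Reads ca.crt and ca.key from this directory, and uses an RSA 2048 key and 90 days.
issue_server_cert() {
  server_extensions "$@" > tls.ext &&
    # -noenc writes tls.key without a passphrase
    openssl req -new -newkey rsa:2048 -noenc \
      -keyout tls.key -out tls.csr -subj "/CN=$1" &&
    openssl x509 -req -in tls.csr -CA ca.crt -CAkey ca.key -CAcreateserial \
      -days 90 -extfile tls.ext -out tls.crt
}
```

The function overwrites any `tls.crt` and `tls.key` in the current directory, so run it away from deployed files. Check the new certificate before you deploy it.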

## Renew your server certificate

Renew your own server certificate before its [expiry date](https://platform.claude.com/docs/en/agents-and-tools/mcp-tunnels/claude-enterprise/maintain#track-expiry-dates) or to add a hostname. The proxy loads the new one with no restart.
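
To see whether renewal is due, you can read the expiry date from the certificate file. In this sketch, `check_expiry` is a hypothetical helper and the 30-day default is an assumed margin, not a product rule.

```bash
# Hypothetical helper. Usage: check_expiry CERT_FILE [DAYS]
check_expiry() {
  local days="${2:-30}" # Assumption: 30 days leaves enough time to renew
  # Prints the notAfter date, and stops if the file can't be read
  openssl x509 -in "$1" -noout -enddate || return 2
  # -checkend exits nonzero if the certificate expires within this many seconds
  if openssl x509 -in "$1" -noout -checkend "$((days * 86400))" > /dev/null; then
    echo "valid for at least $days more days"
  else
    echo "renew: expires within $days days"
    return 1
  fi
}
```

For example, run `check_expiry tls.crt` against the deployed certificate. The nonzero exit code makes it usable in a scheduled alert.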

Unless a step says otherwise, these rules apply:

* **Helm:** Commands use `values.yaml` and the name `mcp-tunnel`.
* **Docker Compose:** Commands run in the install’s deployment directory.
* **An install with [another install name](https://platform.claude.com/docs/en/agents-and-tools/mcp-tunnels/claude-enterprise/configuration#use-another-name):** Use that name in place of `mcp-tunnel` in each of its steps and commands, including on linked pages.
* **Argo CD or `kubectl apply` (including Kustomize):** Follow the Helm instructions wherever your tool has none of its own.
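
If you manage installs with different names on Helm, a small wrapper can keep commands pointed at the right one. This sketch assumes that the namespace matches the install name, as in the `kubectl -n mcp-tunnel` commands on this page. `tunnel_kubectl` and `INSTALL_NAME` are hypothetical names.

```bash
# Hypothetical wrapper: runs kubectl in the namespace of one install.
# Assumption: the namespace matches the install name, which defaults to mcp-tunnel.
tunnel_kubectl() {
  kubectl -n "${INSTALL_NAME:-mcp-tunnel}" "$@"
}
```

For example, set `INSTALL_NAME` to your install’s name and run `tunnel_kubectl get secret tunnel-tls`.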

To renew the certificate, follow these steps:

<Steps>
  <Step title="Issue the new certificate">
    From your CA, issue a new `tls.crt` and `tls.key` that meet the [server certificate requirements](https://platform.claude.com/docs/en/agents-and-tools/mcp-tunnels/claude-enterprise/certificate-requirements#server-certificate-requirements).
  </Step>

  <Step title="Check the new certificate">
    [Check the server certificate](https://platform.claude.com/docs/en/agents-and-tools/mcp-tunnels/claude-enterprise/manage-your-certificates#check-a-server-certificate), and continue only if it passes.
  </Step>

  <Step title="Write both files to each install">
    <Tabs>
      <Tab title="Helm">
        From the directory that holds the new files, update the `tunnel-tls` Secret that `serverCertSecret` names.

        ```bash
        kubectl -n mcp-tunnel create secret generic tunnel-tls \
          --from-file=tls.crt --from-file=tls.key --dry-run=client -o yaml |
          kubectl -n mcp-tunnel patch secret tunnel-tls --patch-file /dev/stdin
        ```
      </Tab>

      <Tab title="Docker Compose">
        From the deployment directory, copy the new files over the old ones. Replace `/path/to` with the directory that holds them. Use `cp`, because the proxy doesn’t see a file that `mv` or `install` replaced.

        ```bash
        sudo cp /path/to/tls.key data/tls.key && sudo cp /path/to/tls.crt data/tls.crt
        ```
      </Tab>
    </Tabs>
  </Step>

  <Step title="Check that the proxy loaded the certificate">
    On Helm, if the pods are in `Init`, delete them so that they restart, and skip this check.

    On each install, [read the `mcp-proxy` log](https://platform.claude.com/docs/en/agents-and-tools/mcp-tunnels/claude-enterprise/check-a-tunnel#find-where-a-request-failed). It shows `TLS certificate reloaded` within 2 minutes of writing the files.
  </Step>
</Steps>
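
The last step can be sketched as a polling loop. `wait_for_reload` is a hypothetical helper that runs whichever log command you pass it, and the 10-second interval is an assumption.

```bash
# Hypothetical helper. Usage: wait_for_reload LOG_COMMAND [ARGS...]
wait_for_reload() {
  local waited=0
  until "$@" 2>&1 | grep -F 'TLS certificate reloaded' > /dev/null; do
    # Give up after about 2 minutes
    if [ "$waited" -ge 120 ]; then
      echo "no reload within 2 minutes"
      return 1
    fi
    sleep 10 # Assumption: polling every 10 seconds is frequent enough
    waited=$((waited + 10))
  done
  echo "reloaded"
}
```

For example, assuming the Compose service is named `mcp-proxy`, run `wait_for_reload docker compose logs --since 3m mcp-proxy` right after you write the files. Limiting the log to recent entries keeps an earlier renewal from supplying the `TLS certificate reloaded` line.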

If `TLS certificate reloaded` is missing, find the case that matches the log:

* **`reload cert failed` with no reload after it:** The proxy still serves the old certificate, so correct the files.
* **No failure, and you used `mv` or `install` on Docker Compose:** [Create both containers again](https://platform.claude.com/docs/en/agents-and-tools/mcp-tunnels/claude-enterprise/apply-a-change#apply-a-change). They start with the new files.
* **No failure otherwise:** The proxy didn’t see the files, so check that you wrote them to this install.
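
This sketch uses throwaway files to show that `cp` rewrites the existing file while `mv` puts a different one at the same path.

```bash
# Hypothetical helper: prints a file's inode number
inode() { ls -i "$1" | awk '{print $1}'; }

dir=$(mktemp -d)
echo old > "$dir/tls.crt"
echo new > "$dir/new.crt"
before=$(inode "$dir/tls.crt")

# cp writes into the existing file, so the inode stays the same
cp "$dir/new.crt" "$dir/tls.crt"
after_cp=$(inode "$dir/tls.crt")

# mv points the path at another file, so the inode changes
mv "$dir/new.crt" "$dir/tls.crt"
after_mv=$(inode "$dir/tls.crt")

echo "before=$before after_cp=$after_cp after_mv=$after_mv"
rm -r "$dir"
```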

## Change the certificate option

Replace the running install with a second one that uses the new [certificate option](https://platform.claude.com/docs/en/agents-and-tools/mcp-tunnels/claude-enterprise/certificates#choose-who-creates-the-certificates). Both installs count toward the [tunnel limits](https://platform.claude.com/docs/en/agents-and-tools/mcp-tunnels/claude-enterprise/limits#tunnel-limits), and either one can receive any request while both are connected. Finish any [CA replacement](https://platform.claude.com/docs/en/agents-and-tools/mcp-tunnels/claude-enterprise/replace-the-ca) before you start.

### Add the second install

To add an install with the new option, follow these steps:

<Steps>
  <Step title="Stay within three tunnel clients">
    If you have two [added hosts](https://platform.claude.com/docs/en/agents-and-tools/mcp-tunnels/claude-enterprise/several-installs#first-host), [remove one of them](https://platform.claude.com/docs/en/agents-and-tools/mcp-tunnels/claude-enterprise/several-installs#remove-one-cluster-or-host) first.

    On Helm, choose the second install’s `gateway.replicaCount` so that all installs total at most three tunnel clients (pods and hosts). Otherwise, a client can be refused. Alongside one default install, which has two clients, use `1`. If three clients already run, lower one install’s count and [apply the change](https://platform.claude.com/docs/en/agents-and-tools/mcp-tunnels/claude-enterprise/apply-a-change#apply-a-change) first.
  </Step>

  <Step title="Choose a name and a directory">
    Choose [another install name](https://platform.claude.com/docs/en/agents-and-tools/mcp-tunnels/claude-enterprise/configuration#use-another-name) for the second install, and use it in each step and command for that install. Work in a new directory, so that the first install’s files aren’t overwritten.
  </Step>

  <Step title="Check whether to remove the first install early">
    Skip this step unless all of these are true:

    * The second install needs a CA that isn’t on the tunnel yet.
    * Another install uses the tunnel’s second CA.
    * No other install, except added hosts, shares the first install’s CA.

    If all three are true, [remove any added hosts](https://platform.claude.com/docs/en/agents-and-tools/mcp-tunnels/claude-enterprise/several-installs#remove-one-cluster-or-host) of the first install. Then, [remove the first install](https://platform.claude.com/docs/en/agents-and-tools/mcp-tunnels/claude-enterprise/several-installs#remove-one-cluster-or-host), using its own name and directory. As part of that removal, an Owner revokes its CA if nothing else uses it.
  </Step>

  <Step title="Set up the second install">
    Set up the second install with the new option and any replica count that you chose in step 1. Follow the [Helm setup](https://platform.claude.com/docs/en/agents-and-tools/mcp-tunnels/claude-enterprise/setup) or [Docker Compose setup](https://platform.claude.com/docs/en/agents-and-tools/mcp-tunnels/claude-enterprise/setup-docker-compose) from start to end, as another install of an existing tunnel.
  </Step>
</Steps>
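
The count in step 1 is at most three minus the clients that already run. In this sketch, `clients_left` is a hypothetical helper. It assumes that you pass one number per running install: the replica count for Helm, or `1` for each Docker Compose host.

```bash
# Hypothetical helper. Usage: clients_left COUNT...
# Assumption: one argument per install (Helm replica count, or 1 per Compose host).
clients_left() {
  local total=0 count
  for count in "$@"; do
    total=$((total + count))
  done
  echo $((3 - total)) # At most three tunnel clients in total
}

clients_left 2   # One default Helm install: prints 1
clients_left 2 1 # One default Helm install and one host: prints 0
```

A result of `0` means that you need to lower a count or remove a host before you add the second install.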

### Remove the first install

Continue only when the second install passes the setup page’s tool call test. To move any added hosts and remove the first install, follow these steps:

<Steps>
  <Step title="Move any added hosts">
    If you [added Docker Compose hosts](https://platform.claude.com/docs/en/agents-and-tools/mcp-tunnels/claude-enterprise/several-installs#first-host), they still use the first install’s CA. Using each host’s own name and directory, [remove the host](https://platform.claude.com/docs/en/agents-and-tools/mcp-tunnels/claude-enterprise/several-installs#remove-one-cluster-or-host) and [add the host again](https://platform.claude.com/docs/en/agents-and-tools/mcp-tunnels/claude-enterprise/several-installs#add-a-host) from the second install, which is the new first host.
  </Step>

  <Step title="Remove the first install if you haven’t yet">
    Unless you removed it early, [remove the first install](https://platform.claude.com/docs/en/agents-and-tools/mcp-tunnels/claude-enterprise/several-installs#remove-one-cluster-or-host), using its own name and directory. As part of that removal, an Owner revokes its CA if nothing else uses it.
  </Step>

  <Step title="Add back any hosts that you removed">
    If the second install has passed its test, [add any host](https://platform.claude.com/docs/en/agents-and-tools/mcp-tunnels/claude-enterprise/several-installs#add-a-host) that you removed in step 1 or 3 of [Add the second install](https://platform.claude.com/docs/en/agents-and-tools/mcp-tunnels/claude-enterprise/manage-your-certificates#add-the-second-install), and use the second install as its first host.
  </Step>

  <Step title="Optional: Raise the replica count on Helm">
    On Helm, you can raise the second install’s `gateway.replicaCount` to the first install’s value and [apply the change](https://platform.claude.com/docs/en/agents-and-tools/mcp-tunnels/claude-enterprise/apply-a-change#apply-a-change).
  </Step>
</Steps>

## Reference

<CardGroup cols={2}>
  <Card title="Certificate requirements" icon="lock" href="https://platform.claude.com/docs/en/agents-and-tools/mcp-tunnels/claude-enterprise/certificate-requirements">
    Rules for your CA and server certificate.
  </Card>

  <Card title="Limits and credentials" icon="list" href="https://platform.claude.com/docs/en/agents-and-tools/mcp-tunnels/claude-enterprise/limits">
    Credential lifetimes and maximums.
  </Card>
</CardGroup>