---
title: MCP tunnel expiry and renewal in Claude Enterprise
url: https://platform.claude.com/docs/en/agents-and-tools/mcp-tunnels/claude-enterprise/maintain
description: Track when a tunnel's tokens and certificates expire, and check that the server certificate renews.
---

Requests through the tunnel fail when the connect token, server certificate, or certificate authority (CA) of the [tunnel stack](https://platform.claude.com/docs/en/agents-and-tools/mcp-tunnels/claude-enterprise/overview#how-it-works) expires.

If a credential leaked, [respond to the leak](https://platform.claude.com/docs/en/agents-and-tools/mcp-tunnels/claude-enterprise/respond-to-a-leak) before anything else, even on a research preview tunnel.

If you already have a research preview tunnel in claude.ai, first read [Upgrading from research preview](https://platform.claude.com/docs/en/agents-and-tools/mcp-tunnels/claude-enterprise/migration#upgrading-from-research-preview). To identify one, open the tunnel’s page: a research preview tunnel shows a **Beta** badge or **Beta token**, or has no **Connect tokens** section.

## Track expiry dates

Set a reminder for each of these [tunnel credentials](https://platform.claude.com/docs/en/agents-and-tools/mcp-tunnels/claude-enterprise/limits#tunnel-credentials). Which table rows apply to you depends on your [certificate option](https://platform.claude.com/docs/en/agents-and-tools/mcp-tunnels/claude-enterprise/certificates#choose-who-creates-the-certificates).

An Owner (a user with the Owner or Primary Owner role) opens the tunnel’s page from [**Organization settings > Tunnels**](https://claude.ai/admin-settings/tunnels) in claude.ai. **Revoke** is in the three-dot menu of each token and CA. A tunnel can hold more than one connect token and more than one CA, so deploy the new credential before an Owner revokes the old one.

| Credential | Option | Expiry date | What to do before then |
| ----- | ----- | ----- | ----- |
| Connect token | All | On the tunnel’s page | [Replace the connect token](https://platform.claude.com/docs/en/agents-and-tools/mcp-tunnels/claude-enterprise/replace-a-connect-token) |
| Server certificate | Setup token or your own CA | In your install | [Check that renewal runs](https://platform.claude.com/docs/en/agents-and-tools/mcp-tunnels/claude-enterprise/maintain#renew-the-server-certificate) |
| CA | Setup token | On the tunnel’s page | [Replace the CA that setup created](https://platform.claude.com/docs/en/agents-and-tools/mcp-tunnels/claude-enterprise/replace-the-ca#replace-the-ca-that-setup-created) |
| CA | Your own CA | On the tunnel’s page | [Replace your own CA](https://platform.claude.com/docs/en/agents-and-tools/mcp-tunnels/claude-enterprise/replace-the-ca#replace-your-own-ca) more than 90 days before it expires |
| Server certificate | Your own server certificate | Set by you | [Renew your server certificate](https://platform.claude.com/docs/en/agents-and-tools/mcp-tunnels/claude-enterprise/manage-your-certificates#renew-your-server-certificate) |
| CA | Your own server certificate | Set by you | [Replace the CA of your server certificate](https://platform.claude.com/docs/en/agents-and-tools/mcp-tunnels/claude-enterprise/replace-the-ca#replace-the-ca-of-your-server-certificate) |

The tunnel’s page warns 30 days before the last valid connect token or CA expires, but the warning has gaps:

* It never covers the server certificate.
* It doesn’t appear while another install’s token or CA expires later than yours.
* It comes too late for the **Your own CA** option, as [Replace your own CA](https://platform.claude.com/docs/en/agents-and-tools/mcp-tunnels/claude-enterprise/replace-the-ca#replace-your-own-ca) explains.
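
Because of these gaps, calculate your own reminder date for each install’s credentials. This minimal sketch subtracts a lead time from an expiry date and assumes GNU `date`. The `remind_on` function, the dates, and the 45-day and 120-day lead times are hypothetical examples, not product defaults.

```bash
# Hypothetical helper: print the date that falls LEAD_DAYS before EXPIRY.
# Assumes GNU date and an expiry date in YYYY-MM-DD format.
remind_on() {
  local expiry="$1" lead_days="$2" expiry_epoch
  expiry_epoch=$(date -u -d "$expiry" +%s) || return 1
  # 86400 seconds per day; UTC avoids daylight saving shifts.
  date -u -d "@$((expiry_epoch - lead_days * 86400))" +%F
}

# Example dates and lead times (assumptions).
remind_on 2026-12-31 45   # connect token: prints 2026-11-16
remind_on 2026-12-31 120  # your own CA: prints 2026-09-02
```

For the **Your own CA** option, choose a lead time well above 90 days so that the replacement finishes before that point.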

## Check that the server certificate renews

Check each [install of the stack](https://platform.claude.com/docs/en/agents-and-tools/mcp-tunnels/claude-enterprise/overview#how-it-works). When 30 days or fewer remain, the daily renewal signs a new server certificate with the install’s CA. Renewal needs no token or API call, and that install’s proxy needs no restart.

If you use your own server certificate, as every `kubectl apply` install does, skip this section and [renew your server certificate](https://platform.claude.com/docs/en/agents-and-tools/mcp-tunnels/claude-enterprise/manage-your-certificates#renew-your-server-certificate) yourself.

Unless a step says otherwise, these rules apply:

* **Helm:** Commands use `values.yaml` and the name `mcp-tunnel`.
* **Docker Compose:** Commands run in the install’s deployment directory.
* **An install with [another install name](https://platform.claude.com/docs/en/agents-and-tools/mcp-tunnels/claude-enterprise/configuration#use-another-name):** Use that name in place of `mcp-tunnel` in every step and command for that install, including on linked pages.
* **Argo CD or `kubectl apply` (including Kustomize):** Follow the Helm instructions wherever your tool has none of its own.

<Tabs>
  <Tab title="Helm">
    The `mcp-tunnel-cert-renew` CronJob runs the renewal, so set up an alert for its failed Jobs. Read the server certificate’s expiry date:

    ```bash
    kubectl -n mcp-tunnel get secret mcp-tunnel -o jsonpath='{.data.tls\.crt}' | base64 -d |
      openssl x509 -noout -enddate
    ```
  </Tab>

  <Tab title="Docker Compose">
    Only the first host renews the certificate, on the [daily schedule](https://platform.claude.com/docs/en/agents-and-tools/mcp-tunnels/claude-enterprise/setup-docker-compose#schedule-certificate-renewal) from setup. [Copy each new certificate](https://platform.claude.com/docs/en/agents-and-tools/mcp-tunnels/claude-enterprise/several-installs#copy-a-new-certificate) to any added hosts. Read the expiry date on each host:

    ```bash
    sudo openssl x509 -in data/tls.crt -noout -enddate
    ```
  </Tab>
</Tabs>
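
On Helm, one way to feed an alert is to list the renewal CronJob’s failed Jobs. This minimal sketch assumes that the namespace matches the install name and that the CronJob is named `<install name>-cert-renew`. The `failed_renewal_jobs` function is hypothetical.

```bash
# Hypothetical helper: print the name of each failed renewal Job.
# Assumes namespace = install name and CronJob = "<install name>-cert-renew".
failed_renewal_jobs() {
  local name="${1:-mcp-tunnel}" rows
  # One row per Job: its name, its owner, and its Failed condition status.
  rows=$(kubectl -n "$name" get jobs --no-headers \
    -o custom-columns='JOB:.metadata.name,OWNER:.metadata.ownerReferences[0].name,FAILED:.status.conditions[?(@.type=="Failed")].status') || return 1
  # Keep only failed Jobs that the renewal CronJob owns.
  printf '%s\n' "$rows" |
    awk -v cronjob="$name-cert-renew" '$2 == cronjob && $3 == "True" { print $1 }'
}

# Usage: failed_renewal_jobs [install-name]
```

Empty output isn’t proof of renewal. A suspended CronJob creates no Jobs, and Kubernetes keeps only a limited history of failed ones, so still read the expiry date.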

While renewal works, the expiry date stays about 30 days away or more. If it’s closer or has passed, see [The server certificate expired or didn’t renew](https://platform.claude.com/docs/en/agents-and-tools/mcp-tunnels/claude-enterprise/troubleshooting#the-server-certificate-expired). A date more than 30 days away doesn’t prove that renewal works, because the certificate isn’t due for renewal yet. Check again once that date is under 30 days away.
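
To automate this check, you can pipe the `notAfter=` line from either `openssl` command into a threshold test. This minimal sketch assumes GNU `date`. The `check_renewal` function and its 28-day threshold are hypothetical; the threshold sits slightly below 30 days to give the daily renewal time to run.

```bash
# Hypothetical helper: read a "notAfter=..." line on stdin.
# Returns 0 if enough days remain, 1 if too few remain, 2 on bad input.
# Assumes GNU date; the 28-day default is an assumption.
check_renewal() {
  local min_days="${1:-28}" line="" end_epoch days_left
  IFS= read -r line || true
  case "$line" in
    notAfter=*) ;;
    *) echo "expected a notAfter= line" >&2; return 2 ;;
  esac
  end_epoch=$(date -u -d "${line#notAfter=}" +%s) || return 2
  # Whole days between now and the expiry time.
  days_left=$(( (end_epoch - $(date -u +%s)) / 86400 ))
  echo "$days_left days left"
  [ "$days_left" -ge "$min_days" ]
}

# Usage on a Docker Compose host:
#   sudo openssl x509 -in data/tls.crt -noout -enddate | check_renewal
```

Run it daily on every install and host, and alert on any nonzero exit status, so that a failed read also raises an alert.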

Renewal doesn’t check the CA’s expiry date, so check that date separately on the tunnel’s page.
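
Requests fail when any one credential expires, so an install’s real deadline is the earliest of its three dates, even right after a renewal. This minimal sketch finds that date from values you copy by hand. The `first_to_expire` function, the labels, and the dates are hypothetical.

```bash
# Hypothetical helper: print the label=YYYY-MM-DD pair with the earliest date.
# YYYY-MM-DD dates sort chronologically as plain text.
first_to_expire() {
  printf '%s\n' "$@" | LC_ALL=C sort -t= -k2,2 | head -n 1
}

# Example dates (assumptions): the CA expires before the server certificate.
first_to_expire connect-token=2027-03-01 server-cert=2026-11-20 ca=2026-11-05
# prints ca=2026-11-05
```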

## Considerations

* **Changes:** To deploy a new route or setting, [apply a change](https://platform.claude.com/docs/en/agents-and-tools/mcp-tunnels/claude-enterprise/apply-a-change). If you must run at the tunnel client limit on Helm, change the [rollout strategy](https://platform.claude.com/docs/en/agents-and-tools/mcp-tunnels/claude-enterprise/configuration#rollout-strategy).
* **Removal:** When you retire a tunnel, [remove it](https://platform.claude.com/docs/en/agents-and-tools/mcp-tunnels/claude-enterprise/remove-a-tunnel).

## Reference

<CardGroup cols={2}>
  <Card title="Configuration" icon="settings" href="https://platform.claude.com/docs/en/agents-and-tools/mcp-tunnels/claude-enterprise/configuration">
    Proxy settings and chart values.
  </Card>

  <Card title="Limits and credentials" icon="list" href="https://platform.claude.com/docs/en/agents-and-tools/mcp-tunnels/claude-enterprise/limits">
    Credential lifetimes and maximums.
  </Card>
</CardGroup>