---
title: Replace an MCP tunnel CA in Claude Enterprise
url: https://platform.claude.com/docs/en/agents-and-tools/mcp-tunnels/claude-enterprise/replace-the-ca
description: Move a running tunnel to a new certificate authority, whether setup created the CA or you supplied it.
---

The [tunnel stack](https://platform.claude.com/docs/en/agents-and-tools/mcp-tunnels/claude-enterprise/overview#how-it-works) doesn’t renew your MCP tunnel’s certificate authority (CA), and requests fail when the CA expires. Finish the replacement before the CA’s [expiry date](https://platform.claude.com/docs/en/agents-and-tools/mcp-tunnels/claude-enterprise/maintain#track-expiry-dates). If you supplied a CA and its key, finish more than 90 days before that date, because setup refuses a CA that expires sooner. If a credential leaked, first check [when to respond to a leak](https://platform.claude.com/docs/en/agents-and-tools/mcp-tunnels/claude-enterprise/respond-to-a-leak#choose-a-response).
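
To see how much time is left, you can ask OpenSSL. This is a minimal sketch that assumes you have a PEM copy of the CA certificate. The function name `ca_valid_for_days` is hypothetical.

```bash
# Hypothetical helper: succeed only if the CA outlives the given number of days.
# Assumes the first argument is a PEM copy of the CA certificate.
ca_valid_for_days() {
  local cert="$1" days="$2"
  # Print the expiry date, and stop if the file is unreadable.
  openssl x509 -in "$cert" -noout -enddate || return 1
  # -checkend takes seconds and exits nonzero if the certificate expires within them.
  openssl x509 -in "$cert" -noout -checkend "$((days * 86400))"
}
```

For example, `ca_valid_for_days ca.crt 90` fails if the CA expires within the next 90 days.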

If you already have a research preview tunnel in claude.ai, first read [Upgrading from research preview](https://platform.claude.com/docs/en/agents-and-tools/mcp-tunnels/claude-enterprise/migration#upgrading-from-research-preview). The page for such a tunnel shows a **Beta** badge or **Beta token**, or has no **Connect tokens** section.

## Choose your procedure

Find the row for what you supplied when you deployed. Every `kubectl apply` or Kustomize install uses the last row and the Helm steps. For a revoked CA, first read [If the CA was revoked](https://platform.claude.com/docs/en/agents-and-tools/mcp-tunnels/claude-enterprise/replace-the-ca#if-the-ca-was-revoked).

| You supplied | Helm values | Docker Compose `setup` service | Procedure |
| ----- | ----- | ----- | ----- |
| No certificate | No `caSecret` or `serverCertSecret` | `--register-ca` | [Replace the CA that setup created](https://platform.claude.com/docs/en/agents-and-tools/mcp-tunnels/claude-enterprise/replace-the-ca#replace-the-ca-that-setup-created) |
| A CA and its key | `caSecret` | `--ca-dir` | [Replace your own CA](https://platform.claude.com/docs/en/agents-and-tools/mcp-tunnels/claude-enterprise/replace-the-ca#replace-your-own-ca) |
| A server certificate | `serverCertSecret` | None | [Replace the CA of your server certificate](https://platform.claude.com/docs/en/agents-and-tools/mcp-tunnels/claude-enterprise/replace-the-ca#replace-the-ca-of-your-server-certificate) |
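
For a Helm install, the **Helm values** column can be sketched as a lookup. This sketch assumes that each key starts its own line in the values file, appears only when it’s in use, and isn’t passed with `--set`. The function name `choose_procedure` is hypothetical.

```bash
# Hypothetical helper: map a Helm values file to a procedure in the table.
# Assumes block-style YAML in which a key appears only when it is in use.
choose_procedure() {
  local values="$1"
  [ -r "$values" ] || return 1
  # The patterns skip commented-out lines because they allow only leading whitespace.
  if grep -Eq '^[[:space:]]*serverCertSecret:' "$values"; then
    echo "Replace the CA of your server certificate"
  elif grep -Eq '^[[:space:]]*caSecret:' "$values"; then
    echo "Replace your own CA"
  else
    echo "Replace the CA that setup created"
  fi
}
```

Run it as `choose_procedure values.yaml`, and confirm the result against your deployment records.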

### If the CA was revoked

Follow the [procedure for what you supplied](https://platform.claude.com/docs/en/agents-and-tools/mcp-tunnels/claude-enterprise/replace-the-ca#choose-your-procedure), with these changes:

* If a connect token leaked, first deploy the new token, as [Respond to a leaked token](https://platform.claude.com/docs/en/agents-and-tools/mcp-tunnels/claude-enterprise/respond-to-a-leak#respond-to-a-leaked-token) describes.
* Skip revoking the old CA.
* If the procedure uses a setup token, still have an Owner revoke it and, on Helm, delete the `tunnel-setup` Secret.

## Prepare for the replacement

Each procedure needs the following:

* A terminal with OpenSSL 3 and access to each install
* For `helm upgrade`, the chart version and digest from your records or a [recovered digest](https://platform.claude.com/docs/en/agents-and-tools/mcp-tunnels/claude-enterprise/configuration#helm-upgrade-options)
* An Owner, who creates setup tokens and adds or revokes CAs
* Room for one more CA under the tunnel’s [limit of two CAs](https://platform.claude.com/docs/en/agents-and-tools/mcp-tunnels/claude-enterprise/limits#tunnel-limits)
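
The `openssl verify` checks on this page use `-no-CAstore`, which OpenSSL added in version 3.0, so it helps to confirm the version first. This is a minimal sketch, and the function name `has_openssl3` is hypothetical.

```bash
# Hypothetical helper: succeed only if the openssl on PATH reports OpenSSL 3.x.
has_openssl3() {
  case "$(openssl version)" in
    "OpenSSL 3."*) return 0 ;;
    # Covers older OpenSSL releases, LibreSSL, and a missing binary.
    *) echo "OpenSSL 3 not found on PATH" >&2; return 1 ;;
  esac
}
```

Run `has_openssl3` in each terminal that you use for the replacement.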

To check for room, an Owner (Owner or Primary Owner) opens the tunnel’s page from [**Organization settings > Tunnels**](https://claude.ai/admin-settings/tunnels) in claude.ai. If **Certificates** lists two certificates that aren’t revoked, counting expired ones, the tunnel is at the limit. Use the first case that matches:

| Case | What to do |
| ----- | ----- |
| A replacement is partway done, and setup didn’t stop at the limit of two certificates | Continue it with the old fingerprint from your records. Don’t make room. |
| Two clusters or [first hosts](https://platform.claude.com/docs/en/agents-and-tools/mcp-tunnels/claude-enterprise/several-installs#first-host) each use one of them | [Remove one install](https://platform.claude.com/docs/en/agents-and-tools/mcp-tunnels/claude-enterprise/replace-the-ca#remove-one-install-to-make-room). |
| Any other case | [Revoke an unused certificate](https://platform.claude.com/docs/en/agents-and-tools/mcp-tunnels/claude-enterprise/repairs#revoke-an-unused-certificate). |

If setup stopped at the limit during a replacement, don’t start that procedure again. After you make room, continue at **Run setup** with the old fingerprint from your records.

Unless a step says otherwise, these rules apply:

* **Helm:** Commands use `values.yaml` and the name `mcp-tunnel`.
* **Docker Compose:** Commands run in the install’s deployment directory.
* **An install with [another install name](https://platform.claude.com/docs/en/agents-and-tools/mcp-tunnels/claude-enterprise/configuration#use-another-name):** Use that name in place of `mcp-tunnel` in each of its steps and commands, including on linked pages.
* **Argo CD or `kubectl apply` (including Kustomize):** Follow the Helm instructions wherever your tool has none of its own.

### Remove one install to make room

Choose the install whose CA expired or expires first. Remove any hosts that you added to it, and then [remove the install](https://platform.claude.com/docs/en/agents-and-tools/mcp-tunnels/claude-enterprise/several-installs#remove-one-cluster-or-host). Next, find your case:

* **The other CA needs no replacement:** Add the install again, and stop there.
* **Otherwise:** Add the install again only after the procedure’s last step, because a new CA would take the room that the procedure needs.

To add the install again, [add the cluster](https://platform.claude.com/docs/en/agents-and-tools/mcp-tunnels/claude-enterprise/several-installs#add-a-cluster) or [add each host](https://platform.claude.com/docs/en/agents-and-tools/mcp-tunnels/claude-enterprise/several-installs#add-a-host), and don’t reuse a revoked CA. If the hosts have no first host left, first get new tokens and [set up a Docker Compose host](https://platform.claude.com/docs/en/agents-and-tools/mcp-tunnels/claude-enterprise/setup-docker-compose) with the same tunnel and routes, skipping **Create a tunnel and its tokens**.

## Replace the CA that setup created

Use these steps only if you supplied no certificate. If your Helm values set `caSecret` or `serverCertSecret`, [choose another procedure](https://platform.claude.com/docs/en/agents-and-tools/mcp-tunnels/claude-enterprise/replace-the-ca#choose-your-procedure).

The setup component keeps a stored CA when it runs again, so you delete that CA and then run setup. First, [prepare for the replacement](https://platform.claude.com/docs/en/agents-and-tools/mcp-tunnels/claude-enterprise/replace-the-ca#prepare-for-the-replacement), and don’t delete the CA until the tunnel has room for a new one. Then, check these conditions, and correct any value that differs:

<Tabs>
  <Tab title="Helm">
    Check these values in `values.yaml` or, on Argo CD, in the Application:

    * `tunnel.domain` is set.
    * `certificates` has only `setupTokenSecret`, which names the `tunnel-setup` Secret.
    * `setup.skip` isn’t `true`.
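
    One way to review these values together is to print only their sections. This sketch assumes that `tunnel`, `certificates`, and `setup` are top-level, block-style keys in the file. The function name `show_setup_values` is hypothetical.

    ```bash
    # Hypothetical helper: print the tunnel, certificates, and setup sections.
    # Assumes each section is a top-level, block-style YAML key.
    show_setup_values() {
      awk '
        # An unindented, uncommented line starts a new top-level section.
        /^[^ \t#]/ { keep = ($1 == "tunnel:" || $1 == "certificates:" || $1 == "setup:") }
        keep
      ' "$1"
    }
    ```

    Run `show_setup_values values.yaml`, and compare the output with each condition.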
  </Tab>

  <Tab title="Docker Compose">
    The `setup` service and `.env` match the [reference deployment](https://platform.claude.com/docs/en/agents-and-tools/mcp-tunnels/claude-enterprise/setup-docker-compose#write-docker-compose-yaml), apart from your own values, any forward proxy lines, and any `COMPOSE_PROJECT_NAME` line.
  </Tab>
</Tabs>

To replace the CA, work in the cluster or on the [first host](https://platform.claude.com/docs/en/agents-and-tools/mcp-tunnels/claude-enterprise/several-installs#first-host), and use your install’s name if it isn’t `mcp-tunnel`:

<Steps>
  <Step title="Record the old fingerprint">
    [Print the CA fingerprint](https://platform.claude.com/docs/en/agents-and-tools/mcp-tunnels/claude-enterprise/check-a-tunnel#print-the-ca-fingerprint) and record it.
  </Step>

  <Step title="Get a setup token">
    Ask an Owner to create a [setup token](https://platform.claude.com/docs/en/agents-and-tools/mcp-tunnels/claude-enterprise/limits#tunnel-credentials) for this tunnel under **Setup tokens**.

    <Tabs>
      <Tab title="Helm">
        Create the setup token’s Secret, and paste the token at the prompt.

        ```bash
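        # Remove any Secret left from an earlier run.
        kubectl -n mcp-tunnel delete secret tunnel-setup --ignore-not-found
        # Read the token without echoing it. The subshell discards it afterward.
        (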
          printf 'Setup token: '; read -rs TOKEN; echo
          [ -n "$TOKEN" ] && printf %s "$TOKEN" |
            kubectl -n mcp-tunnel create secret generic tunnel-setup \
              --from-file=setup-token=/dev/stdin
        )
        ```

        `kubectl` prints `secret/tunnel-setup created`.
      </Tab>

      <Tab title="Docker Compose">
        Keep the token ready to paste.
      </Tab>
    </Tabs>
  </Step>

  <Step title="Delete the stored CA">
    <Warning>
      You can’t undo deleting the stored CA, and nothing can renew the server certificate until setup passes.
    </Warning>

    Delete the CA, then run setup immediately.

    <Tabs>
      <Tab title="Helm">
        ```bash
        # A null value in the patch removes that key from the Secret.
        kubectl -n mcp-tunnel patch secret mcp-tunnel \
          -p '{"data":{"ca.crt":null,"ca.key":null,"ca-pending.crt":null,"ca-pending.key":null}}'
        ```
      </Tab>

      <Tab title="Docker Compose">
        ```bash
        sudo rm data/ca.crt data/ca.key
        ```
      </Tab>
    </Tabs>
  </Step>

  <Step title="Run setup">
    <Tabs>
      <Tab title="Helm">
        Upgrade at your recorded chart version and digest with no further edit. With Argo CD, start a manual sync instead.

        ```bash
        helm upgrade mcp-tunnel \
          oci://us-docker.pkg.dev/anthropic-public-registry/charts/tunnel:<chart-version>@<chart-digest> \
          -n mcp-tunnel \
          -f values.yaml &&
          kubectl -n mcp-tunnel rollout status deployment/mcp-tunnel &&
          kubectl -n mcp-tunnel get pods -l app.kubernetes.io/component=gateway
        ```
      </Tab>

      <Tab title="Docker Compose">
        From the deployment directory, run the setup component, which writes its CA and the proxy’s server certificate to `data/` and keeps a CA that it finds there. Paste the setup token at the prompt.

        ```bash
        # Read the token without echoing it, and pass it to setup through the environment.
        (
          printf 'Setup token: '; read -rs API_TOKEN; echo
          export API_TOKEN
          docker compose run --rm -T -e API_TOKEN setup </dev/null
        )
        ```

        The log ends with `init completed successfully`.
      </Tab>
    </Tabs>

    If setup fails, [correct the setup error](https://platform.claude.com/docs/en/agents-and-tools/mcp-tunnels/claude-enterprise/troubleshooting#setup-errors) and run setup again before you continue. Otherwise, the failure stays hidden: the proxy serves its current certificate until that certificate expires, and the daily renewal doesn’t report the problem until 30 days before that date.
  </Step>

  <Step title="Serve the new certificate">
    Check that the stored CA signed the stored server certificate. Continue only if the check prints `OK`. Otherwise, revoke nothing.

    <Tabs>
      <Tab title="Helm">
        The first command overwrites any `ca.crt` in the current directory. The restart runs only if the check passes.

        ```bash
        kubectl -n mcp-tunnel get secret mcp-tunnel -o jsonpath='{.data.ca\.crt}' | base64 -d > ca.crt
        kubectl -n mcp-tunnel get secret mcp-tunnel -o jsonpath='{.data.tls\.crt}' | base64 -d |
          openssl verify -no-CApath -no-CAstore -CAfile ca.crt &&
          kubectl -n mcp-tunnel rollout restart deployment/mcp-tunnel &&
          kubectl -n mcp-tunnel rollout status deployment/mcp-tunnel
        ```
      </Tab>

      <Tab title="Docker Compose">
        Run the check.

        ```bash
        sudo openssl verify -no-CApath -no-CAstore -CAfile data/ca.crt data/tls.crt
        ```

        From the deployment directory, rerun `docker compose logs --since 1h mcp-proxy` until it shows `TLS certificate reloaded` with a time after setup ran. If that line is missing after 2 minutes, [create the proxy and tunnel client containers again](https://platform.claude.com/docs/en/agents-and-tools/mcp-tunnels/claude-enterprise/apply-a-change#apply-a-change) instead.
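
        You can also poll for the line. This sketch assumes that you pass the UTC time at which setup started, in the format that `date -u +%Y-%m-%dT%H:%M:%SZ` prints. The function name `wait_for_reload` and the 5-second interval are assumptions.

        ```bash
        # Hypothetical helper: poll the proxy log for about 2 minutes.
        # Assumes the argument is the UTC time at which setup started (RFC 3339).
        wait_for_reload() {
          local since="$1" tries=24   # 24 tries, 5 seconds apart (assumed interval)
          while [ "$tries" -gt 0 ]; do
            # --since drops older lines, and grep prints any match.
            if docker compose logs --since "$since" mcp-proxy 2>&1 |
              grep -F 'TLS certificate reloaded'; then
              return 0
            fi
            tries=$((tries - 1))
            sleep 5
          done
          echo "No reload logged after 2 minutes" >&2
          return 1
        }
        ```

        Passing a timestamp to `--since` keeps an earlier reload from counting as a match.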

        If you added hosts, [copy the new certificate to each one](https://platform.claude.com/docs/en/agents-and-tools/mcp-tunnels/claude-enterprise/several-installs#copy-a-new-certificate).
      </Tab>
    </Tabs>
  </Step>

  <Step title="Check the new CA">
    Print the CA fingerprint again, and compare it with the old one. If it hasn’t changed, revoke nothing, check this procedure’s conditions, and start again at **Delete the stored CA**.

    Otherwise, wait until no old pod is left (Helm) and each added host has the new server certificate (Docker Compose). Then, [test the tunnel with a tool call](https://platform.claude.com/docs/en/agents-and-tools/mcp-tunnels/claude-enterprise/check-a-tunnel#test-the-tunnel-with-a-tool-call).
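
    The fingerprint comparison can be sketched as follows, assuming that you recorded the old value as a SHA-256 hex string and can read a copy of the stored `ca.crt`. The function name `fingerprint_changed` is hypothetical.

    ```bash
    # Hypothetical helper: print the current fingerprint, and succeed only if it differs.
    # Assumes the first argument is the old SHA-256 fingerprint in hex.
    fingerprint_changed() {
      local old new
      # Normalize both values to lowercase hex with no colons.
      old=$(printf %s "$1" | tr -d : | tr A-F a-f)
      new=$(openssl x509 -in "$2" -noout -fingerprint -sha256 | cut -d= -f2 | tr -d : | tr A-F a-f)
      # Treat a missing value as a failure, not as a change.
      if [ -z "$old" ] || [ -z "$new" ]; then
        echo "Missing fingerprint" >&2
        return 1
      fi
      echo "$new"
      [ "$new" != "$old" ]
    }
    ```

    Run it as `fingerprint_changed <old-fingerprint> ca.crt`. If it fails, revoke nothing.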
  </Step>

  <Step title="Revoke the old CA and the setup token">
    <Warning>
      When a CA is revoked, requests fail immediately on any install that still uses it, until an Owner adds it again or you replace it.
    </Warning>

    When the test passes, ask an Owner to revoke the CA with the old fingerprint under **Certificates**.

    Keep the setup token until the test passes, too. Then, under **Setup tokens**, have an Owner revoke each setup token that you got for this replacement, unless it’s already revoked. On Helm, delete any `tunnel-setup` Secret with `kubectl -n mcp-tunnel delete secret tunnel-setup --ignore-not-found`.
  </Step>
</Steps>

## Replace your own CA

Use these steps only if you supplied a CA and its key, because they put the CA key in the deployment. The setup component issues each server certificate for 90 days and refuses a CA that expires sooner.

First, [prepare for the replacement](https://platform.claude.com/docs/en/agents-and-tools/mcp-tunnels/claude-enterprise/replace-the-ca#prepare-for-the-replacement). Then, follow these steps to replace your CA:

<Steps>
  <Step title="Record the old CA’s fingerprint">
    [Print the CA fingerprint](https://platform.claude.com/docs/en/agents-and-tools/mcp-tunnels/claude-enterprise/check-a-tunnel#print-the-ca-fingerprint) and record it.
  </Step>

  <Step title="Create the new CA">
    <Warning>
      Keep your company CA out of the deployment. Anyone who can read the namespace’s Secrets (Kubernetes) or `data/` (Docker Compose) can read the CA key.
    </Warning>

    In a new, empty directory, create a CA for this tunnel only.

    ```bash
    # Self-signed P-384 CA, valid for 1825 days, that cannot sign intermediate CAs (pathlen:0).
    (umask 077; openssl req -x509 -newkey ec -pkeyopt ec_paramgen_curve:secp384r1 \
      -pkeyopt ec_param_enc:named_curve -nodes -sha384 -days 1825 -keyout ca.key -out ca.crt \
      -config <(printf '%s\n' '[req]' prompt=no distinguished_name=dn x509_extensions=ca \
        '[dn]' 'CN=MCP Tunnel CA' '[ca]' basicConstraints=critical,CA:TRUE,pathlen:0 \
        keyUsage=critical,keyCertSign,cRLSign subjectKeyIdentifier=hash))
    ```
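
    Before anyone adds the CA to the tunnel, you might want to inspect it and confirm that the key belongs to the certificate. This is a minimal sketch that compares public keys. The function name `check_ca_pair` is hypothetical.

    ```bash
    # Hypothetical helper: show the CA details, then succeed only if the key matches.
    check_ca_pair() {
      local cert="$1" key="$2" cert_pub key_pub
      openssl x509 -in "$cert" -noout -subject -enddate -ext basicConstraints,keyUsage || return 1
      # Extract the public key from each file. The private key is never printed.
      cert_pub=$(openssl x509 -in "$cert" -noout -pubkey) || return 1
      key_pub=$(openssl pkey -in "$key" -pubout) || return 1
      [ "$cert_pub" = "$key_pub" ]
    }
    ```

    Run `check_ca_pair ca.crt ca.key && echo match` in the new directory.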
  </Step>

  <Step title="Add the new CA to the tunnel">
    With an Owner, [add the CA to the tunnel](https://platform.claude.com/docs/en/agents-and-tools/mcp-tunnels/claude-enterprise/manage-your-certificates#add-a-ca-to-the-tunnel).
  </Step>

  <Step title="Issue a server certificate from the new CA">
    <Tabs>
      <Tab title="Helm">
        <Warning>
          This step puts the new certificate in service, and `helm rollback` doesn’t undo that.
        </Warning>

        To issue the certificate, work in each cluster, and use your install’s name if it isn’t `mcp-tunnel`. Use a new Secret name in place of `tunnel-ca`.

        From the directory that holds the `ca.crt` and `ca.key` to deploy, create the CA’s Secret.

        ```bash
        kubectl -n mcp-tunnel create secret generic tunnel-ca \
          --from-file=ca.crt --from-file=ca.key
        ```

        Record the old Secret’s name from `certificates.caSecret`, then set that value to the new name.

        To run setup, upgrade with `setup.force=true` at your recorded chart version and digest. With Argo CD, instead run one full sync with `setup.skip: false`, then set it back to `true`.

        ```bash
        helm upgrade mcp-tunnel \
          oci://us-docker.pkg.dev/anthropic-public-registry/charts/tunnel:<chart-version>@<chart-digest> \
          -n mcp-tunnel \
          -f values.yaml \
          --set setup.force=true
        ```
      </Tab>

      <Tab title="Docker Compose">
        The command overwrites the old CA’s files in `data/own-ca/` before it runs setup. Before you run it the first time, and only then, put the old `ca.crt` (`sudo cat data/own-ca/ca.crt`) in your secrets manager with the old `ca.key`. Keep both until the old CA is revoked, because you need them to go back.
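
        If you aren’t sure whether an earlier attempt already overwrote the files, you can compare them with your records first. This sketch assumes that you recorded the old SHA-256 fingerprint as lowercase hex with no colons. The function name `old_ca_in_place` is hypothetical.

        ```bash
        # Hypothetical helper: succeed only if data/own-ca/ still holds the old CA certificate.
        # Assumes the argument is the old fingerprint as lowercase hex with no colons.
        old_ca_in_place() {
          local current
          current=$(sudo cat data/own-ca/ca.crt |
            openssl x509 -noout -fingerprint -sha256 | cut -d= -f2 | tr -d : | tr A-F a-f)
          [ -n "$current" ] && [ "$current" = "$1" ]
        }
        ```

        Run `old_ca_in_place <old-fingerprint>` from the deployment directory, and save `ca.crt` as the old certificate only if it succeeds.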

        Run the command from the deployment directory (on the [first host](https://platform.claude.com/docs/en/agents-and-tools/mcp-tunnels/claude-enterprise/several-installs#first-host) if you added hosts). Replace `/path/to` with the directory that holds the new CA.

        ```bash
        # Copy the new CA as read-only files owned by UID 65532, then run setup.
        sudo install -m 0400 -o 65532 -g 65532 /path/to/ca.crt /path/to/ca.key data/own-ca/ &&
          docker compose run --rm -T setup
        ```
      </Tab>
    </Tabs>
  </Step>

  <Step title="Check the certificate, then restart or reload the proxy">
    From the directory that holds the new `ca.crt`, check that the new CA signed the stored certificate. If the check doesn’t print `OK`, revoke nothing. Instead, [correct any setup error](https://platform.claude.com/docs/en/agents-and-tools/mcp-tunnels/claude-enterprise/troubleshooting#setup-errors) and repeat the previous step, but don’t overwrite the old Secret name in your records.

    <Tabs>
      <Tab title="Helm">
        In each cluster, run these commands.

        ```bash
        kubectl -n mcp-tunnel get secret mcp-tunnel -o jsonpath='{.data.tls\.crt}' | base64 -d |
          openssl verify -no-CApath -no-CAstore -CAfile ca.crt &&
          kubectl -n mcp-tunnel rollout restart deployment/mcp-tunnel &&
          kubectl -n mcp-tunnel rollout status deployment/mcp-tunnel
        ```

        Wait until the rollout ends and `kubectl -n mcp-tunnel get pods -l app.kubernetes.io/component=gateway` shows no old pod.
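
        One way to detect a leftover pod is to count the `pod-template-hash` label values, which Kubernetes sets for each Deployment revision. This sketch assumes that the selector matches only this Deployment’s pods. The function name `old_pods_gone` is hypothetical.

        ```bash
        # Hypothetical helper: succeed only if all gateway pods share one revision.
        # Assumes the selector matches only pods of the mcp-tunnel Deployment.
        old_pods_gone() {
          local revisions
          # Print one hash per pod, including terminating pods, then count distinct values.
          revisions=$(kubectl -n mcp-tunnel get pods -l app.kubernetes.io/component=gateway \
            -o jsonpath='{range .items[*]}{.metadata.labels.pod-template-hash}{"\n"}{end}' |
            sort -u | grep -c .) || return 1
          [ "$revisions" -eq 1 ]
        }
        ```

        Use it only after the rollout ends, for example `until old_pods_gone; do sleep 5; done`. Before a restart, the old pods also share one revision.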

        To go back while the old CA is active and has more than 90 days left, set `certificates.caSecret` to the old name and run setup as in the previous step. Then, repeat this step with the old `ca.crt` before anyone revokes the new CA, and don’t revoke the old one. Finally, [revoke an unused certificate](https://platform.claude.com/docs/en/agents-and-tools/mcp-tunnels/claude-enterprise/repairs#revoke-an-unused-certificate) and delete the new Secret.
      </Tab>

      <Tab title="Docker Compose">
        On the same host, run the check. Replace `/path/to/mcp-tunnel` with the deployment directory.

        ```bash
        sudo cat /path/to/mcp-tunnel/data/tls.crt | openssl verify -no-CApath -no-CAstore -CAfile ca.crt
        ```

        From the deployment directory, rerun `docker compose logs --since 1h mcp-proxy` until it shows `TLS certificate reloaded` with a time after setup ran. If that line is missing after 2 minutes, [create the proxy and tunnel client containers again](https://platform.claude.com/docs/en/agents-and-tools/mcp-tunnels/claude-enterprise/apply-a-change#apply-a-change) instead.

        If you added hosts, [copy the new certificate to each one](https://platform.claude.com/docs/en/agents-and-tools/mcp-tunnels/claude-enterprise/several-installs#copy-a-new-certificate).

        To go back while the old CA is active and has more than 90 days left, repeat the previous step and this step with the old CA’s files, including the copy to each added host. Finish before anyone revokes the new CA, and don’t revoke the old one. Finally, [revoke an unused certificate](https://platform.claude.com/docs/en/agents-and-tools/mcp-tunnels/claude-enterprise/repairs#revoke-an-unused-certificate).
      </Tab>
    </Tabs>
  </Step>

  <Step title="Secure the new CA key">
    Move the new CA’s `ca.key` from the directory where you created it to your secrets manager.
  </Step>

  <Step title="Test the tunnel">
    When each install serves the new certificate, [test the tunnel with a tool call](https://platform.claude.com/docs/en/agents-and-tools/mcp-tunnels/claude-enterprise/check-a-tunnel#test-the-tunnel-with-a-tool-call).
  </Step>

  <Step title="Revoke the old CA">
    <Warning>
      When a CA is revoked, requests fail immediately on any install that still uses it, until an Owner adds it again or you replace it.
    </Warning>

    When the test passes, ask an Owner to revoke the CA with the old fingerprint under **Certificates**.
  </Step>

  <Step title="Delete the old CA’s Secret on Helm">
    In each cluster, delete the Secret whose name you recorded and any unused new Secret from a repeated step. Keep the `mcp-tunnel` Secret and the one that `certificates.caSecret` names.
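
    A small guard can keep a typo from deleting a Secret that’s in use. This is a minimal sketch that assumes you pass the current `certificates.caSecret` value yourself. The function name `delete_old_ca_secret` is hypothetical.

    ```bash
    # Hypothetical helper: delete a CA Secret unless it is one to keep.
    # Assumes the second argument is the current certificates.caSecret value.
    delete_old_ca_secret() {
      local old="$1" current="$2"
      if [ -z "$old" ] || [ -z "$current" ] ||
        [ "$old" = mcp-tunnel ] || [ "$old" = "$current" ]; then
        echo "Refusing to delete Secret: $old" >&2
        return 1
      fi
      kubectl -n mcp-tunnel delete secret "$old"
    }
    ```

    Run it as `delete_old_ca_secret <old-secret> <current-secret>`, once for each Secret to delete.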
  </Step>
</Steps>

## Replace the CA of your server certificate

If you supplied a server certificate, first [prepare for the replacement](https://platform.claude.com/docs/en/agents-and-tools/mcp-tunnels/claude-enterprise/replace-the-ca#prepare-for-the-replacement). Then, follow these steps to replace its CA:

<Steps>
  <Step title="Record the old CA’s fingerprint">
    Use the `ca.crt` of the CA that signed the deployed `tls.crt`. From the directory that holds that file, print its SHA-256 fingerprint and record it.

    ```bash
    # Print the fingerprint as lowercase hex with no colons.
    openssl x509 -in ca.crt -noout -fingerprint -sha256 | cut -d= -f2 | tr -d : | tr A-F a-f
    ```
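
    If you have several candidate CA certificates, you can test which one signed `tls.crt`. This sketch assumes that a root CA signed the certificate directly, with no intermediate. The function name `find_signing_ca` is hypothetical.

    ```bash
    # Hypothetical helper: print the first candidate CA that verifies the certificate.
    # Assumes a root CA signed the certificate directly, with no intermediate.
    find_signing_ca() {
      local cert="$1" ca
      shift
      for ca in "$@"; do
        # -no_check_time lets an expired CA or certificate still match.
        if openssl verify -no-CApath -no-CAstore -no_check_time \
          -CAfile "$ca" "$cert" >/dev/null 2>&1; then
          echo "$ca"
          return 0
        fi
      done
      return 1
    }
    ```

    Pass the server certificate first and then each candidate, as in `find_signing_ca tls.crt <ca-file> <ca-file>`.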
  </Step>

  <Step title="Create the new CA">
    Dedicate the new CA to the tunnel, and keep its certificate in a new directory.

    In your certificate system, create a self-signed root CA that meets all the [CA certificate requirements](https://platform.claude.com/docs/en/agents-and-tools/mcp-tunnels/claude-enterprise/certificate-requirements#ca-certificate-requirements). Save its certificate as `ca.crt`.
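
    As a partial check, you can confirm that the file is a self-signed CA certificate. This sketch doesn’t cover the other requirements, and the function name `is_self_signed_ca` is hypothetical.

    ```bash
    # Hypothetical helper: succeed only for a self-signed CA certificate.
    # Partial check only: it does not test the other CA certificate requirements.
    is_self_signed_ca() {
      # The certificate must be marked as a CA.
      openssl x509 -in "$1" -noout -ext basicConstraints | grep -F 'CA:TRUE' >/dev/null &&
        # Trust only this file, and check its signature on itself.
        openssl verify -no-CApath -no-CAstore -check_ss_sig -CAfile "$1" "$1"
    }
    ```

    Run `is_self_signed_ca ca.crt` in the new directory. An intermediate CA fails because its issuer isn’t among the trusted certificates.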
  </Step>

  <Step title="Add the new CA to the tunnel">
    With an Owner, [add the CA to the tunnel](https://platform.claude.com/docs/en/agents-and-tools/mcp-tunnels/claude-enterprise/manage-your-certificates#add-a-ca-to-the-tunnel).
  </Step>

  <Step title="Deploy a certificate from the new CA">
    [Renew your server certificate](https://platform.claude.com/docs/en/agents-and-tools/mcp-tunnels/claude-enterprise/manage-your-certificates#renew-your-server-certificate) from the new CA on every install, and use the new `ca.crt` to check it.
  </Step>

  <Step title="Stop serving the old certificate">
    <Tabs>
      <Tab title="Helm">
        In each cluster, run `kubectl -n mcp-tunnel rollout restart deployment/mcp-tunnel`.

        Wait until the rollout ends and `kubectl -n mcp-tunnel get pods -l app.kubernetes.io/component=gateway` shows no old pod.
      </Tab>

      <Tab title="Docker Compose">
        Continue only when each host meets one of these conditions:

        * `docker compose logs --since 1h mcp-proxy` shows `TLS certificate reloaded` with a time after you copied the new files.
        * You created its containers again after that copy.
      </Tab>
    </Tabs>
  </Step>

  <Step title="Test the tunnel">
    When each install serves the new certificate, [test the tunnel with a tool call](https://platform.claude.com/docs/en/agents-and-tools/mcp-tunnels/claude-enterprise/check-a-tunnel#test-the-tunnel-with-a-tool-call).
  </Step>

  <Step title="Revoke the old CA">
    <Warning>
      When a CA is revoked, requests fail immediately on any install that still uses it, until an Owner adds it again or you replace it.
    </Warning>

    When the test passes, ask an Owner to revoke the CA with the old fingerprint under **Certificates**.
  </Step>
</Steps>

## Reference

<CardGroup cols={2}>
  <Card title="Configuration" icon="settings" href="https://platform.claude.com/docs/en/agents-and-tools/mcp-tunnels/claude-enterprise/configuration">
    Proxy settings and chart values.
  </Card>

  <Card title="Setup repairs" icon="tool" href="https://platform.claude.com/docs/en/agents-and-tools/mcp-tunnels/claude-enterprise/repairs">
    Run setup again or revoke an unused CA.
  </Card>
</CardGroup>