---
title: Replace an MCP tunnel connect token in Claude Enterprise
url: https://platform.claude.com/docs/en/agents-and-tools/mcp-tunnels/claude-enterprise/replace-a-connect-token
description: Switch each install of a tunnel to a new connect token before an Owner revokes the old one.
---

The tunnel client in your [tunnel stack](https://platform.claude.com/docs/en/agents-and-tools/mcp-tunnels/claude-enterprise/overview#how-it-works) reads the [connect token](https://platform.claude.com/docs/en/agents-and-tools/mcp-tunnels/claude-enterprise/limits#tunnel-credentials) at startup and disconnects soon after the token expires. To use a new token, each install must start a tunnel client that reads it.

If the token leaked, [respond to the leaked credential](https://platform.claude.com/docs/en/agents-and-tools/mcp-tunnels/claude-enterprise/respond-to-a-leak) instead, even on a research preview tunnel.

If you already have a research preview tunnel in claude.ai, first read [Upgrading from research preview](https://platform.claude.com/docs/en/agents-and-tools/mcp-tunnels/claude-enterprise/migration#upgrading-from-research-preview). You can recognize such a tunnel by its page, which shows a **Beta** badge or **Beta token**, or has no **Connect tokens** section.

## Switch each install to a new token

An Owner (someone with the Owner or Primary Owner role) opens the tunnel’s page from [**Organization settings > Tunnels**](https://claude.ai/admin-settings/tunnels) in claude.ai. To get a new token, ask the Owner to do the following on that page:

<Steps>
  <Step title="Create the new token">
    Create a token under **Connect tokens**. Each token needs a unique name, so include the date in the name.
  </Step>

  <Step title="Hand it over">
    The token is shown only once. Send it through your secrets manager.
  </Step>

  <Step title="Leave the old token active">
    Don’t revoke the old token yet, because an install of the stack disconnects when its token is revoked.
  </Step>
</Steps>

Then record when the new token expires, and switch each install that uses the old token.

Unless a step says otherwise, these rules apply:

* **Helm:** Commands use `values.yaml` and the install name `mcp-tunnel`.
* **Docker Compose:** Commands run in the install’s deployment directory.
* **An install with [another install name](https://platform.claude.com/docs/en/agents-and-tools/mcp-tunnels/claude-enterprise/configuration#use-another-name):** Use that name in place of `mcp-tunnel` in every step and command for that install, including on linked pages.
* **Argo CD or `kubectl apply` (including Kustomize):** Follow the Helm instructions wherever your tool has none of its own.
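
If you switch several Kubernetes installs, one way to apply the install name rule is to keep the name in a variable. This is a minimal sketch: `INSTALL` and `gateway_pods` are hypothetical names, and it assumes the install name is also the namespace and the instance label, as `mcp-tunnel` is in the commands on this page.

```bash
# Assumption: the install name is both the namespace and the instance label.
INSTALL=mcp-tunnel  # replace with your install name

# Hypothetical helper: list this install's gateway pods.
# Extra arguments (for example, -o wide) are passed on to kubectl.
gateway_pods() {
  kubectl -n "$INSTALL" get pods \
    -l "app.kubernetes.io/instance=$INSTALL,app.kubernetes.io/component=gateway" "$@"
}
```

Run `gateway_pods` before you start to confirm that you are working on the intended install.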

<Tabs>
  <Tab title="Helm">
    If you create the token’s Secret yourself, create a new Secret instead of changing the existing one:

    <Steps>
      <Step title="Store the token in a new Secret">
        Store the new connect token in a new Secret.

        ```bash
        (
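          # Read the token without echoing it to the terminal.
          printf 'Connect token: '; read -rs TOKEN; echo
          # Pass it on stdin, under a timestamped Secret name, only if it isn't empty.
          [ -n "$TOKEN" ] && printf %s "$TOKEN" |
            kubectl -n mcp-tunnel create secret generic "tunnel-connect-$(date +%Y%m%d%H%M)" \
              --from-file=connect-token=/dev/stdin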
        )
        ```

        `kubectl` prints the new Secret’s name.
      </Step>

      <Step title="Switch to the new Secret">
        In your values, record the old Secret name from `tunnel.connectTokenSecret`, then replace it with the new name.

        [Apply the change](https://platform.claude.com/docs/en/agents-and-tools/mcp-tunnels/claude-enterprise/apply-a-change#apply-a-change), and wait until no old pod is left and each new pod is Ready (connected to Anthropic).

        If the new pods don’t become Ready, keep the old token active, set the old Secret name again, and apply that change.
      </Step>

      <Step title="Check the Secret in use">
        Print the name of the connect token Secret that each pod reads.

        ```bash
        kubectl -n mcp-tunnel get pods -l app.kubernetes.io/instance=mcp-tunnel,app.kubernetes.io/component=gateway \
          -o jsonpath='{..env[?(@.name=="TUNNEL_TOKEN")].valueFrom.secretKeyRef.name}'
        ```

        Continue only if the output holds the new name and no other.
      </Step>
    </Steps>
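
    The checks in the last two steps can be combined into one command that succeeds only when both pass. This is a sketch: `switch_complete` is a hypothetical name, the 120-second timeout is an arbitrary choice, and the selector and JSONPath come from **Check the Secret in use**.

    ```bash
    # Hypothetical helper: succeed only if every gateway pod reads the new Secret and is Ready.
    switch_complete() {
      local new_secret selector in_use
      new_secret=${1:?usage: switch_complete NEW_SECRET_NAME}
      selector=app.kubernetes.io/instance=mcp-tunnel,app.kubernetes.io/component=gateway

      # kubectl separates the names with spaces; reduce them to one line per distinct name.
      in_use=$(kubectl -n mcp-tunnel get pods -l "$selector" \
        -o jsonpath='{..env[?(@.name=="TUNNEL_TOKEN")].valueFrom.secretKeyRef.name}' |
        tr ' ' '\n' | sort -u)

      # An old pod still names the old Secret, so it fails this comparison.
      if [ "$in_use" != "$new_secret" ]; then
        printf 'Secrets in use:\n%s\n' "$in_use" >&2
        return 1
      fi

      # Assumption: 120 seconds is long enough for the new pods to become Ready.
      kubectl -n mcp-tunnel wait --for=condition=Ready pod -l "$selector" --timeout=120s
    }
    ```

    Run `switch_complete NEW_SECRET_NAME` with the name that `kubectl` printed. If it fails while old pods are still shutting down, run it again.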
  </Tab>

  <Tab title="Helm with a secrets tool">
    If a secrets tool writes the token into the Secret, keep that Secret and restart the pods:

    <Steps>
      <Step title="Write the new token">
        Have the tool write the new token, and confirm that the Secret holds it.
      </Step>

      <Step title="Restart the pods">
        Change `tunnel.tokenVersion` to any new value and [apply the change](https://platform.claude.com/docs/en/agents-and-tools/mcp-tunnels/claude-enterprise/apply-a-change#apply-a-change). Wait until no old pod is left and each new pod is Ready.
      </Step>
    </Steps>
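
    One way to confirm that the Secret holds the new token without printing either value is to compare their encoded forms. This is a sketch: `secret_holds_token` is a hypothetical name, and it assumes your tool writes the token under the `connect-token` key that the **Helm** tab uses.

    ```bash
    # Hypothetical helper: compare a token you paste with the value stored in a Secret.
    # The parentheses run it in a subshell, so TOKEN doesn't stay in your shell.
    secret_holds_token() (
      secret=${1:?usage: secret_holds_token SECRET_NAME}
      printf 'New connect token: ' >&2; read -rs TOKEN; echo >&2

      # Secrets store data in base64; remove the line breaks that base64 may add.
      expected=$(printf %s "$TOKEN" | base64 | tr -d '\n')
      # Assumption: the token is under the connect-token key.
      stored=$(kubectl -n mcp-tunnel get secret "$secret" -o jsonpath='{.data.connect-token}')

      if [ -n "$TOKEN" ] && [ "$stored" = "$expected" ]; then
        echo 'match'
      else
        echo 'no match'
        exit 1
      fi
    )
    ```

    The comparison is exact, so it also reports `no match` if the tool stored extra characters such as a trailing newline.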
  </Tab>

  <Tab title="Docker Compose">
    You briefly run a second tunnel client, so the tunnel must be below its [tunnel client limit](https://platform.claude.com/docs/en/agents-and-tools/mcp-tunnels/claude-enterprise/limits#tunnel-limits). To switch the host to the new token, run all steps in one shell.

    <Steps>
      <Step title="Store the new token">
        This step overwrites the stored token, so first make sure that your secrets manager holds the old one. Keep it there until the Owner revokes it.

        From the deployment directory, store the connect token in `data/connect-token`.

        ```bash
        (
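          # Clear any inherited value, so a failed sudo prompt can't store a stale token.
          TOKEN=
          sudo -v && printf 'Connect token: ' && read -rs TOKEN; echo
          # Write the file readable only by its owner (UID 65532), then list it.
          [ -n "$TOKEN" ] && printf %s "$TOKEN" |
            sudo install -m 0400 -o 65532 -g 65532 /dev/stdin data/connect-token &&
            sudo ls -l data/connect-token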
        )
        ```

        Confirm that the listing shows the current time and a size above zero.
      </Step>

      <Step title="Start a second tunnel client">
        The second tunnel client reads the new token.

        ```bash
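        # Record the existing container, then add a second one without recreating the first.
        OLD=$(docker compose ps -aq tunnel-client)
        docker compose up -d --no-deps --no-recreate --scale tunnel-client=2 tunnel-client
        # The container that isn't $OLD is the new one.
        NEW=$(docker compose ps -aq tunnel-client | grep -v "$OLD")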
        ```
      </Step>

      <Step title="Stop the old tunnel client">
        This command stops and removes the old tunnel client only if the new one has authenticated and hasn’t logged `at capacity`.

        ```bash
        sleep 5; docker logs "${NEW:?}" 2>&1 | grep "at capacity" ||
          { docker logs "$NEW" 2>&1 | grep "relay authenticated" && docker stop "$OLD" && docker rm "$OLD"; }
        ```

        Act on the output:

        * **`relay authenticated`:** Continue.
        * **Nothing:** Run the command again.
        * **Nothing a second time or `at capacity`:** [Remove the second tunnel client](https://platform.claude.com/docs/en/agents-and-tools/mcp-tunnels/claude-enterprise/replace-a-connect-token#if-the-second-tunnel-client-fails).
      </Step>
    </Steps>
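
    Before you report the host as switched, you can check that the new tunnel client is the only one left and is still running. This is a sketch: `only_new_client_left` is a hypothetical name, and it assumes you run it in the same shell, where `NEW` is still set.

    ```bash
    # Hypothetical helper: succeed only if $NEW is the sole tunnel-client container and is running.
    only_new_client_left() {
      # Assumption: NEW was set earlier in this shell.
      [ -n "${NEW:-}" ] || return 1
      # -a includes stopped containers, so a leftover old client fails this check.
      [ "$(docker compose ps -aq tunnel-client)" = "$NEW" ] || return 1
      [ "$(docker inspect -f '{{.State.Running}}' "$NEW")" = true ]
    }
    ```

    For example, `only_new_client_left && echo switched` prints `switched` only when both conditions hold.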
  </Tab>
</Tabs>

## Revoke the old token

Wait until no install uses the old token. After the Owner revokes it, don’t roll back to a revision that names an old Secret, because that Secret holds the revoked token or no longer exists. To revoke the token and delete any old Secret, follow these steps:

<Steps>
  <Step title="Have the Owner revoke it">
    Ask the Owner to find the token by its partial **Token** value and select **Revoke** in its three-dot menu.
  </Step>

  <Step title="Delete any old Secret">
    In each cluster where you created a new Secret, delete the old Secret whose name you recorded.
  </Step>
</Steps>
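
The deletion step can be guarded so that it refuses to remove a Secret that a gateway pod still reads. This is a sketch: `delete_old_secret` is a hypothetical name, and it reuses the selector and JSONPath from **Check the Secret in use**.

```bash
# Hypothetical helper: delete a Secret only if no gateway pod reads its token from it.
delete_old_secret() {
  local old_secret in_use
  old_secret=${1:?usage: delete_old_secret OLD_SECRET_NAME}

  # Stop if the pods can't be listed, rather than treating that as "not in use".
  in_use=$(kubectl -n mcp-tunnel get pods \
    -l app.kubernetes.io/instance=mcp-tunnel,app.kubernetes.io/component=gateway \
    -o jsonpath='{..env[?(@.name=="TUNNEL_TOKEN")].valueFrom.secretKeyRef.name}') || return 1

  # The surrounding spaces make this match whole names only.
  case " $in_use " in
    *" $old_secret "*)
      echo "A pod still reads $old_secret; not deleting it." >&2
      return 1
      ;;
  esac

  kubectl -n mcp-tunnel delete secret "$old_secret"
}
```

Run `delete_old_secret OLD_SECRET_NAME` in each cluster with the name you recorded there.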

## If the second tunnel client fails

On Docker Compose, the old tunnel client keeps serving. If it restarts, it reads the stored token, which is now the new one. Recover in the same shell:

<Steps>
  <Step title="Remove the second tunnel client">
    Find the cause in the output of `docker logs "$NEW"`, then run `docker rm -f "$NEW"`.
  </Step>

  <Step title="Restore the old token if needed">
    If you can’t correct the cause immediately, store the old token again with the command in **Store the new token**.
  </Step>

  <Step title="Correct what failed">
    Correct the cause. For `at capacity`, follow [The tunnel is at capacity](https://platform.claude.com/docs/en/agents-and-tools/mcp-tunnels/claude-enterprise/troubleshooting#the-tunnel-is-at-capacity).
  </Step>

  <Step title="Repeat the switch">
    Start again at **Store the new token**.
  </Step>
</Steps>
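
Because `docker logs` can’t read a removed container, you may want to save the logs before the removal in the first step. This is a sketch: `remove_second_client` and the log file argument are hypothetical, and it assumes `OLD` and `NEW` are still set in the shell.

```bash
# Hypothetical helper: save the second client's logs to a file, then remove it.
remove_second_client() {
  local log
  log=${1:?usage: remove_second_client LOG_FILE}

  # Assumption: OLD and NEW were set earlier in this shell.
  # Refuse to run if NEW is empty or points at the client that is still serving.
  if [ -z "${NEW:-}" ] || [ "$NEW" = "${OLD:-}" ]; then
    echo 'NEW does not name a second tunnel client.' >&2
    return 1
  fi

  docker logs "$NEW" >"$log" 2>&1 || return 1
  docker rm -f "$NEW" >/dev/null || return 1

  if grep -q 'at capacity' "$log"; then
    echo 'at capacity'
  else
    echo "Read $log for the cause."
  fi
}
```

For example, run `remove_second_client failed-client.log` and keep the file until the switch succeeds.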

## Reference

<CardGroup cols={2}>
  <Card title="Configuration" icon="settings" href="https://platform.claude.com/docs/en/agents-and-tools/mcp-tunnels/claude-enterprise/configuration">
    Proxy settings and chart values.
  </Card>

  <Card title="Limits and credentials" icon="list" href="https://platform.claude.com/docs/en/agents-and-tools/mcp-tunnels/claude-enterprise/limits">
    Credential lifetimes and maximums.
  </Card>
</CardGroup>
