---
title: Respond to a compromised MCP tunnel in Claude Enterprise
url: https://platform.claude.com/docs/en/agents-and-tools/mcp-tunnels/claude-enterprise/respond-to-a-compromise
description: Archive and replace a compromised tunnel, or check each tunnel after an Owner account compromise.
---

An intruder with the connect token and a certificate’s private key from your [tunnel stack](https://platform.claude.com/docs/en/agents-and-tools/mcp-tunnels/claude-enterprise/overview#how-it-works) can run a proxy that Anthropic trusts and use it to read your requests.

The response to a compromise shuts the tunnel down and replaces it.

## When to respond to a compromise

Respond to a compromise when you:

* Could have exposed both a [connect token and a setup token](https://platform.claude.com/docs/en/agents-and-tools/mcp-tunnels/claude-enterprise/limits#tunnel-credentials)
* Could have exposed the private key of your certificate authority (CA) or server certificate, or the `mcp-tunnel` Secret or `data/` directory that can hold it
* Suspect an intruder in a cluster or host that runs the stack, or in an Owner’s account or session
* Checked each install’s CA fingerprint, and nobody can account for a CA or token on the tunnel
* Failed twice to revoke a leaked token

If you suspect an intruder in a cluster or host, respond for each tunnel that has an install there.
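
A minimal sketch for finding those installs follows. It assumes that gateway pods carry the `app.kubernetes.io/component=gateway` and `app.kubernetes.io/instance` labels that the stop commands on this page select. The function name `list_installs` is hypothetical.

```bash
# Hypothetical helper: list candidate installs in each named cluster context and on this host.
list_installs() {
  local ctx
  for ctx in "$@"; do
    echo "== cluster context: $ctx"
    # Assumption: gateway pods carry this label. -L adds the install name as a column.
    kubectl --context "$ctx" get pods --all-namespaces \
      -l app.kubernetes.io/component=gateway -L app.kubernetes.io/instance
  done
  echo "== Docker Compose projects on this host"
  # -a includes stopped projects.
  docker compose ls -a
}
```

For example, run `list_installs prod-a prod-b` with your own context names. The output can include gateways from other software and misses a Kubernetes install that has no pods, so compare it with your records.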

If the tunnel’s page shows a **Beta** badge or a **Beta token**, or has no **Connect tokens** section, first [respond for a research preview tunnel](https://platform.claude.com/docs/en/agents-and-tools/mcp-tunnels/claude-enterprise/respond-to-a-leak#if-you-have-a-research-preview-tunnel). Skip those steps if they sent you here.

If none of the cases in the list applies, [respond to a leaked token](https://platform.claude.com/docs/en/agents-and-tools/mcp-tunnels/claude-enterprise/respond-to-a-leak#respond-to-a-leaked-token) instead.

Otherwise, two people start the response together:

* **An Owner (Owner or Primary Owner)** starts at [Archive the tunnel](https://platform.claude.com/docs/en/agents-and-tools/mcp-tunnels/claude-enterprise/respond-to-a-compromise#archive-the-tunnel) and does the steps that name the Owner.
* **The engineer who runs the stack** starts at [Save the logs](https://platform.claude.com/docs/en/agents-and-tools/mcp-tunnels/claude-enterprise/respond-to-a-compromise#save-the-logs), does the steps that don’t name the Owner, and runs the commands in each cluster and host. After **Save the logs**, the engineer continues only for an archived tunnel. The check of each tunnel is the exception.

If your organization doesn’t have [access to MCP tunnels](https://platform.claude.com/docs/en/agents-and-tools/mcp-tunnels/claude-enterprise/overview#get-access), the tunnel’s page shows a **Tunnel token** instead of a banner or **Beta token**. Choose your steps by what you can do with that token:

* **You can show its value:** Follow the steps for a tunnel whose banner says “This is a beta tunnel.”
* **You can only rotate it:** Follow the steps for a tunnel with a **Beta token**.

## Archive the tunnel (Owner)

<Warning>
  Archiving is permanent. Afterward, you must add your connectors again with new URLs.
</Warning>

If only an Owner’s account could be compromised, [check each tunnel](https://platform.claude.com/docs/en/agents-and-tools/mcp-tunnels/claude-enterprise/respond-to-a-compromise#if-an-owners-account-could-be-compromised) first, and archive only the tunnels that have an unknown certificate or token. If no tunnel has one, stop here and tell the engineer. Do the later steps only for an archived tunnel.

Unless the tunnel is already archived, go to [**Organization settings > Tunnels**](https://claude.ai/admin-settings/tunnels) and select **Archive** in the tunnel’s three-dot menu. Archiving closes the tunnel’s connections. Then, tell the engineer.

If either of the following cases applies, [check each tunnel](https://platform.claude.com/docs/en/agents-and-tools/mcp-tunnels/claude-enterprise/respond-to-a-compromise#if-an-owners-account-could-be-compromised) before you continue:

* An Owner’s account could also be compromised. Secure it first.
* A cluster or host could be exposed, and the tunnel’s page showed “Use connect tokens for this tunnel” or a **Beta token**. If you have to check a tunnel on a release before 3.0.0, ask your Anthropic account team for the check, and revoke no certificate until then.

## Revoke the tunnel’s tokens (Owner)

Skip this step for a tunnel whose banner said “This is a beta tunnel.”

Archiving doesn’t revoke the tokens. On the **Tunnels** page, set **Status** to **All** and open the archived tunnel. Revoke each token under **Setup tokens** and **Connect tokens**. If a revoke fails, tell the engineer.

## Save the logs

Save the logs to `~/tunnel-logs.txt`. Use a different file name for each additional install or project. Spend at most 1 minute on this step.

Unless a step says otherwise, these rules apply:

* **Helm:** Commands use `values.yaml` and the name `mcp-tunnel`.
* **Docker Compose:** Commands run in the install’s deployment directory.
* **An install with [another install name](https://platform.claude.com/docs/en/agents-and-tools/mcp-tunnels/claude-enterprise/configuration#use-another-name):** Use that name in place of `mcp-tunnel` in each of its steps and commands, including on linked pages.
* **Argo CD or `kubectl apply` (including Kustomize):** Follow the Helm instructions wherever your tool has none of its own.

<Tabs>
  <Tab title="Helm">
    ```bash
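    # Save logs from the current containers (false), then from their previous instances (true).
    # umask 077 makes a new log file readable only by you.
    for p in false true; do
      (umask 077; kubectl logs -n mcp-tunnel -l app.kubernetes.io/instance=mcp-tunnel --previous=$p \
        --all-containers --prefix --timestamps --tail=-1 --ignore-errors --request-timeout=20s >> ~/tunnel-logs.txt)
    done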
    ```
  </Tab>

  <Tab title="Docker Compose">
    ```bash
    (umask 077; docker compose logs --timestamps > ~/tunnel-logs.txt)
    ```

    If `docker compose ls -a` shows other projects from the deployment directory, repeat the command for each with `-p <name>` before `logs`. Change the file name each time, because `>` overwrites the file.
  </Tab>
</Tabs>
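
With several installs or projects, a sketch like this one gives each its own file. It reuses the commands from the tabs and assumes that a Helm install’s name is also its namespace. The function names and the file name pattern are hypothetical.

```bash
# Hypothetical helper: save the logs of one Helm install to its own file.
# Assumption: the install name is also the namespace.
save_helm_logs() {
  local ctx=$1 name=$2 p
  # Context names can hold "/" or ":", so replace characters that are unsafe in a file name.
  local out="$HOME/tunnel-logs-${ctx//[^A-Za-z0-9._-]/_}-$name.txt"
  for p in false true; do
    (umask 077; kubectl --context "$ctx" logs -n "$name" -l "app.kubernetes.io/instance=$name" \
      --previous="$p" --all-containers --prefix --timestamps --tail=-1 --ignore-errors \
      --request-timeout=20s >> "$out")
  done
}

# Hypothetical helper: save the logs of each named Compose project to its own file.
# Run it in the deployment directory.
save_compose_logs() {
  local project
  for project in "$@"; do
    (umask 077; docker compose -p "$project" logs --timestamps > "$HOME/tunnel-logs-$project.txt")
  done
}
```

For example, run `save_helm_logs prod-a mcp-tunnel` once for each install, or pass the project names from `docker compose ls -a` to `save_compose_logs`.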

The files can hold sensitive data. Copy each one to a safe system, but don’t delay the next step.
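
One way to copy them is sketched here, assuming that `sha256sum` and `scp` are available and that you can reach the safe system over SSH. The function name `copy_logs` and the checksum step are illustrative additions.

```bash
# Hypothetical helper: record a checksum for each log file, then copy both to another system.
copy_logs() {
  local dest=$1 f
  shift
  for f in "$@"; do
    # Store the bare file name in the checksum file so that it verifies on the other system.
    (cd "$(dirname "$f")" && umask 077 &&
      sha256sum "$(basename "$f")" > "$(basename "$f").sha256") || return 1
    # -p keeps modes and times. The timeout stops an unreachable host from delaying you.
    scp -p -o ConnectTimeout=10 "$f" "$f.sha256" "$dest" || return 1
  done
}
```

For example, run `copy_logs responder@safe-host.example.com:incident/ ~/tunnel-logs*.txt` with your own destination, and verify the copies there with `sha256sum -c`. If the host could be compromised, pull the files from the safe system instead, so that you don’t use its credentials on that host.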

## Stop the tunnel stack immediately

Run these commands, which end any calls in progress, as soon as the Owner has archived the tunnel and not before. If you stop the stack first, an attacker’s tunnel client could be the only one connected.

<Tabs>
  <Tab title="Helm">
    With Argo CD, turn off automated sync first. With Argo CD or `kubectl apply`, leave out the `helm uninstall` line.

    ```bash
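    # Delete the controllers but leave their pods, so that nothing recreates a pod.
    kubectl delete deployment,replicaset -n mcp-tunnel -l app.kubernetes.io/instance=mcp-tunnel --cascade=orphan
    # Stop the gateway pods with a 1-second grace period.
    kubectl delete pod -n mcp-tunnel --grace-period=1 \
      -l app.kubernetes.io/instance=mcp-tunnel,app.kubernetes.io/component=gateway
    helm uninstall mcp-tunnel -n mcp-tunnel
    # List the pods that remain.
    kubectl -n mcp-tunnel get pods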
    ```

    If the last command lists a tunnel pod, run the commands again. Only these pods can stay:

    * The `mcp-tunnel-setup` pods of a failed setup Job, until you delete the stored credentials
    * With Argo CD, finished pods of the `mcp-tunnel-cert-renew` CronJob
  </Tab>

  <Tab title="Docker Compose">
    ```bash
    docker compose down -t 0
    ```

    If the deployment directory has other projects, stop each one with `docker compose -p <name> down -t 0`.
  </Tab>
</Tabs>
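
With Argo CD, automated sync has to be off before the delete commands run. A minimal sketch follows, assuming that the Application is in the `argocd` namespace and that you can patch it with `kubectl`. The function name `pause_argocd_sync` is hypothetical.

```bash
# Hypothetical helper: print the automated sync settings of an Application, then remove them.
# Assumption: the Application is in the argocd namespace unless you pass another one.
pause_argocd_sync() {
  local app=$1 ns=${2:-argocd} previous
  previous=$(kubectl -n "$ns" get applications.argoproj.io "$app" \
    -o jsonpath='{.spec.syncPolicy.automated}') || return 1
  # Record this line so that you can restore the settings later.
  echo "Previous automated sync settings: ${previous:-none}"
  # In a JSON merge patch, null deletes the field.
  kubectl -n "$ns" patch applications.argoproj.io "$app" --type merge \
    -p '{"spec":{"syncPolicy":{"automated":null}}}'
}
```

For example, run `pause_argocd_sync mcp-tunnel` with your Application’s name. If an ApplicationSet or a parent Application manages it, the change can be reverted, so make it at that source too.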

If you haven’t copied the log files, copy them now.
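
To filter out the pods that can stay on Kubernetes, you could use a sketch like this one. It assumes that the install name is also the namespace and that Job and CronJob pods start with the `-setup-` and `-cert-renew-` name prefixes. The function name `unexpected_pods` is hypothetical.

```bash
# Hypothetical helper: print each pod that is not on the list of pods that can stay.
# Pass "argo" as the second argument for an install that Argo CD manages.
unexpected_pods() {
  local name=$1 tool=${2:-helm} pods
  # Fail instead of printing an empty list when kubectl fails.
  pods=$(kubectl -n "$name" get pods --no-headers \
    -o custom-columns=NAME:.metadata.name,PHASE:.status.phase) || return 1
  printf '%s\n' "$pods" | awk -v n="$name" -v tool="$tool" '
    NF == 0 { next }
    # Assumption: setup Job pods are named <install>-setup-<suffix>.
    index($1, n "-setup-") == 1 { next }
    # With Argo CD, finished renewal pods can stay.
    tool == "argo" && index($1, n "-cert-renew-") == 1 && ($2 == "Succeeded" || $2 == "Failed") { next }
    { print $1 }'
}
```

If `unexpected_pods mcp-tunnel` prints a tunnel pod, run the stop commands again. The output also lists unrelated pods that share the namespace.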

## Remove the connectors (Owner)

Skip this step if the tunnel’s connectors are already removed. In [**Organization settings > Connectors**](https://claude.ai/admin-settings/connectors), remove each custom connector that points at the tunnel domain.

## Notify Anthropic and investigate

Report and investigate the incident:

<Steps>
  <Step title="Notify Anthropic">
    Contact your Anthropic account team, and report any revoke that failed.
  </Step>

  <Step title="Rotate OAuth tokens and secrets">
    For each server that the tunnel routes to, including any authorization server, rotate the OAuth tokens and secrets that it issued.
  </Step>

  <Step title="Review the logs">
    Review the saved logs and your MCP servers’ logs for unrecognized activity.
  </Step>
</Steps>
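
For the log review, it can help to narrow the saved files to the suspected time window. This sketch assumes that the first timestamp on each line is the one that `--timestamps` added and that all timestamps use the same time zone. The function name `logs_between` is hypothetical.

```bash
# Hypothetical helper: print lines whose first timestamp falls between FROM and TO, inclusive.
# Assumption: timestamps look like 2025-01-31T09:15:00 and share one time zone.
logs_between() {
  local from=$1 to=$2
  shift 2
  LC_ALL=C awk -v from="$from" -v to="$to" '
    match($0, /[0-9][0-9][0-9][0-9]-[0-9][0-9]-[0-9][0-9]T[0-9][0-9]:[0-9][0-9]:[0-9][0-9]/) {
      # Timestamps in this format sort in time order, so a string comparison is enough.
      ts = substr($0, RSTART, RLENGTH)
      if (ts >= from && ts <= to) print FILENAME ": " $0
    }' "$@"
}
```

For example, run `logs_between 2025-01-31T08:00:00 2025-01-31T12:00:00 ~/tunnel-logs*.txt` with your own times. Lines without a timestamp are left out, so keep the full files.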

## Delete the stored credentials

To delete the credentials, follow these steps:

<Steps>
  <Step title="Decide what to keep and what to delete">
    If your security team needs evidence, first put one copy in encrypted offline storage, and keep it. What you delete includes your own CA, if you deployed one, and every backup other than the evidence copy.
  </Step>

  <Step title="Handle what can still run">
    If the tunnel’s banner said “This is a beta tunnel,” don’t reuse its Helm values or Docker Compose directory. Remove what can still run:

    * **Docker Compose:** Remove the [daily renewal](https://platform.claude.com/docs/en/agents-and-tools/mcp-tunnels/claude-enterprise/setup-docker-compose#schedule-certificate-renewal) unless you reuse the directory.
    * **Argo CD:** If you don’t reuse the Application, delete it, because automated sync brings the Deployment back.
    * **`kubectl apply`:** Delete the resources in this install’s manifests from the cluster.
  </Step>

  <Step title="Delete the credentials">
    Delete the credentials so that a new install doesn’t use the CA again. Use the install’s own cluster context, name, and directory.

    <Tabs>
      <Tab title="Helm">
        With `kubectl -n mcp-tunnel get secrets`, find the `mcp-tunnel` Secret and each one that you created for a token, a CA, or a certificate.

        | Secret | What it holds |
        | ----- | ----- |
        | `mcp-tunnel` | CA and server certificate, stored by setup |
        | `tunnel-connect` | Connect token |
        | `tunnel-setup` | Setup token |
        | `tunnel-ca` | Your own CA |
        | `tunnel-tls` | Your own server certificate |

        Change the `delete secret` command to name each Secret that you found. A name can differ from the table, because it changes when you replace a connect token or your own CA.

        ```bash
        kubectl -n mcp-tunnel delete secret mcp-tunnel tunnel-connect
        kubectl -n mcp-tunnel get pods,secrets
        ```

        Check that the list shows nothing from this install, apart from any renewal pods that stay on Argo CD. If a failed setup Job or its pods remain, remove the Job and its objects.

        ```bash
        kubectl delete job,sa,role,rolebinding,netpol -n mcp-tunnel \
          --field-selector metadata.name=mcp-tunnel-setup
        ```

        With Argo CD, if an object stays, remove its `argocd.argoproj.io/hook-finalizer` finalizer, for example with `kubectl edit`.
      </Tab>

      <Tab title="Docker Compose">
        Delete `data/` by its full path to protect other directories with that name.

        ```bash
        sudo rm -r /path/to/mcp-tunnel/data
        ```
      </Tab>
    </Tabs>

    When no install uses the CA, delete any backup of these credentials, but keep any evidence copy.
  </Step>
</Steps>
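
The evidence copy from the first step has to exist before you delete anything. One way to make it is sketched here with GnuPG, which is an assumption rather than a requirement. It also assumes that your security team’s public key is imported and trusted. The function names are hypothetical.

```bash
# Hypothetical helpers: write one encrypted evidence copy.
# Assumption: the GnuPG public key of the recipient is imported and trusted.
# set -C refuses to overwrite a file, and pipefail reports a failure of the first command.

# Helm: encrypt the named Secrets from one namespace.
evidence_from_secrets() {
  local recipient=$1 out=$2 ns=$3
  shift 3
  (umask 077; set -C -o pipefail
   kubectl -n "$ns" get secret "$@" -o yaml | gpg --encrypt --recipient "$recipient" > "$out")
}

# Docker Compose: encrypt a tar archive of the data/ directory.
evidence_from_data_dir() {
  local recipient=$1 out=$2 dir=$3
  (umask 077; set -C -o pipefail
   sudo tar -C "$dir" -cf - data | gpg --encrypt --recipient "$recipient" > "$out")
}
```

For example, run `evidence_from_data_dir security@example.com ~/tunnel-data.tar.gpg /path/to/mcp-tunnel` with your own values. Streaming into `gpg` avoids writing an unencrypted copy to disk. If the function fails, don’t rely on the output file.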

## Set up a new tunnel

To restore service, the Owner and the engineer follow these steps:

<Steps>
  <Step title="Rebuild what could be compromised">
    If a cluster or host could be compromised, rebuild or replace it.
  </Step>

  <Step title="Choose your files">
    Follow the first case that applies, if any:

    * **The old tunnel’s banner said “This is a beta tunnel”:** Use new files. On Helm, start from a new `values.yaml`, because chart 3 refuses the values and images of the research preview’s chart 2. On Docker Compose, use a new directory, because the old `.env` can hold the old token or key.
    * **You keep your Helm values or `.env`:** Read [Update the files that you reuse](https://platform.claude.com/docs/en/agents-and-tools/mcp-tunnels/claude-enterprise/respond-to-a-compromise#if-you-reuse-your-files).
  </Step>

  <Step title="Set up the new tunnel">
    Follow the [Helm setup](https://platform.claude.com/docs/en/agents-and-tools/mcp-tunnels/claude-enterprise/setup) or [Docker Compose setup](https://platform.claude.com/docs/en/agents-and-tools/mcp-tunnels/claude-enterprise/setup-docker-compose). Use new tokens and a new CA, and add the connectors again.
  </Step>
</Steps>
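
Before you start the setup, a check like this sketch can confirm that the old CA is gone. It assumes that the install name is also the namespace and the name of the Secret that setup stores. The function names are hypothetical.

```bash
# Hypothetical helper: succeed only if the install Secret and any other named Secrets are gone.
# Assumption: the install name is also the namespace and the name of the stored Secret.
helm_credentials_gone() {
  local name=$1 left
  shift
  left=$(kubectl -n "$name" get secret "$name" "$@" --ignore-not-found -o name) || return 2
  [ -z "$left" ] || { echo "Still present: $left" >&2; return 1; }
}

# Hypothetical helper: succeed only if data/ is missing or empty.
compose_credentials_gone() {
  local dir=$1 left
  [ -e "$dir/data" ] || return 0
  left=$(sudo ls -A "$dir/data") || return 2
  [ -z "$left" ] || { echo "Still present in data/: $left" >&2; return 1; }
}
```

For example, run `helm_credentials_gone mcp-tunnel tunnel-connect tunnel-ca` before you create Secrets for the new tokens. A status of 2 means that the check itself failed.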

### Update the files that you reuse

After the Owner creates the new tunnel and before you install, put its ID and domain in your files.

<Tabs>
  <Tab title="Helm">
    Change `tunnel.id` and `tunnel.domain`, and set `tunnel.connectTokenSecret` to the new token’s Secret.

    With Argo CD, make the changes in the Application and keep its name, which is safe to reuse because its stack is stopped. Record your [`setup.skip` value](https://platform.claude.com/docs/en/agents-and-tools/mcp-tunnels/claude-enterprise/configuration#argo-cd), then set `setup.skip: false`. After the first successful sync, restore your earlier value and automated sync.
  </Tab>

  <Tab title="Docker Compose">
    Change `TUNNEL_ID` and `TUNNEL_DOMAIN` in `.env`. Instead of the commands in [Prepare the deployment directory](https://platform.claude.com/docs/en/agents-and-tools/mcp-tunnels/claude-enterprise/setup-docker-compose#prepare-the-deployment-directory), run `sudo install -d -m 0700 -o 65532 -g 65532 data` in your directory.
  </Tab>
</Tabs>
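
A minimal sketch of the `.env` change follows, with a search for old values that also works on `values.yaml`. It assumes that `.env` holds plain `KEY=value` lines. The function names are hypothetical.

```bash
# Hypothetical helper: set the new tunnel ID and domain in an env file.
# Assumption: the file has plain TUNNEL_ID=... and TUNNEL_DOMAIN=... lines.
update_env() {
  local file=$1 id=$2 domain=$3
  # Stop if either key is missing, because sed would change nothing for it.
  grep -q '^TUNNEL_ID=' "$file" && grep -q '^TUNNEL_DOMAIN=' "$file" || return 1
  # A backup suffix keeps -i portable across GNU and BSD sed. Remove the backup afterward.
  sed -i.pre-update -e "s|^TUNNEL_ID=.*|TUNNEL_ID=$id|" \
    -e "s|^TUNNEL_DOMAIN=.*|TUNNEL_DOMAIN=$domain|" "$file" && rm -- "$file.pre-update"
}

# Hypothetical helper: print each line that still holds the old ID or domain.
find_old_values() {
  local old_id=$1 old_domain=$2
  shift 2
  grep -nHF -e "$old_id" -e "$old_domain" -- "$@"
}
```

After the change, `find_old_values` with the old tunnel’s ID and domain should print nothing for the files that you reuse.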

## Check each tunnel

Do this check when a step sends you here. If an Owner’s account could be compromised, secure it first. Then, check each active tunnel.

<Warning>
  When a CA is revoked, requests fail immediately on any install that still uses it, until an Owner adds it again or you replace it.
</Warning>

Never add a CA again if its key could be exposed.

To check the tunnel’s certificates and tokens, the engineer lists the CAs that should be there, and the Owner compares:

<Steps>
  <Step title="List the CAs in use">
    [Print the CA fingerprint](https://platform.claude.com/docs/en/agents-and-tools/mcp-tunnels/claude-enterprise/check-a-tunnel#print-the-ca-fingerprint) of each install of the tunnel, including stopped ones and any that share a cluster or host. Use each install’s own name and cluster context on Helm or its own deployment directory on Docker Compose. An added host uses its first host’s CA.
  </Step>

  <Step title="Add any other CA that a proxy might still serve">
    The Owner helps with this step.

    The proxy can still use an old CA that the fingerprint command doesn’t print. Add the old fingerprint from your records in either of these cases:

    * A CA replacement failed or isn’t finished, or a CA was lost, and a proxy, including one on an added host, might still serve the old server certificate.
    * An install that has ever connected to this tunnel prints either nothing or a fingerprint that an Owner doesn’t find under **Certificates**.

    If you went back to the old CA, and a proxy, including one on an added host, might still serve a certificate from the new one, add the new CA’s fingerprint.
  </Step>

  <Step title="Allow for a CA that you have no record of">
    A CA from the previous step, old or new, accounts for one certificate in the next step only if all of these are true:

    * A case in the previous step applies, including a return to the old CA.
    * A running proxy might still serve that CA.
    * You have no record of its fingerprint.

    If all three are true, the Owner revokes no certificate on the tunnel, contacts your Anthropic account team, and still checks the tokens.
  </Step>

  <Step title="Compare the list with the tunnel’s page (Owner)">
    The engineer gives the list to the Owner, who compares **Certificates** with it and checks each token. Follow the first case that applies, if any:

    * **A certificate or token is unknown:** No cluster or host uses it, and no Owner recognizes it. Revoke it unless the previous step rules that out. In either case, [respond to a compromised MCP tunnel](https://platform.claude.com/docs/en/agents-and-tools/mcp-tunnels/claude-enterprise/respond-to-a-compromise).
    * **Your CA was revoked:** Calls fail until the CA is replaced. If a connect token leaked, first have [new connect tokens](https://platform.claude.com/docs/en/agents-and-tools/mcp-tunnels/claude-enterprise/respond-to-a-leak#deploy-new-connect-tokens) deployed. Then, ask the engineer to follow [If the CA was revoked](https://platform.claude.com/docs/en/agents-and-tools/mcp-tunnels/claude-enterprise/replace-the-ca#if-the-ca-was-revoked).
  </Step>
</Steps>

Then, go back to the step that sent you here. A tunnel that failed the check needs no second check.
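
With many certificates, the comparison in the last step can be sketched as a set difference. This assumes two text files with one hexadecimal fingerprint per line, both from the same hash: the engineer’s list and a copy of the values under **Certificates**. The function names are hypothetical.

```bash
# Hypothetical helper: drop any "label=" prefix, colons, and spaces, then lowercase and sort.
# Assumption: one hexadecimal fingerprint per line.
normalize_fingerprints() {
  sed 's/.*=//' "$1" | tr -d ': \r' | tr 'A-F' 'a-f' | sed '/^$/d' | LC_ALL=C sort -u
}

# Hypothetical helper: print fingerprints that appear in only one of the two files.
compare_fingerprints() {
  local listed=$1 on_page=$2
  [ -r "$listed" ] && [ -r "$on_page" ] || return 2
  # comm -13 keeps lines only in the second input, and -23 keeps lines only in the first.
  LC_ALL=C comm -13 <(normalize_fingerprints "$listed") <(normalize_fingerprints "$on_page") |
    sed 's/^/on the page only: /'
  LC_ALL=C comm -23 <(normalize_fingerprints "$listed") <(normalize_fingerprints "$on_page") |
    sed 's/^/in your list only: /'
}
```

A line that starts with `on the page only` is a candidate for an unknown certificate, not proof of one. The Owner still applies the rules in the steps and checks the tokens by hand.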

## Reference

<CardGroup cols={2}>
  <Card title="Configuration" icon="settings" href="https://platform.claude.com/docs/en/agents-and-tools/mcp-tunnels/claude-enterprise/configuration">
    Proxy settings and chart values.
  </Card>

  <Card title="Security model" icon="shield" href="https://platform.claude.com/docs/en/agents-and-tools/mcp-tunnels/claude-enterprise/security">
    What a tunnel protects and what remains.
  </Card>
</CardGroup>