---
title: Respond to a leaked MCP tunnel credential in Claude Enterprise
url: https://platform.claude.com/docs/en/agents-and-tools/mcp-tunnels/claude-enterprise/respond-to-a-leak
description: Revoke a leaked setup or connect token, check the tunnel for changes, and deploy new tokens.
---

Whoever copies a connect token could take requests meant for your MCP servers.

To cut off that access, an Owner starts on the tunnel’s page right away. The engineer who runs the [tunnel stack](https://platform.claude.com/docs/en/agents-and-tools/mcp-tunnels/claude-enterprise/overview#how-it-works) does every step that doesn’t name the Owner.

An Owner (anyone with the Owner or Primary Owner role) opens the tunnel’s page from [**Organization settings > Tunnels**](https://claude.ai/admin-settings/tunnels) in claude.ai.

## When to respond to a leak

Respond to a leak when you:

* Find a [connect token or a setup token](https://platform.claude.com/docs/en/agents-and-tools/mcp-tunnels/claude-enterprise/limits#tunnel-credentials) where others can read it
* Suspect that someone copied one

To choose your response, first check these cases in order:

* If the tunnel’s page shows a **Beta** badge or a **Beta token**, or has no **Connect tokens** section, start at [Respond for a research preview tunnel](https://platform.claude.com/docs/en/agents-and-tools/mcp-tunnels/claude-enterprise/respond-to-a-leak#if-you-have-a-research-preview-tunnel).
* If both kinds of token or anything else could be exposed, such as stored keys, a host, or an Owner’s account, check [when to respond to a compromise](https://platform.claude.com/docs/en/agents-and-tools/mcp-tunnels/claude-enterprise/respond-to-a-compromise#when-to-respond-to-a-compromise).
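
Because the order of these cases matters, it can help to see them as one check. The following is a minimal sketch for a runbook. The function `choose_response`, its yes or no arguments, and the labels it prints are hypothetical. It assumes that when neither case applies, you respond to a single leaked token.

```bash
# Hypothetical helper: prints where to start. Each argument is yes or no.
choose_response() {
  local preview=$1  # Beta badge, Beta token, or no Connect tokens section
  local setup=$2    # a setup token could be exposed
  local connect=$3  # a connect token could be exposed
  local other=$4    # stored keys, a host, or an Owner account could be exposed

  if [ "$preview" = yes ]; then
    # The research preview case is checked first and wins over the others.
    echo 'research preview steps'
  elif { [ "$setup" = yes ] && [ "$connect" = yes ]; } || [ "$other" = yes ]; then
    echo 'check the compromise cases'
  else
    # Assumption: only one kind of token is exposed at this point.
    echo 'leaked token steps'
  fi
}
```

For example, `choose_response no no yes no` describes a leaked connect token on a tunnel with no **Beta** badge or token, and prints `leaked token steps`.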

## Respond to a leaked token

These steps apply when only one kind of token, setup or connect, is exposed. The last one, deploying new connect tokens, applies only to a leaked connect token.

### Revoke the token (Owner)

<Warning>
  Each cluster or host that uses a revoked connect token disconnects until it gets a new one.
</Warning>

Find the token under **Setup tokens** or **Connect tokens** by its partial **Token** value, and select **Revoke** in its three-dot menu. If the revoke fails twice, [respond to a compromised MCP tunnel](https://platform.claude.com/docs/en/agents-and-tools/mcp-tunnels/claude-enterprise/respond-to-a-compromise). Otherwise, continue without waiting for a connect token’s [open connections to end](https://platform.claude.com/docs/en/agents-and-tools/mcp-tunnels/claude-enterprise/respond-to-a-leak#considerations).

### Check the certificates and tokens

Until you revoke a setup token, its holder can add or revoke a certificate authority (CA). An added CA stays active after the revoke.

Unless a step says otherwise, these rules apply:

* **Helm:** Commands use `values.yaml` and the name `mcp-tunnel`.
* **Docker Compose:** Commands run in the install’s deployment directory.
* **An install with [another install name](https://platform.claude.com/docs/en/agents-and-tools/mcp-tunnels/claude-enterprise/configuration#use-another-name):** Use that name in place of `mcp-tunnel` in each of its steps and commands, including on linked pages.
* **Argo CD or `kubectl apply` (including Kustomize):** Follow the Helm instructions wherever your tool has none of its own.
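
On Helm, the install name can appear more than once in a command, so passing it as a parameter is one way to avoid missing a spot. The following is a minimal sketch that reuses the namespace and pod labels from this page’s `kubectl` commands. The function `gateway_pods` and its arguments are hypothetical, and it assumes that each cluster has a context in your kubeconfig.

```bash
# Hypothetical helper: lists the gateway pods of one install.
# Assumption: each cluster has its own kubeconfig context.
gateway_pods() {
  local name=$1 context=$2
  # The install name replaces mcp-tunnel in the namespace and the instance label.
  kubectl --context "$context" -n "$name" get pods \
    -l "app.kubernetes.io/instance=$name,app.kubernetes.io/component=gateway"
}
```

For example, `gateway_pods tunnel-eu prod-eu` targets a hypothetical install named `tunnel-eu` in a hypothetical context named `prod-eu`.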

<Warning>
  When a CA is revoked, requests fail immediately on any install that still uses it, until an Owner adds it again or you replace it.
</Warning>

Never add a CA again if its key could be exposed.

To check the tunnel’s certificates and tokens, the engineer lists the CAs that should be there, and the Owner compares:

<Steps>
  <Step title="List the CAs in use">
    [Print the CA fingerprint](https://platform.claude.com/docs/en/agents-and-tools/mcp-tunnels/claude-enterprise/check-a-tunnel#print-the-ca-fingerprint) of each install of the tunnel, including stopped ones and any that share a cluster or host. On Helm, use each install’s own name and cluster context. On Docker Compose, use each install’s own deployment directory. An added host uses its first host’s CA.
  </Step>

  <Step title="Add any other CA that a proxy might still serve">
    The Owner helps with this step.

    A proxy can use an old CA that the fingerprint command doesn’t print. Add the old fingerprint from your records if either of these cases applies:

    * A CA replacement failed or isn’t finished, or a CA was lost, and a proxy, including one on an added host, might still serve the old server certificate.
    * An install that has ever connected to this tunnel prints either nothing or a fingerprint that an Owner doesn’t find under **Certificates**.

    If you went back to the old CA, and a proxy, including one on an added host, might still serve a certificate from the new one, add the new CA’s fingerprint.
  </Step>

  <Step title="Allow for a CA that you have no record of">
    A CA from the previous step, old or new, accounts for one otherwise unknown certificate in the next step only if all of these are true:

    * A case in the previous step applies, including a return to the old CA.
    * A running proxy might still serve that CA.
    * You have no record of its fingerprint.

    If all three are true, the Owner revokes no certificate on the tunnel, contacts your Anthropic account team, and still checks the tokens.
  </Step>

  <Step title="Compare the list with the tunnel’s page (Owner)">
    The engineer gives the list to the Owner, who compares **Certificates** with it and checks each token. Follow the first case that applies, if any:

    * **A certificate or token is unknown:** No cluster or host uses it, and no Owner recognizes it. Revoke it unless the previous step rules that out. In either case, [respond to a compromised MCP tunnel](https://platform.claude.com/docs/en/agents-and-tools/mcp-tunnels/claude-enterprise/respond-to-a-compromise).
    * **Your CA was revoked:** Calls fail until the CA is replaced. If a connect token leaked, first have [new connect tokens](https://platform.claude.com/docs/en/agents-and-tools/mcp-tunnels/claude-enterprise/respond-to-a-leak#deploy-new-connect-tokens) deployed. Then, ask the engineer to follow [If the CA was revoked](https://platform.claude.com/docs/en/agents-and-tools/mcp-tunnels/claude-enterprise/replace-the-ca#if-the-ca-was-revoked).
  </Step>
</Steps>
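
With several installs, comparing fingerprints by eye is error-prone. The following is a minimal sketch of the comparison. It assumes two text files with one hexadecimal fingerprint per line: the engineer’s list, and the active certificates that the Owner copies from **Certificates**. The functions `normalize` and `compare_cas` and their labels are hypothetical.

```bash
# Hypothetical helper: drops colons, spaces, and blank lines, then uppercases
# and sorts. Assumption: fingerprints are hexadecimal, so case does not matter.
normalize() {
  tr -d ': \r' | tr '[:lower:]' '[:upper:]' | sed '/^$/d' | sort -u
}

# Hypothetical helper: prints the fingerprints found in only one of the files.
compare_cas() {
  local listed=$1 page=$2
  # On the tunnel page but not in the list: possibly an unknown certificate.
  comm -13 <(normalize < "$listed") <(normalize < "$page") | sed 's/^/page only: /'
  # In the list but not active on the page: possibly a revoked CA.
  comm -23 <(normalize < "$listed") <(normalize < "$page") | sed 's/^/list only: /'
}
```

Run it as `compare_cas listed.txt page.txt`, where both file names are placeholders. The output only narrows what to review: the Owner still decides whether a certificate is unknown and still checks each token.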

### Deploy new connect tokens

For each cluster or host that used the leaked token, the Owner creates a token under **Connect tokens** and sends it through your secrets manager. The engineer deploys each one. On Helm, a pod that is Ready is connected to Anthropic.

<Tabs>
  <Tab title="Helm">
    If you store the token yourself, switch to a new Secret:

    <Steps>
      <Step title="Record the old Secret’s name">
        Record the old name from `tunnel.connectTokenSecret` in your values.
      </Step>

      <Step title="Create the new Secret">
        Store the new connect token in a new Secret.

        ```bash
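        # The subshell discards TOKEN on exit, and read -s hides what you type.
        # The token goes to kubectl on stdin, so it stays out of the arguments.
        (
          printf 'Connect token: '; read -rs TOKEN; echo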
          [ -n "$TOKEN" ] && printf %s "$TOKEN" |
            kubectl -n mcp-tunnel create secret generic "tunnel-connect-$(date +%Y%m%d%H%M)" \
              --from-file=connect-token=/dev/stdin
        )
        ```

        `kubectl` prints the new Secret’s name.
      </Step>

      <Step title="Switch to the new Secret">
        Set `tunnel.connectTokenSecret` to the new name. Don’t set the old name again or roll back to a revision that names it, because that Secret holds the leaked token.

        [Apply the change](https://platform.claude.com/docs/en/agents-and-tools/mcp-tunnels/claude-enterprise/apply-a-change#apply-a-change), and wait until no old pod is left and each new pod is Ready (connected to Anthropic).
      </Step>

      <Step title="Check the Secret in use">
        Print the connect token Secret that each pod reads.

        ```bash
        # Prints the Secret name behind TUNNEL_TOKEN for each gateway pod.
        kubectl -n mcp-tunnel get pods -l app.kubernetes.io/instance=mcp-tunnel,app.kubernetes.io/component=gateway \
          -o jsonpath='{..env[?(@.name=="TUNNEL_TOKEN")].valueFrom.secretKeyRef.name}'
        ```

        Continue only if the output holds the new name and no other.
      </Step>

      <Step title="Delete the old Secret">
        Delete the Secret that you recorded. Keep the `mcp-tunnel` Secret.
      </Step>
    </Steps>
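
    The last two steps can be combined so that the delete runs only after the check passes. The following is a minimal sketch that reuses the pod query from **Check the Secret in use**. The functions `only_secret_in_use` and `delete_old_secret` are hypothetical, and they assume the default install name `mcp-tunnel`.

    ```bash
    # Hypothetical helper: succeeds only if every gateway pod reads Secret $1.
    # Assumption: the install uses the default name mcp-tunnel.
    only_secret_in_use() {
      local in_use
      in_use=$(kubectl -n mcp-tunnel get pods \
        -l app.kubernetes.io/instance=mcp-tunnel,app.kubernetes.io/component=gateway \
        -o jsonpath='{..env[?(@.name=="TUNNEL_TOKEN")].valueFrom.secretKeyRef.name}' |
        tr ' ' '\n' | sed '/^$/d' | sort -u)
      [ "$in_use" = "$1" ]
    }

    # Hypothetical helper: deletes the old Secret once only the new one is in use.
    delete_old_secret() {
      local old=$1 new=$2
      # Never delete the mcp-tunnel Secret or the Secret just created.
      if [ -z "$old" ] || [ -z "$new" ] || [ "$old" = mcp-tunnel ] || [ "$old" = "$new" ]; then
        echo "Refusing to delete Secret: $old" >&2
        return 1
      fi
      if ! only_secret_in_use "$new"; then
        echo "The pods do not all read $new yet" >&2
        return 1
      fi
      kubectl -n mcp-tunnel delete secret "$old"
    }
    ```

    Pass the name that you recorded first and the new name second. If the pod query fails or finds no pods, nothing is deleted.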
  </Tab>

  <Tab title="Helm with a secrets tool">
    If a secrets tool writes the token, keep the existing Secret, and never write the leaked token back:

    <Steps>
      <Step title="Write the new token">
        Have the tool write the new token, and confirm that the Secret holds it.
      </Step>

      <Step title="Restart the pods">
        Change `tunnel.tokenVersion` to any new value and [apply the change](https://platform.claude.com/docs/en/agents-and-tools/mcp-tunnels/claude-enterprise/apply-a-change#apply-a-change). Wait until no old pod is left and each new pod is Ready.
      </Step>
    </Steps>
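
    One way to confirm that the Secret holds the new token is to compare the two values without printing either. The following is a minimal sketch. The function `secret_holds_token` is hypothetical, and it assumes that your tool writes the token under the `connect-token` key in the `mcp-tunnel` namespace.

    ```bash
    # Hypothetical helper: succeeds if Secret $1 holds the token that you type.
    # Assumption: the token is stored under the connect-token key.
    # The body is a subshell, so TOKEN and stored are discarded on return.
    secret_holds_token() (
      printf 'New connect token: ' >&2; read -rs TOKEN; echo >&2
      # Secret data is base64 encoded, so decode it before comparing.
      stored=$(kubectl -n mcp-tunnel get secret "$1" \
        -o jsonpath='{.data.connect-token}' | base64 -d)
      [ -n "$TOKEN" ] && [ "$stored" = "$TOKEN" ]
    )
    ```

    Run `secret_holds_token SECRET_NAME && echo match`, with your Secret’s name in place of `SECRET_NAME`, before you restart the pods. The comparison ignores any trailing newline in the stored value.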
  </Tab>

  <Tab title="Docker Compose">
    <Steps>
      <Step title="Store the new token">
        From the deployment directory, store the connect token in `data/connect-token`.

        ```bash
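        # Clear TOKEN first so that an inherited value is never written.
        # install makes the file readable only by user 65532.
        (
          unset TOKEN
          sudo -v && printf 'Connect token: ' && read -rs TOKEN; echo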
          [ -n "$TOKEN" ] && printf %s "$TOKEN" |
            sudo install -m 0400 -o 65532 -g 65532 /dev/stdin data/connect-token &&
            sudo ls -l data/connect-token
        )
        ```

        Check that the listing shows the current time and a size above zero.
      </Step>

      <Step title="Recreate the tunnel client">
        Run `docker compose up -d --force-recreate --no-deps tunnel-client`.
      </Step>

      <Step title="Check the log">
        Check that `docker compose logs tunnel-client` shows `relay authenticated` and no `at capacity` line. If it doesn’t, find the cause in [Tunnel client errors](https://platform.claude.com/docs/en/agents-and-tools/mcp-tunnels/claude-enterprise/troubleshooting#tunnel-client-connection).
      </Step>
    </Steps>
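
    The recreated tunnel client might need a moment to connect, so polling the log is one way to run the last step. The following is a minimal sketch that looks for the same two log phrases. The function `wait_for_relay`, the results it prints, and the default of 30 tries at 2-second intervals are assumptions.

    ```bash
    # Hypothetical helper: polls the tunnel client log from the deployment directory.
    # Assumption: 30 tries, 2 seconds apart, is long enough to connect.
    wait_for_relay() {
      local tries=${1:-30} log
      while [ "$tries" -gt 0 ]; do
        log=$(docker compose logs tunnel-client 2>&1)
        case $log in
          # Checked first, because any such line fails the check.
          *'at capacity'*) echo 'at capacity'; return 1 ;;
          *'relay authenticated'*) echo 'connected'; return 0 ;;
        esac
        tries=$((tries - 1))
        sleep 2
      done
      echo 'not authenticated'
      return 1
    }
    ```

    Run `wait_for_relay` after you recreate the tunnel client. Treat any result other than `connected` as a failed log check.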
  </Tab>
</Tabs>

If your CA was revoked, [replace the revoked CA](https://platform.claude.com/docs/en/agents-and-tools/mcp-tunnels/claude-enterprise/replace-the-ca#if-the-ca-was-revoked) now.

## Respond for a research preview tunnel

For a [research preview tunnel in claude.ai](https://platform.claude.com/docs/en/agents-and-tools/mcp-tunnels/claude-enterprise/migration#upgrading-from-research-preview), go by the banner or token on its page, not the **Beta** badge.

If your organization doesn’t have [access to MCP tunnels](https://platform.claude.com/docs/en/agents-and-tools/mcp-tunnels/claude-enterprise/overview#get-access), the tunnel’s page shows a **Tunnel token** instead of a banner or **Beta token**. Choose your steps by what you can do with that token:

* **You can show its value:** Follow the steps for “This is a beta tunnel.”
* **You can only rotate it:** Follow the steps for a **Beta token**.
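
Each state of the tunnel’s page leads to one of two sets of steps, which can be sketched as a lookup for a runbook. The function `preview_steps` and its state names are hypothetical labels for what the page shows.

```bash
# Hypothetical helper: maps what the tunnel page shows to the steps to follow.
# The state names are labels for this sketch, not values from the product.
preview_steps() {
  case $1 in
    beta-tunnel-banner | tunnel-token-can-show)
      echo 'beta tunnel steps' ;;  # these steps archive the tunnel permanently
    connect-tokens-banner | beta-token | tunnel-token-rotate-only)
      echo 'beta token steps' ;;
    *)
      # A Beta badge alone does not decide the steps.
      echo "Check the banner or token, not: $1" >&2
      return 1 ;;
  esac
}
```

For example, `preview_steps tunnel-token-rotate-only` prints `beta token steps`.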

### If the banner says “This is a beta tunnel”

To cut off the tunnel’s access after any leak, follow these steps, which archive it permanently:

<Steps>
  <Step title="Revoke the Tunnels API keys (Owner)">
    On the **Tunnels** page, an Owner revokes each active Tunnels API key with **Manage keys** under **Tunnels API**.
  </Step>

  <Step title="Remove the connectors (Owner)">
    In [**Organization settings > Connectors**](https://claude.ai/admin-settings/connectors), an Owner removes each custom connector that points at the tunnel domain.
  </Step>

  <Step title="Archive the tunnel (Owner)">
    <Warning>
      Archiving the tunnel is permanent.
    </Warning>

    The Owner archives the tunnel.
  </Step>

  <Step title="Notify Anthropic">
    Contact your Anthropic account team. If the tunnel’s page showed no banner, also ask for [access to MCP tunnels](https://platform.claude.com/docs/en/agents-and-tools/mcp-tunnels/claude-enterprise/overview#get-access). You need this access to set up a new tunnel.
  </Step>
</Steps>

To complete the response, also follow the first case that applies, if any:

* **A private key, cluster, or host could be exposed:** [Respond to a compromised MCP tunnel](https://platform.claude.com/docs/en/agents-and-tools/mcp-tunnels/claude-enterprise/respond-to-a-compromise). Each of these exposures counts as a compromise case, and that page also covers an Owner’s account that could be exposed.
* **An Owner’s account could be exposed:** Secure it and [check each tunnel](https://platform.claude.com/docs/en/agents-and-tools/mcp-tunnels/claude-enterprise/respond-to-a-compromise#if-an-owners-account-could-be-compromised).

### If the page says “Use connect tokens for this tunnel” or shows a Beta token

If you have to check a tunnel on a release before 3.0.0, ask your Anthropic account team for the check, and revoke no certificate until then.

To respond to the leak, follow each case that applies:

<Steps>
  <Step title="If the Beta token could be exposed">
    The Beta token has no **Revoke** option, so an Owner rotates it, which disconnects the tunnel clients that use it. The Owner also contacts your Anthropic account team.
  </Step>

  <Step title="If a Tunnels API key, cluster, host, or Owner’s account could be exposed">
    On the **Tunnels** page, an Owner revokes each active key with **Manage keys** under **Tunnels API**. Then, in order, follow each case that applies:

    * **A cluster, host, or Owner’s account:** [Respond to a compromised MCP tunnel](https://platform.claude.com/docs/en/agents-and-tools/mcp-tunnels/claude-enterprise/respond-to-a-compromise), which includes the check of each tunnel.
    * **A key:** Treat each tunnel’s Beta token as exposed, as in **If the Beta token could be exposed**. For a tunnel marked “This is a beta tunnel,” follow the [beta tunnel steps](https://platform.claude.com/docs/en/agents-and-tools/mcp-tunnels/claude-enterprise/respond-to-a-leak#beta-tunnel). Then, [check each tunnel](https://platform.claude.com/docs/en/agents-and-tools/mcp-tunnels/claude-enterprise/respond-to-a-compromise#if-an-owners-account-could-be-compromised).
  </Step>

  <Step title="If anything else could be exposed">
    If a [compromise case](https://platform.claude.com/docs/en/agents-and-tools/mcp-tunnels/claude-enterprise/respond-to-a-compromise#when-to-respond-to-a-compromise) applies, follow that page. Otherwise, [respond to a leaked token](https://platform.claude.com/docs/en/agents-and-tools/mcp-tunnels/claude-enterprise/respond-to-a-leak#respond-to-a-leaked-token).
  </Step>
</Steps>

## Considerations

A revoked connect token can’t open new connections. Its open connections end within about 5 minutes or, during an outage of Anthropic’s token check, within 1 hour. Until then, the token’s holder can take your requests, so those requests can fail, but the token alone doesn’t let the holder read them.
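
When you look into failed requests, these two limits give a rough window in which the leaked token’s connections might still be open. The following is a minimal sketch, assuming that both limits count from the time of the revoke. The function `open_connections` and the labels it prints are hypothetical.

```bash
# Hypothetical helper: estimates the state of the connections that a revoked
# token had open. Both arguments are Unix times in seconds.
# Assumption: both limits count from the time of the revoke.
open_connections() {
  local revoked_at=$1 now=$2
  local elapsed=$((now - revoked_at))
  if [ "$elapsed" -lt $((5 * 60)) ]; then
    echo 'might be open'
  elif [ "$elapsed" -lt $((60 * 60)) ]; then
    # The 5-minute limit is approximate, so this is only a likely state.
    echo 'likely ended, unless the token check has an outage'
  else
    echo 'ended'
  fi
}
```

Record `revoked_at=$(date +%s)` when the Owner revokes the token, and run `open_connections "$revoked_at" "$(date +%s)"` later.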

## Reference

<CardGroup cols={2}>
  <Card title="Configuration" icon="settings" href="https://platform.claude.com/docs/en/agents-and-tools/mcp-tunnels/claude-enterprise/configuration">
    Proxy settings and chart values.
  </Card>

  <Card title="Security model" icon="shield" href="https://platform.claude.com/docs/en/agents-and-tools/mcp-tunnels/claude-enterprise/security">
    What a tunnel protects and what remains.
  </Card>
</CardGroup>
