---
title: MCP tunnel migration in Claude Enterprise
url: https://platform.claude.com/docs/en/agents-and-tools/mcp-tunnels/claude-enterprise/migration
description: Upgrade a tunnel to a new release, or move from a research preview tunnel in claude.ai.
---

The steps for moving a tunnel to the current release depend on what the tunnel runs now. Following the wrong steps can disconnect it.

## Who needs to migrate

Migrate if a tunnel doesn’t run one of the [supported releases](https://platform.claude.com/docs/en/agents-and-tools/mcp-tunnels/claude-enterprise/releases#supported-releases), or if it needs a later release than the one it runs. The tunnel’s page in [**Organization settings > Tunnels**](https://claude.ai/admin-settings/tunnels) shows your starting point.

| The tunnel’s page shows | Starting point | What to do |
| ----- | ----- | ----- |
| A **Connect tokens** section, no **Beta** badge, and no **Beta token** | Release 3.0.0 or later | [Upgrade to a new release](https://platform.claude.com/docs/en/agents-and-tools/mcp-tunnels/claude-enterprise/migration#upgrade-to-a-new-release) |
| No **Connect tokens** section and no banner | The research preview, in an organization without access | Ask your account team for [access to MCP tunnels](https://platform.claude.com/docs/en/agents-and-tools/mcp-tunnels/claude-enterprise/overview#get-access), and then check the page again |
| The banner “This is a beta tunnel” | Helm chart 2 (or earlier) or the research preview’s Docker Compose file | [Replace the tunnel](https://platform.claude.com/docs/en/agents-and-tools/mcp-tunnels/claude-enterprise/migration#replace-a-research-preview-tunnel) |
| “Use connect tokens for this tunnel” or a **Beta token** | A `3.0.0-alpha` release of the chart | [Upgrade an alpha release](https://platform.claude.com/docs/en/agents-and-tools/mcp-tunnels/claude-enterprise/migration#upgrade-an-alpha-release) |
| “Use connect tokens for this tunnel” or a **Beta token** (same as the previous row) | Release 3.0.0 or later, upgraded from alpha | [Upgrade to a new release](https://platform.claude.com/docs/en/agents-and-tools/mcp-tunnels/claude-enterprise/migration#upgrade-to-a-new-release) |

For the last three rows, choose the row by the banner or token, not by the **Beta** badge, and read [Upgrading from research preview](https://platform.claude.com/docs/en/agents-and-tools/mcp-tunnels/claude-enterprise/migration#upgrading-from-research-preview) first.

## Upgrade to a new release

To upgrade, follow these steps for each install of the [tunnel stack](https://platform.claude.com/docs/en/agents-and-tools/mcp-tunnels/claude-enterprise/overview#how-it-works). Don’t change any file until the release passes verification.

If you already have a research preview tunnel in claude.ai, first read [Upgrading from research preview](https://platform.claude.com/docs/en/agents-and-tools/mcp-tunnels/claude-enterprise/migration#upgrading-from-research-preview). The page for such a tunnel shows a **Beta** badge or **Beta token**, or has no **Connect tokens** section.

Unless a step says otherwise, these rules apply:

* **Helm:** Commands use `values.yaml` and the name `mcp-tunnel`.
* **Docker Compose:** Commands run in the install’s deployment directory.
* **An install with [another install name](https://platform.claude.com/docs/en/agents-and-tools/mcp-tunnels/claude-enterprise/configuration#use-another-name):** Use that name in place of `mcp-tunnel` in each of its steps and commands, including on linked pages.
* **Argo CD or `kubectl apply` (including Kustomize):** Follow the Helm instructions wherever your tool has none of its own.

<Steps>
  <Step title="Verify the release">
    Anthropic’s release workflow signs the Helm chart and both images, `tunnel-gateway` (the proxy) and `tunnel-client`. Helm, Argo CD, and Docker don’t check these signatures, so check them before each install or upgrade.

    Take the chart version and the three digests from [MCP tunnel releases](https://platform.claude.com/docs/en/agents-and-tools/mcp-tunnels/claude-enterprise/releases), not from the registry, because older signed releases also pass the signature check. Use the version and digests in place of the placeholders in each command, here and in later steps. Each digest starts with `sha256:`. If the signing identity changes, the releases page gives the new value for `--certificate-identity-regexp`.
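
    A digest that lost characters when you copied it makes later commands fail in confusing ways. The following minimal sketch checks only the shape of each value, assuming standard SHA-256 digests. The function name `check_digests` is hypothetical.

    ```bash
    # Hypothetical helper: succeeds only if every argument looks like a full SHA-256 digest.
    check_digests() {
      for digest in "$@"; do
        # A digest is "sha256:" followed by 64 lowercase hexadecimal characters.
        printf '%s\n' "$digest" | grep -Eq '^sha256:[0-9a-f]{64}$' ||
          { echo "Malformed digest: $digest" >&2; return 1; }
      done
    }
    ```

    For example, run `check_digests <chart-digest> <gateway-digest> <client-digest>`. A well-formed digest still needs the signature check.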

    With cosign 3 or later, check the signatures and the provenance.

    ```bash
    (
      # Store the shared cosign flags so that both checks use the same identity.
      set -- \
        --certificate-identity-regexp '^https://github\.com/anthropics/(mcp-gateway|tunnel)/\.github/workflows/publish\.yml@refs/heads/main$' \
        --certificate-oidc-issuer https://token.actions.githubusercontent.com
      for REF in \
        us-docker.pkg.dev/anthropic-public-registry/charts/tunnel@<chart-digest> \
        us-docker.pkg.dev/anthropic-public-registry/images/tunnel-gateway@<gateway-digest> \
        us-docker.pkg.dev/anthropic-public-registry/images/tunnel-client@<client-digest>
      do
        # Check the signature and then the provenance. Stop at the first failure.
        cosign verify "$@" "$REF" > /dev/null &&
          cosign verify-attestation --type slsaprovenance1 "$@" "$REF" > /dev/null &&
          echo "Verified $REF" || exit 1
      done
    )
    ```

    Count the `Verified` lines:

    * **Three:** Deploy by these digests. To use a [private registry](https://platform.claude.com/docs/en/agents-and-tools/mcp-tunnels/claude-enterprise/configuration#use-your-own-registry), copy the release to it.
    * **Fewer:** Don’t deploy the release. Find the fix under [Verification fails](https://platform.claude.com/docs/en/agents-and-tools/mcp-tunnels/claude-enterprise/troubleshooting#verification-fails).
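
    In a script, you can automate the count. This sketch assumes that you saved the output of the verification command to a file, for example by adding `| tee verify.log` after its closing parenthesis. The file name and the function name `release_verified` are hypothetical.

    ```bash
    # Hypothetical helper: succeeds only if the saved output has exactly three "Verified" lines.
    release_verified() {
      # grep -c exits with an error when nothing matches, so ignore its status here.
      count=$(grep -c '^Verified ' "$1" || true)
      if [ "$count" = 3 ]; then
        echo "All three artifacts verified"
      else
        echo "Don't deploy: ${count:-0} of 3 verified" >&2
        return 1
      fi
    }
    ```

    For example, `release_verified verify.log` can gate the remaining steps.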
  </Step>

  <Step title="Rebuild any images that you built">
    If you added a forward proxy’s CA to the images, [rebuild those images](https://platform.claude.com/docs/en/agents-and-tools/mcp-tunnels/claude-enterprise/configuration#keep-your-images-current) on the new release and pin the new digests.
  </Step>

  <Step title="Prepare the new release">
    <Tabs>
      <Tab title="Helm">
        <Warning>
          Don’t deploy chart 3 over a research preview install of chart 2. With Argo CD or applied `helm template` output, nothing stops chart 3 from replacing that install, so check the install that your commands name against [Earlier versions](https://platform.claude.com/docs/en/agents-and-tools/mcp-tunnels/claude-enterprise/migration#earlier-versions).
        </Warning>

        From the directory that holds `values.yaml`, render the chart to `rendered.yaml` with the chart version and digest that you verified.

        ```bash
        helm template mcp-tunnel \
          oci://us-docker.pkg.dev/anthropic-public-registry/charts/tunnel:<chart-version>@<chart-digest> \
          -n mcp-tunnel \
          -f values.yaml > rendered.yaml
        ```

        Continue only if each `image` in `rendered.yaml` has a digest that you verified or built for this release.
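
        One way to make this check is the following sketch, which compares each rendered image with a list of allowed digests. It assumes that each `image:` key has its value on the same line with no trailing comment. The function name `check_images` is hypothetical.

        ```bash
        # Hypothetical helper. Usage: check_images <manifest> <allowed-digest>...
        check_images() (
          file=$1
          shift
          # Assumption: each image value is on the same line as its "image:" key.
          images=$(sed -n 's/^[[:space:]-]*image:[[:space:]]*//p' "$file" | tr -d "\"'" | sort -u)
          [ -n "$images" ] || { echo "No images found in $file" >&2; exit 1; }
          status=0
          for image in $images; do
            found=no
            for digest in "$@"; do
              # The image must end with "@" and one of the allowed digests.
              case $image in *@"$digest") found=yes ;; esac
            done
            if [ "$found" = yes ]; then
              echo "OK $image"
            else
              echo "Unexpected $image"
              status=1
            fi
          done
          exit "$status"
        )
        ```

        For example, run `check_images rendered.yaml <gateway-digest> <client-digest>`, with the digests of any images that you rebuilt in place of the originals. An image pinned only by tag is reported as unexpected.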
      </Tab>

      <Tab title="Docker Compose">
        Use only digests that you verified or built, because the daily renewal also runs the image in `PROXY_IMAGE`. For each of `PROXY_IMAGE` and `TUNNEL_CLIENT_IMAGE` in `.env`, follow the case that matches its image:

        * **An image that you pinned in the previous step:** Keep it.
        * **Any other image:** Set the new digest.
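
        Setting a new digest can be sketched as follows, assuming that each variable in `.env` has the form `NAME=<repository>@sha256:<hex>`. The function name `set_digest` is hypothetical.

        ```bash
        # Hypothetical helper. Usage: set_digest <variable> <new-digest>
        set_digest() {
          # Assumption: the variable is already pinned by digest in ./.env.
          grep -q "^$1=.*@sha256:" .env ||
            { echo "$1 isn't pinned by digest in .env" >&2; return 1; }
          # Replace only the digest and keep the repository part of the value.
          updated=$(sed "s|^\($1=.*\)@sha256:[0-9a-f]*|\1@$2|" .env) || return 1
          # Write through the existing file so that its permissions stay the same.
          printf '%s\n' "$updated" > .env
        }
        ```

        For example, run `set_digest PROXY_IMAGE <gateway-digest>` and `set_digest TUNNEL_CLIENT_IMAGE <client-digest>`, and skip any image that you rebuilt.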
      </Tab>
    </Tabs>
  </Step>

  <Step title="Apply the change">
    On Kubernetes, use the new release’s chart version and digest, and record both, because later changes need them.

    To keep a single Docker Compose host serving, [apply the change with no gap](https://platform.claude.com/docs/en/agents-and-tools/mcp-tunnels/claude-enterprise/apply-a-change#apply-a-change-with-no-gap). Otherwise, [apply the change](https://platform.claude.com/docs/en/agents-and-tools/mcp-tunnels/claude-enterprise/apply-a-change#apply-a-change).
  </Step>

  <Step title="Test the tunnel">
    [Test the tunnel with a tool call](https://platform.claude.com/docs/en/agents-and-tools/mcp-tunnels/claude-enterprise/check-a-tunnel#test-the-tunnel-with-a-tool-call).
  </Step>
</Steps>

## Upgrading from research preview

A research preview tunnel in claude.ai keeps working. Before you follow its row in [Who needs to migrate](https://platform.claude.com/docs/en/agents-and-tools/mcp-tunnels/claude-enterprise/migration#who-needs-to-migrate), check these points:

<Steps>
  <Step title="Check your access">
    If your organization has access, the tunnel’s page shows a **Beta** badge or a **Beta token**. If you see neither, ask your Anthropic account team for [access to MCP tunnels](https://platform.claude.com/docs/en/agents-and-tools/mcp-tunnels/claude-enterprise/overview#get-access). Research preview access doesn’t carry over.
  </Step>

  <Step title="Check for a Tunnels API key">
    If you installed with a Tunnels API key, ask an Owner or Primary Owner to revoke it before you start, and to do the same each time such a key is used later. To revoke it, the Owner clicks **Manage keys** under **Tunnels API** in **Organization settings > Tunnels**.

    Helm records the key in its release history Secrets, so it stays recoverable from the cluster until it’s revoked.
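
    To see which Secrets hold that history, you can list them by label. This sketch assumes Helm’s default storage in Secrets and a namespace with the same name as the release. The function name `list_release_secrets` is hypothetical.

    ```bash
    # Hypothetical helper. Usage: list_release_secrets <install-name>
    list_release_secrets() {
      # Helm labels each revision's Secret with owner=helm and the release name.
      # Assumption: the namespace has the same name as the release.
      kubectl -n "$1" get secrets -l "owner=helm,name=$1" -o name
    }
    ```

    For example, `list_release_secrets mcp-tunnel` prints the Secret names without their contents. Deleting these Secrets doesn’t revoke the key.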
  </Step>

  <Step title="Check the IP allowlist">
    Your organization’s [IP allowlist](https://platform.claude.com/docs/en/agents-and-tools/mcp-tunnels/claude-enterprise/network-requirements#ip-allowlist) applies to connect tokens, so an install that uses a connect token needs an allowlist entry. The allowlist doesn’t limit where a research preview tunnel’s token works.
  </Step>

  <Step title="Check for a Beta token">
    On release 3.0.0 or later, don’t rotate the **Beta token** for an upgrade, because rotating it disconnects the tunnel clients that use it.
  </Step>
</Steps>

### Replace a tunnel marked “This is a beta tunnel”

You can’t upgrade this tunnel in place. Replace it, and [keep the old tunnel working](https://platform.claude.com/docs/en/agents-and-tools/mcp-tunnels/claude-enterprise/migration#until-you-replace-the-tunnel) until you do. Never change the old install’s chart, because with Argo CD or `helm template`, nothing stops chart 3 from replacing that install.

<Steps>
  <Step title="Set up a new tunnel">
    For the new install only, use the [name `mcp-tunnel-3`](https://platform.claude.com/docs/en/agents-and-tools/mcp-tunnels/claude-enterprise/configuration#use-another-name) in place of `mcp-tunnel` in each step and command, and keep its files in their own directory. Alongside the old install, follow the [Helm setup](https://platform.claude.com/docs/en/agents-and-tools/mcp-tunnels/claude-enterprise/setup) or [Docker Compose setup](https://platform.claude.com/docs/en/agents-and-tools/mcp-tunnels/claude-enterprise/setup-docker-compose) through the test tool call.
  </Step>

  <Step title="Add the new connectors">
    The new domain gives each connector a new URL, so this step and the next two move members to new connectors. Ask an Owner to [add each connector](https://platform.claude.com/docs/en/agents-and-tools/mcp-tunnels/claude-enterprise/add-a-server#add-the-connector) that you didn’t add during setup. Keep the old ones until step 4.
  </Step>

  <Step title="Move members to the new connectors">
    Ask members to connect again, this time with the new connectors.
  </Step>

  <Step title="Remove the old connectors">
    Wait until members have connected to the new connectors, and then ask an Owner to remove the old ones. In [**Organization settings > Connectors**](https://claude.ai/admin-settings/connectors), the Owner removes each custom connector that points at the old domain.
  </Step>

  <Step title="Stop the old install">
    <Warning>
      A removal command that names `mcp-tunnel-3` or runs in its directory acts on the new install, not the old one.
    </Warning>

    Do this for each install of the old tunnel, and use the install’s own name (`mcp-tunnel` by default).

    <Tabs>
      <Tab title="Helm">
        On Argo CD, turn off automated sync first. On Argo CD or `kubectl apply`, leave out `helm uninstall` and the `&&` before it.

        ```bash
        # Stop the old pods, wait until they're gone, and then remove the release.
        kubectl -n mcp-tunnel scale deployment/mcp-tunnel --replicas=0
        kubectl -n mcp-tunnel wait --for=delete pod --timeout=330s \
          -l app.kubernetes.io/instance=mcp-tunnel,app.kubernetes.io/component=gateway &&
          helm uninstall mcp-tunnel -n mcp-tunnel
        ```

        If the wait times out, check `kubectl -n mcp-tunnel get pods` for a stuck pod before you run the commands again.

        If you left out `helm uninstall`, finish the removal when the pods are gone:

        * **Argo CD:** Delete this install’s Application.
        * **`kubectl apply`:** Delete the resources in this install’s manifests from the cluster.
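
        For `kubectl apply`, the following sketch adds a guard against removing the new install. It assumes that the old install’s manifests are plain YAML files in one directory. The function name `delete_old_manifests` is hypothetical.

        ```bash
        # Hypothetical helper. Usage: delete_old_manifests <namespace> <manifest-directory>
        delete_old_manifests() {
          # Refuse to continue if any manifest names the new install.
          if grep -rq 'mcp-tunnel-3' "$2"; then
            echo "Refusing: $2 names mcp-tunnel-3" >&2
            return 1
          fi
          # Assumption: plain YAML files. -R includes subdirectories.
          kubectl delete -n "$1" -R -f "$2"
        }
        ```

        With Kustomize, `kubectl delete -k <directory>` takes the place of `-R -f <directory>`.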
      </Tab>

      <Tab title="Docker Compose">
        In the old install’s directory, run `docker compose down`. Then, remove its renewal job from the host’s schedule.
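
        These two actions can be sketched as follows, assuming that the renewal job is in the current user’s crontab and names the install’s directory, and that the new install’s path contains `mcp-tunnel-3`. The function name `stop_old_compose` is hypothetical.

        ```bash
        # Hypothetical helper. Usage: stop_old_compose <old-install-directory>
        stop_old_compose() (
          cd "$1" || exit 1
          # Assumption: the new install's path contains mcp-tunnel-3.
          case $PWD in
            *mcp-tunnel-3*) echo "Refusing: $PWD is the new install" >&2; exit 1 ;;
          esac
          docker compose down || exit 1
          # Assumption: renewal runs from this user's crontab and names this directory.
          echo "Crontab entries to review:"
          crontab -l 2> /dev/null | grep -F -- "$PWD" | grep -vF 'mcp-tunnel-3' || true
        )
        ```

        The sketch only lists matching entries, so that you can confirm each one before you remove it with `crontab -e`.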
      </Tab>
    </Tabs>
  </Step>

  <Step title="Archive the old tunnel">
    <Warning>
      Archiving is permanent.
    </Warning>

    Ask an Owner to open the tunnel with the old domain and select **Archive** in its three-dot menu. The old tunnel has no connect or setup tokens to revoke first.
  </Step>

  <Step title="Delete the old credentials">
    For each install of the old tunnel, delete the credentials with commands that don’t name `mcp-tunnel-3`:

    * **Helm:** Delete the old install’s Secret, which by default is `mcp-tunnel` in the `mcp-tunnel` namespace.
    * **Docker Compose:** Delete the old install’s `data/` directory by its full path.
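
    The following sketch shows both deletions with a check for the new install’s name. It assumes that the Secret and its namespace share the install’s name, as they do by default, and that the new install’s path contains `mcp-tunnel-3`. Both function names are hypothetical.

    ```bash
    # Hypothetical helper for Helm. Usage: delete_old_secret <install-name>
    delete_old_secret() {
      if [ "$1" = mcp-tunnel-3 ]; then
        echo "Refusing: $1 is the new install" >&2
        return 1
      fi
      # Assumption: the Secret and the namespace both use the install's name.
      kubectl -n "$1" delete secret "$1"
    }

    # Hypothetical helper for Docker Compose. Usage: delete_old_data <full-path-to-data>
    delete_old_data() {
      case $1 in
        # Assumption: the new install's path contains mcp-tunnel-3.
        *mcp-tunnel-3*) echo "Refusing: $1 belongs to the new install" >&2; return 1 ;;
        # Accept only an absolute path that ends in /data.
        /*/data) sudo rm -rf -- "$1" ;;
        *) echo "Give the full path to the data directory" >&2; return 1 ;;
      esac
    }
    ```

    Requiring an absolute path keeps the deletion from depending on the current directory.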
  </Step>
</Steps>

#### Until you replace the tunnel

The old tunnel’s server certificate expires after 90 days, so check that [renewal on Helm](https://platform.claude.com/docs/en/agents-and-tools/mcp-tunnels/deploy-helm#certificate-renewal) or [renewal on Docker Compose](https://platform.claude.com/docs/en/agents-and-tools/mcp-tunnels/deploy-compose#certificate-renewal) runs. If a token or key leaks, [respond for a research preview tunnel](https://platform.claude.com/docs/en/agents-and-tools/mcp-tunnels/claude-enterprise/respond-to-a-leak#if-you-have-a-research-preview-tunnel).
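
One way to spot a renewal that stopped is to check how long the current certificate has left. This sketch uses OpenSSL and assumes that you have the server certificate as a PEM file, whose location depends on your install. The function name `check_expiry` is hypothetical.

```bash
# Hypothetical helper. Usage: check_expiry <certificate.pem> <days>
check_expiry() {
  # Print the expiry date. Assumption: the file is a PEM certificate.
  openssl x509 -in "$1" -noout -enddate || return 2
  # -checkend takes seconds and fails if the certificate expires within that time.
  if openssl x509 -in "$1" -noout -checkend "$(( $2 * 86400 ))" > /dev/null; then
    echo "Valid for at least $2 more days"
  else
    echo "Expires within $2 days: check renewal" >&2
    return 1
  fi
}
```

For example, `check_expiry <certificate.pem> 14` fails when fewer than 14 days remain. The threshold is an arbitrary choice.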

### Upgrade an alpha release

A `3.0.0-alpha` release uses different values and image names, so contact your Anthropic account team for the steps before you create a token or upgrade. The tunnel keeps its ID, domain, and connectors, but the upgrade can cut long calls.

## Earlier versions

The research preview’s chart 2 is named `mcp-tunnel`, its proxy image is `mcp-proxy`, and it has no tunnel client image.
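
On Kubernetes, the proxy image name gives a way to recognize such an install, whichever tool deployed it. This sketch assumes that the proxy runs in a Deployment and that the image keeps the name `mcp-proxy`, which may not hold if you renamed it in a private registry. The function name `check_not_chart_2` is hypothetical.

```bash
# Hypothetical helper. Usage: check_not_chart_2 <namespace>
check_not_chart_2() {
  # List the container images of every Deployment in the namespace, separated by spaces.
  images=$(kubectl -n "$1" get deployments \
    -o jsonpath='{.items[*].spec.template.spec.containers[*].image}') || return 2
  # Assumption: the chart 2 proxy image is still named mcp-proxy.
  if printf '%s\n' "$images" | tr ' ' '\n' | grep -Eq '(^|/)mcp-proxy([:@]|$)'; then
    echo "Namespace $1 runs mcp-proxy: don't deploy chart 3 here" >&2
    return 1
  fi
  echo "No mcp-proxy image in namespace $1"
}
```

For example, run `check_not_chart_2 mcp-tunnel` before you deploy chart 3 under that name.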

## More on MCP tunnels

<CardGroup cols={2}>
  <Card title="How MCP tunnels work" icon="link" href="https://platform.claude.com/docs/en/agents-and-tools/mcp-tunnels/claude-enterprise/overview">
    Get access and follow a request’s path.
  </Card>

  <Card title="Set up with Helm" icon="rocket" href="https://platform.claude.com/docs/en/agents-and-tools/mcp-tunnels/claude-enterprise/setup">
    Deploy on Kubernetes and test a tool call.
  </Card>

  <Card title="Set up with Docker Compose" icon="rocket" href="https://platform.claude.com/docs/en/agents-and-tools/mcp-tunnels/claude-enterprise/setup-docker-compose">
    Deploy on a Linux host and test a tool call.
  </Card>

  <Card title="Troubleshooting" icon="tool" href="https://platform.claude.com/docs/en/agents-and-tools/mcp-tunnels/claude-enterprise/troubleshooting">
    Match a symptom or an error to its fix.
  </Card>
</CardGroup>

## Reference

<CardGroup cols={2}>
  <Card title="Configuration" icon="settings" href="https://platform.claude.com/docs/en/agents-and-tools/mcp-tunnels/claude-enterprise/configuration">
    Proxy settings and chart values.
  </Card>

  <Card title="Network requirements" icon="link" href="https://platform.claude.com/docs/en/agents-and-tools/mcp-tunnels/claude-enterprise/network-requirements">
    Hostnames, ports, and forward proxy settings.
  </Card>

  <Card title="Limits and credentials" icon="list" href="https://platform.claude.com/docs/en/agents-and-tools/mcp-tunnels/claude-enterprise/limits">
    Credential lifetimes and maximums.
  </Card>

  <Card title="Security model" icon="shield" href="https://platform.claude.com/docs/en/agents-and-tools/mcp-tunnels/claude-enterprise/security">
    What a tunnel protects and what remains.
  </Card>

  <Card title="Setup repairs" icon="tool" href="https://platform.claude.com/docs/en/agents-and-tools/mcp-tunnels/claude-enterprise/repairs">
    Run setup again or revoke an unused CA.
  </Card>

  <Card title="Releases" icon="list" href="https://platform.claude.com/docs/en/agents-and-tools/mcp-tunnels/claude-enterprise/releases">
    Versions and digests.
  </Card>

  <Card title="Wrong domain or ID" icon="tool" href="https://platform.claude.com/docs/en/agents-and-tools/mcp-tunnels/claude-enterprise/correct-a-domain-or-id">
    Correct the value that setup stored.
  </Card>

  <Card title="Certificate requirements" icon="lock" href="https://platform.claude.com/docs/en/agents-and-tools/mcp-tunnels/claude-enterprise/certificate-requirements">
    Rules for your CA and server certificate.
  </Card>
</CardGroup>
