---
title: MCP tunnel troubleshooting in Claude Enterprise
url: https://platform.claude.com/docs/en/agents-and-tools/mcp-tunnels/claude-enterprise/troubleshooting
description: "Fix MCP tunnel problems: token and setup errors, a tunnel client that won't connect, stalled rollouts, routing and certificate failures, and OAuth errors."
---

Find your symptom, or look up a message in [Errors in claude.ai](https://platform.claude.com/docs/en/agents-and-tools/mcp-tunnels/claude-enterprise/troubleshooting#claude-ai-errors), [Setup errors](https://platform.claude.com/docs/en/agents-and-tools/mcp-tunnels/claude-enterprise/troubleshooting#setup-errors), [Tunnel client errors](https://platform.claude.com/docs/en/agents-and-tools/mcp-tunnels/claude-enterprise/troubleshooting#tunnel-client-connection), or [Proxy errors](https://platform.claude.com/docs/en/agents-and-tools/mcp-tunnels/claude-enterprise/troubleshooting#routes-and-certificates). An Owner (Owner or Primary Owner) opens the tunnel’s page from [**Organization settings > Tunnels**](https://claude.ai/admin-settings/tunnels) in claude.ai.

For a research preview tunnel in claude.ai (its page shows a **Beta** badge or **Beta token**, or has no **Connect tokens** section), these instructions apply only on release 3.0.0 or later. On an earlier release, follow [Upgrading from research preview](https://platform.claude.com/docs/en/agents-and-tools/mcp-tunnels/claude-enterprise/migration#upgrading-from-research-preview) or contact your Anthropic account team.

Unless a step says otherwise, these rules apply:

* **Helm:** Commands use `values.yaml` and the name `mcp-tunnel`.
* **Docker Compose:** Commands run in the install’s deployment directory.
* **An install with [another install name](https://platform.claude.com/docs/en/agents-and-tools/mcp-tunnels/claude-enterprise/configuration#use-another-name):** Use that name in place of `mcp-tunnel` in every step and command for that install, including on linked pages.
* **Argo CD or `kubectl apply` (including Kustomize):** Follow the Helm instructions wherever your tool has none of its own.

## Adding the connector fails, or no tools appear

To find where the connector’s request stops, check each point on its path in order:

<Steps>
  <Step title="The tunnel stack is connected">
    Check the tunnel client’s connection, the first point in [Find where a request failed](https://platform.claude.com/docs/en/agents-and-tools/mcp-tunnels/claude-enterprise/check-a-tunnel#find-where-a-request-failed). The **Ready** state on the tunnel’s page doesn’t confirm this connection.
  </Step>

  <Step title="The tunnel is in the connector’s organization">
    Check that the connector’s organization lists the tunnel under **Tunnels**.
  </Step>

  <Step title="The tunnel has a certificate">
    Check that the tunnel’s page doesn’t show **Needs certificate**. While it does, Claude sends the tunnel no requests.
  </Step>

  <Step title="The connector URL’s subdomain matches a route in each install">
    On Docker Compose, the subdomain must also be listed under `servers` in `config/tunnel-client.yaml`. If it doesn’t match, correct the URL or [add the route](https://platform.claude.com/docs/en/agents-and-tools/mcp-tunnels/claude-enterprise/add-a-server#add-the-route). A request for an unknown name doesn’t reach the proxy.
  </Step>

  <Step title="The connector URL has the right path">
    Check that the connector URL includes your MCP server’s path, such as `/mcp`.
  </Step>
</Steps>
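
The last two checks depend on two parts of the connector URL. This minimal sketch prints both so you can compare them with your routes and your server’s path. It assumes that the route name is the first label of the hostname. The function name and the example URL are hypothetical.

```bash
# Hypothetical helper: print the subdomain and path of a connector URL.
# Assumption: the route name is the first label of the hostname.
split_connector_url() {
  rest=${1#*://}            # drop the scheme
  host=${rest%%/*}          # text before the first slash
  url_path=${rest#"$host"}  # text after the host, empty if there is no path
  printf 'subdomain=%s\n' "${host%%.*}"
  printf 'path=%s\n' "${url_path:-(none)}"
}

# Hypothetical URL; prints subdomain=docs and path=/mcp
split_connector_url https://docs.example.tunnel.anthropic.com/mcp
```

A result of `path=(none)` means that the URL has no path, so check whether your server needs one.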

## The tunnel client never connects

Run the tunnel client’s `doctor` command, and fix the check that fails.

<Tabs>
  <Tab title="Helm">
    Replace `<pod>` with a pod that isn’t Ready. If its status isn’t `Running`, follow [A rollout doesn’t finish](https://platform.claude.com/docs/en/agents-and-tools/mcp-tunnels/claude-enterprise/troubleshooting#a-rollout-does-not-finish).

    ```bash
    kubectl -n mcp-tunnel exec <pod> -c tunnel-client -- \
      /tunnel-client doctor --config /etc/tunnel-client/config/tunnel-client-config.yaml
    ```
  </Tab>

  <Tab title="Docker Compose">
    If the container isn’t running, look up the error from `docker compose logs tunnel-client` in [Tunnel client errors](https://platform.claude.com/docs/en/agents-and-tools/mcp-tunnels/claude-enterprise/troubleshooting#tunnel-client-connection).

    ```bash
    docker compose exec tunnel-client /tunnel-client doctor --config /etc/tunnel-client/config.yaml
    ```
  </Tab>
</Tabs>

Match the result:

| Result | Fix |
| ----- | ----- |
| DNS or TCP fails | Compare your firewall rules with the stack’s [outbound connections](https://platform.claude.com/docs/en/agents-and-tools/mcp-tunnels/claude-enterprise/network-requirements#outbound-connections). |
| TLS fails | If a forward proxy intercepts TLS, use the fix for [`certificate signed by unknown authority`](https://platform.claude.com/docs/en/agents-and-tools/mcp-tunnels/claude-enterprise/troubleshooting#the-tunnel-client-logs-certificate-signed-by-unknown-authority). Otherwise, check the firewall. |
| `local proxy` fails | Look up the error from the proxy’s logs in [Proxy errors](https://platform.claude.com/docs/en/agents-and-tools/mcp-tunnels/claude-enterprise/troubleshooting#routes-and-certificates). On Docker Compose, also check that `proxy.url` in `config/tunnel-client.yaml` is `http://mcp-proxy:8080`. |
| The output or the tunnel client’s log holds an error message | Look it up in [Tunnel client errors](https://platform.claude.com/docs/en/agents-and-tools/mcp-tunnels/claude-enterprise/troubleshooting#tunnel-client-connection). |
| Each check passes | Check whether [the tunnel is at capacity](https://platform.claude.com/docs/en/agents-and-tools/mcp-tunnels/claude-enterprise/troubleshooting#the-tunnel-is-at-capacity) or the log shows [`exceeds limit 100`](https://platform.claude.com/docs/en/agents-and-tools/mcp-tunnels/claude-enterprise/troubleshooting#the-tunnel-client-logs-exceeds-limit-100), because `doctor` passes in both cases. |
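
On Helm, `doctor` needs a pod that isn’t Ready. One way to list candidates is this sketch, which assumes the default `kubectl get pods` columns (`NAME`, `READY`, `STATUS`). The function name is hypothetical.

```bash
# Hypothetical helper: list pods whose containers aren't all ready.
# Assumption: column 2 is READY (such as 1/2) and column 3 is STATUS.
not_ready_pods() {
  kubectl -n mcp-tunnel get pods --no-headers |
    awk '{ split($2, ready, "/") }
         # Skip finished Job pods, which also show fewer ready containers.
         ready[1] != ready[2] && $3 != "Completed" { print $1, $3 }'
}
```

Run `not_ready_pods`, and use a pod with the status `Running` for `doctor`.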

## Helm install fails with a hook error

Don’t delete the `mcp-tunnel` Secret or its namespace, because the Secret can hold a certificate authority (CA) that is already on the tunnel.

<Steps>
  <Step title="Correct the error">
    Look up the error from `kubectl -n mcp-tunnel logs job/mcp-tunnel-setup` in [Setup errors](https://platform.claude.com/docs/en/agents-and-tools/mcp-tunnels/claude-enterprise/troubleshooting#setup-errors), and correct it. If the Job’s pod never started, correct what `kubectl -n mcp-tunnel describe pod <pod>` names.
  </Step>

  <Step title="Try again">
    Follow [Run setup again](https://platform.claude.com/docs/en/agents-and-tools/mcp-tunnels/claude-enterprise/repairs#run-setup-again), which says when to use `helm uninstall`.
  </Step>
</Steps>
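
The first step has two cases, which this sketch combines: it prints the setup log, or describes the Job’s pod when there is no log. It assumes that the pod carries the standard `job-name` label that Kubernetes sets on Job pods. The function name is hypothetical.

```bash
# Hypothetical helper: show why the setup Job failed.
show_setup_failure() {
  log=$(kubectl -n mcp-tunnel logs job/mcp-tunnel-setup 2>/dev/null || true)
  if [ -n "$log" ]; then
    printf '%s\n' "$log"
  else
    # No log: the pod probably never started, so show its events instead.
    # Assumption: the pod has the standard job-name label.
    kubectl -n mcp-tunnel describe pod -l job-name=mcp-tunnel-setup
  fi
}
```

The function only reads from the cluster, so it leaves the `mcp-tunnel` Secret in place.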

## A rollout doesn’t finish

On Helm, correct a stalled rollout immediately, because the old pods serve only until they restart. Match the status of a new pod:

| Status | Fix |
| ----- | ----- |
| `Init:Error` or `Init:CrashLoopBackOff` | Run `kubectl -n mcp-tunnel logs <pod> -c check`. For a certificate error, check the causes of [`tls handshake failed`](https://platform.claude.com/docs/en/agents-and-tools/mcp-tunnels/claude-enterprise/troubleshooting#proxy-logs-tls-handshake-failed). For any other error, correct the value that it names, and [apply the change](https://platform.claude.com/docs/en/agents-and-tools/mcp-tunnels/claude-enterprise/apply-a-change#apply-a-change). |
| `CreateContainerConfigError` | Check that `tunnel.connectTokenSecret` names a Secret with a `connect-token` key. |
| `Init:0/1` | If the server certificate’s Secret or one of its keys is missing, [run setup again](https://platform.claude.com/docs/en/agents-and-tools/mcp-tunnels/claude-enterprise/repairs#run-setup-again) or [create `tunnel-tls` again](https://platform.claude.com/docs/en/agents-and-tools/mcp-tunnels/claude-enterprise/setup#set-up-the-certificates). |
| `Pending` | Check that the cluster has room for the pod that a rollout adds. |
| `CrashLoopBackOff` | Run `kubectl -n mcp-tunnel logs <pod> -c tunnel-client --previous` and the same command with `-c mcp-proxy`. Correct the value that the error names, and [apply the change](https://platform.claude.com/docs/en/agents-and-tools/mcp-tunnels/claude-enterprise/apply-a-change#apply-a-change). |
| `Running` and not Ready | Check both [The tunnel client never connects](https://platform.claude.com/docs/en/agents-and-tools/mcp-tunnels/claude-enterprise/troubleshooting#the-tunnel-client-never-connects) and [The tunnel is at capacity](https://platform.claude.com/docs/en/agents-and-tools/mcp-tunnels/claude-enterprise/troubleshooting#the-tunnel-is-at-capacity). |
| Any other status | Correct what `kubectl -n mcp-tunnel describe pod <pod>` names. Then, [apply the change](https://platform.claude.com/docs/en/agents-and-tools/mcp-tunnels/claude-enterprise/apply-a-change#apply-a-change). |
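
For `CreateContainerConfigError`, you can check the Secret’s keys without printing the token. This is a minimal sketch, assuming the Secret is in the `mcp-tunnel` namespace. The function name is hypothetical.

```bash
# Hypothetical helper: succeed if the named Secret has a connect-token key.
# Assumption: the Secret is in the mcp-tunnel namespace.
has_connect_token_key() {
  # The template prints key names only, never the values.
  kubectl -n mcp-tunnel get secret "$1" \
    -o go-template='{{range $key, $value := .data}}{{$key}}{{"\n"}}{{end}}' |
    grep -qx 'connect-token'
}
```

Pass the value of `tunnel.connectTokenSecret`, as in `has_connect_token_key <secret> && echo found`. No `found` line means that the Secret or the key is missing.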

## An Argo CD sync fails at setup

If you haven’t already, correct the error that `kubectl -n mcp-tunnel logs job/mcp-tunnel-setup` shows, using the fix from [Setup errors](https://platform.claude.com/docs/en/agents-and-tools/mcp-tunnels/claude-enterprise/troubleshooting#setup-errors). If that fix has you run setup again, follow those steps, which send you back here. Then, clear the failed sync:

<Steps>
  <Step title="Delete what the sync left behind">
    Delete the setup Job (with its log) and the other objects that the sync left behind.

    ```bash
    kubectl delete job,sa,role,rolebinding,netpol -n mcp-tunnel \
      --field-selector metadata.name=mcp-tunnel-setup
    ```

    If an object remains after the delete, remove its `argocd.argoproj.io/hook-finalizer` finalizer, for example with `kubectl edit`.
  </Step>

  <Step title="Start a new sync">
    Sync again. If the new sync fails immediately with the first sync’s message, sync once more.
  </Step>
</Steps>
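
As an alternative to `kubectl edit`, this sketch removes only the Argo CD hook finalizer with a JSON patch and keeps any other finalizers. It assumes the object is named `mcp-tunnel-setup`, as in the delete command. The function name is hypothetical.

```bash
# Hypothetical helper: remove the Argo CD hook finalizer from one object.
# Assumption: the object is named mcp-tunnel-setup.
remove_hook_finalizer() {
  kind=$1
  # Find the finalizer's zero-based position in the list.
  index=$(kubectl -n mcp-tunnel get "$kind" mcp-tunnel-setup \
    -o go-template='{{range .metadata.finalizers}}{{.}}{{"\n"}}{{end}}' |
    awk '$0 == "argocd.argoproj.io/hook-finalizer" { print NR - 1; exit }')
  # Nothing to do if the object doesn't have that finalizer.
  [ -n "$index" ] || return 0
  kubectl -n mcp-tunnel patch "$kind" mcp-tunnel-setup --type=json \
    -p "[{\"op\":\"remove\",\"path\":\"/metadata/finalizers/$index\"}]"
}
```

For example, run `remove_hook_finalizer job` if the Job remains, and repeat it for each other kind that remains.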

## Verification fails

Don’t install or run a chart or image that fails when you [verify the release](https://platform.claude.com/docs/en/agents-and-tools/mcp-tunnels/claude-enterprise/setup#verify-the-release). Match the error that cosign prints:

| Error | Fix |
| ----- | ----- |
| `tuf refresh failed` | Allow the connection to `tuf-repo-cdn.sigstore.dev`, or verify from another machine. |
| `no signatures found` | Check that cosign is version 3 or later, the address is the public one on `us-docker.pkg.dev`, and the digest matches [MCP tunnel releases](https://platform.claude.com/docs/en/agents-and-tools/mcp-tunnels/claude-enterprise/releases). Then, verify again. |
| Any other error, or `no signatures found` after those checks | Contact your Anthropic account team. |
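
Two of these causes are local to the machine that runs cosign. This sketch checks them, assuming that `cosign version` prints a line such as `GitVersion: v3.0.0`. The function name is hypothetical, and the sketch doesn’t check the address or the digest.

```bash
# Hypothetical helper: check the cosign version and the TUF connection.
check_cosign_prerequisites() {
  # Assumption: the output has a line such as "GitVersion: v3.0.0".
  major=$(cosign version 2>&1 |
    awk '$1 == "GitVersion:" { sub(/^v/, "", $2); split($2, v, "."); print v[1] }')
  if [ "${major:-0}" -ge 3 ] 2>/dev/null; then
    echo 'cosign: version 3 or later'
  else
    echo 'cosign: too old or version unknown'
  fi

  # Any HTTP response counts as reachable; only a failed connection doesn't.
  if curl -s -o /dev/null --max-time 10 https://tuf-repo-cdn.sigstore.dev/; then
    echo 'tuf: reachable'
  else
    echo 'tuf: unreachable'
  fi
}
```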

## The tunnel is at capacity

A tunnel client that is refused because the tunnel is at its limit waits and repeats `relay authenticated` in its log.

<Steps>
  <Step title="Look for the capacity line">
    [Read the tunnel client’s log](https://platform.claude.com/docs/en/agents-and-tools/mcp-tunnels/claude-enterprise/check-a-tunnel#find-where-a-request-failed) without `--since`, and look for `relay reports this tunnel at capacity`. That line appears only in about the first minute of the wait. On Helm, an older line from a pod that shows `2/2` under `READY` needs no action.
  </Step>

  <Step title="Make room if you find the line">
    If you find it, stop a tunnel client that you don’t need, and stay below the limit in [Tunnel maximums](https://platform.claude.com/docs/en/agents-and-tools/mcp-tunnels/claude-enterprise/limits#tunnel-limits). On Helm, you can lower `gateway.replicaCount` and [apply the change](https://platform.claude.com/docs/en/agents-and-tools/mcp-tunnels/claude-enterprise/apply-a-change#apply-a-change).
  </Step>
</Steps>
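
On Helm, the line can be in any pod’s log. This sketch searches each pod’s full tunnel client log and prints the pods that contain it, with their `READY` value. It assumes the default `kubectl get pods` columns, and the function name is hypothetical.

```bash
# Hypothetical helper: list pods whose log has the capacity line.
# Assumption: column 1 is NAME and column 2 is READY.
find_capacity_lines() {
  kubectl -n mcp-tunnel get pods --no-headers |
    while read -r pod ready _; do
      # Pods without a tunnel-client container produce no output here.
      if kubectl -n mcp-tunnel logs "$pod" -c tunnel-client 2>/dev/null |
        grep -qF 'relay reports this tunnel at capacity'; then
        echo "$pod $ready"
      fi
    done
}
```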

If you have to run at the limit on Helm, change the [rollout strategy](https://platform.claude.com/docs/en/agents-and-tools/mcp-tunnels/claude-enterprise/configuration#rollout-strategy).

## The server certificate expired or didn’t renew

If all of `data/` was lost on Docker Compose (Docker can report `bind source path does not exist`), first [create the data directory again](https://platform.claude.com/docs/en/agents-and-tools/mcp-tunnels/claude-enterprise/repairs#if-data-was-lost).

If the setup component issues the certificate, renew it with these steps, in a cluster or on the [first host](https://platform.claude.com/docs/en/agents-and-tools/mcp-tunnels/claude-enterprise/several-installs#first-host). Two kinds of install skip the steps:

* **You issue the certificate:** [Renew your server certificate](https://platform.claude.com/docs/en/agents-and-tools/mcp-tunnels/claude-enterprise/manage-your-certificates#renew-your-server-certificate).
* **An added Docker Compose host copies it from the first host:** Don’t renew on the added host. If the first host’s certificate also needs renewal, renew it there. Then, [copy the new certificate](https://platform.claude.com/docs/en/agents-and-tools/mcp-tunnels/claude-enterprise/several-installs#copy-a-new-certificate).

<Steps>
  <Step title="Finish setup">
    If the last setup run failed, [run setup again](https://platform.claude.com/docs/en/agents-and-tools/mcp-tunnels/claude-enterprise/repairs#run-setup-again).
  </Step>

  <Step title="Run the renewal">
    <Tabs>
      <Tab title="Helm">
        ```bash
        kubectl -n mcp-tunnel create job renew-now --from=cronjob/mcp-tunnel-cert-renew
        kubectl -n mcp-tunnel wait --for=condition=complete job/renew-now --timeout=120s
        kubectl -n mcp-tunnel logs job/renew-now
        kubectl -n mcp-tunnel delete job renew-now
        ```
      </Tab>

      <Tab title="Docker Compose">
        ```bash
        docker compose run --rm -T setup renew-cert --output=dir:/data --renew-before=720h
        ```
      </Tab>
    </Tabs>

    On success, the log shows `certificate renewal completed successfully`. With more than 30 days left, it shows `not yet due for renewal; skipping`.
  </Step>

  <Step title="Run setup if the renewal asks for it">
    If the log shows `setup did not finish the change to a new CA` or `run init first`, the fix depends on who created the CA:

    * **The setup component:** [Run setup with a new token](https://platform.claude.com/docs/en/agents-and-tools/mcp-tunnels/claude-enterprise/repairs#run-setup-with-a-new-token).
    * **You:** [Run setup again](https://platform.claude.com/docs/en/agents-and-tools/mcp-tunnels/claude-enterprise/repairs#run-setup-again), which needs no token.

    Then, run the renewal again. It skips if setup issued a new certificate.
  </Step>

  <Step title="Put the new certificate in use">
    * **Helm:** Delete each pod that is still in `Init`, so it restarts.
    * **Docker Compose:** [Copy the new certificate](https://platform.claude.com/docs/en/agents-and-tools/mcp-tunnels/claude-enterprise/several-installs#copy-a-new-certificate) to any added hosts.
  </Step>

  <Step title="Correct the daily renewal">
    Correct what stopped the daily renewal or this run:

    * **Helm:** Read the logs of the CronJob’s failed Jobs, and check the `cert-renew` rule in [Egress policy](https://platform.claude.com/docs/en/agents-and-tools/mcp-tunnels/claude-enterprise/configuration#egress-policy).
    * **Docker Compose:** Check the [renewal schedule](https://platform.claude.com/docs/en/agents-and-tools/mcp-tunnels/claude-enterprise/setup-docker-compose#schedule-certificate-renewal).
  </Step>
</Steps>
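
To see whether a renewal should issue a new certificate, compare the expiry date with the 720-hour (30-day) window. This is a minimal sketch with OpenSSL, assuming you have the server certificate as a PEM file. The function name and the file name are hypothetical.

```bash
# Hypothetical helper: report where a PEM certificate is in the renewal window.
# Assumption: $1 is the server certificate in PEM format.
cert_state() {
  # Stop if the file isn't a readable certificate.
  openssl x509 -in "$1" -noout -enddate >/dev/null || return 2

  # -checkend N fails when the certificate expires within N seconds.
  if ! openssl x509 -in "$1" -noout -checkend 0 >/dev/null; then
    echo 'expired'
  elif ! openssl x509 -in "$1" -noout -checkend $((720 * 3600)) >/dev/null; then
    echo 'due for renewal'
  else
    echo 'not yet due'
  fi
}
```

For example, run `cert_state server.pem` before and after the renewal.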

## Sign-in redirects to a tunnel address that doesn’t load

Give members’ browsers a sign-in URL that they can reach. [Choose how Claude finds the endpoints](https://platform.claude.com/docs/en/agents-and-tools/mcp-tunnels/claude-enterprise/oauth#choose-a-method), and use that method. With a Tunnel OAuth configuration, set **Authorization endpoint** to the sign-in URL.

## Sign-in succeeds in the browser but the connector never connects

Send the token exchange through the tunnel, because the usual cause is a token endpoint that Claude can’t reach. Members have to connect again after these steps:

<Steps>
  <Step title="Add the route">
    [Route the authorization server through the tunnel](https://platform.claude.com/docs/en/agents-and-tools/mcp-tunnels/claude-enterprise/oauth#route-the-authorization-server-through-the-tunnel).
  </Step>

  <Step title="Point the endpoints at the tunnel">
    With an Owner, [set the Tunnel OAuth configuration](https://platform.claude.com/docs/en/agents-and-tools/mcp-tunnels/claude-enterprise/oauth#set-the-tunnel-oauth-configuration) with the route’s tunnel hostname in **Token endpoint** and in any **Registration endpoint**.
  </Step>

  <Step title="Confirm the token exchange">
    During a sign-in, confirm in the proxy’s log that the token request arrives and the authorization server answers it.
  </Step>
</Steps>
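
For the last step, this sketch filters recent proxy log lines on Docker Compose. It reads the `request completed` lines of the `mcp-proxy` service, which show the hostname in `request_host` and the server’s response in `status`. The function name is hypothetical.

```bash
# Hypothetical helper: show recent completed requests for one hostname.
recent_requests_for() {
  docker compose logs --since 5m mcp-proxy |
    grep -F 'request completed' |
    grep -F -- "$1"
}
```

Sign in, then run `recent_requests_for <hostname>` with the route’s tunnel hostname from **Token endpoint**. On Helm, read the log with `kubectl -n mcp-tunnel logs <pod> -c mcp-proxy --since=5m` instead.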

## A change to OAuth metadata doesn’t apply

You can’t clear Claude’s saved copy of the metadata, so wait until Claude reads the metadata again at a sign-in. The saved copy doesn’t affect the issuer and endpoints in a Tunnel OAuth configuration. With a Tunnel OAuth configuration or split metadata, Claude saves the MCP server’s metadata and the authorization server’s metadata together:

* **Both reads succeed:** At sign-in, Claude reads both again if the saved copy is more than 5 minutes old.
* **Either read fails:** Claude can keep using the saved copy for up to 24 hours, so a correction to either document, such as to `resource`, has to wait.
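
Because one failed read delays both documents, it can help to confirm that each one loads. This sketch prints the HTTP status of each, assuming the default well-known paths from RFC 9728 and RFC 8414. Your paths can differ, and a local check doesn’t prove that Claude can reach the same URLs. The function name is hypothetical.

```bash
# Hypothetical helper: print the HTTP status of both metadata documents.
# $1: MCP server origin, $2: authorization server origin.
# Assumption: both use the default well-known paths.
metadata_status() {
  for url in \
    "$1/.well-known/oauth-protected-resource" \
    "$2/.well-known/oauth-authorization-server"; do
    # curl reports 000 when it gets no HTTP response.
    code=$(curl -s -o /dev/null --max-time 10 -w '%{http_code}' "$url" || true)
    echo "$code $url"
  done
}
```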

## Errors in claude.ai

An Owner sees these messages and states.

| What you see | Fix |
| ----- | ----- |
| **Creating tunnel tokens is turned off for this organization** | Ask your Anthropic account team how to allow new API keys, because connect tokens and setup tokens follow that setting. Existing tokens keep working until they expire, so ask before a connect token expires. |
| The **Token endpoint** field rejects the URL | Use a URL under `tunnel.anthropic.com` or on the origin of **Authorization endpoint**, because the field accepts no other. |
| The **Tunnels** page is missing from **Organization settings**, or its link opens another settings page | Check that you’re an Owner in an organization on the Enterprise plan and that no compliance configuration [rules out tunnels](https://platform.claude.com/docs/en/agents-and-tools/mcp-tunnels/claude-enterprise/overview#availability). If both hold, ask your Anthropic account team for [access to MCP tunnels](https://platform.claude.com/docs/en/agents-and-tools/mcp-tunnels/claude-enterprise/overview#get-access). |
| A tunnel’s page has no **Connect tokens** section | Follow [Upgrading from research preview](https://platform.claude.com/docs/en/agents-and-tools/mcp-tunnels/claude-enterprise/migration#upgrading-from-research-preview), because the tunnel is from the research preview. |
| The **Tunnels** page allows only archiving and revoking | This is expected when your organization has lost the use of tunnels. |
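
The **Token endpoint** rule can be sketched as a check on the URL’s origin (scheme, host, and port). This approximates the rule and isn’t the field’s own validation. It assumes HTTPS for tunnel URLs and compares origins as plain text. The function names and example hosts are hypothetical.

```bash
# Hypothetical helper: print the scheme, host, and port of a URL.
url_origin() {
  rest=${1#*://}
  echo "${1%%://*}://${rest%%[/?#]*}"
}

# Hypothetical helper: $1 is the token endpoint, $2 the authorization endpoint.
# Assumption: origins are compared as text, with no normalization.
token_endpoint_allowed() {
  token_origin=$(url_origin "$1")
  case "$token_origin" in
    https://*.tunnel.anthropic.com) return 0 ;;
  esac
  [ "$token_origin" = "$(url_origin "$2")" ]
}

# Hypothetical hosts; prints "allowed" because the origins match
token_endpoint_allowed https://sso.example.corp/token https://sso.example.corp/authorize &&
  echo allowed
```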

### Limit of 10 tunnels reached

Removing a tunnel archives it, which is permanent. With the person who runs its tunnel stack, [remove a tunnel](https://platform.claude.com/docs/en/agents-and-tools/mcp-tunnels/claude-enterprise/remove-a-tunnel) that you don’t use, or ask your Anthropic account team about the limit. The message **This organization already has the maximum number of tunnels it may create** has the same fix.

### Limit of 2 certificates reached

When a CA is revoked, requests fail immediately on any install that still uses it, until an Owner adds it again or you replace it. With the person who runs the tunnel stack, [revoke an unused certificate](https://platform.claude.com/docs/en/agents-and-tools/mcp-tunnels/claude-enterprise/repairs#revoke-an-unused-certificate).

## Setup errors

When the setup component fails, it logs `init failed` with the cause. If a status such as 401 follows `registering certificate`, use the row for that status. After you correct the cause, [run setup again](https://platform.claude.com/docs/en/agents-and-tools/mcp-tunnels/claude-enterprise/repairs#run-setup-again), unless the entry gives another step.

* **Helm:** Read the log with `kubectl -n mcp-tunnel logs job/mcp-tunnel-setup`.
* **Docker Compose:** The log uses the Helm chart’s names. `tunnel.id` and `tunnel.domain` are `TUNNEL_ID` and `TUNNEL_DOMAIN` in `.env`, and each key of the `mcp-tunnel` Secret is a file in `data/`.

| Status or message | Fix |
| ----- | ----- |
| 400 with `maximum of 2 non-archived certificates` | [Make room for the new CA](https://platform.claude.com/docs/en/agents-and-tools/mcp-tunnels/claude-enterprise/troubleshooting#setup-fails-with-a-maximum-of-2-certificates). |
| 400 for an archived tunnel | Archiving is permanent, so set up a new tunnel. |
| 400 for a disabled or revoked customer-managed encryption key | Have the key turned on again. |
| 400 for your organization’s configuration, or 403 with `Tunnel management API is not enabled` | Contact your Anthropic account team. |
| 401 | Check whether a forward proxy removes the `anthropic-beta` header. If it does, make it pass the header. Otherwise, the setup token is no longer valid or is another credential, such as a connect token or a Developer API key, so [run setup with a new token](https://platform.claude.com/docs/en/agents-and-tools/mcp-tunnels/claude-enterprise/repairs#run-setup-with-a-new-token). |
| 403 with `Permission denied` | [Run setup with a new token](https://platform.claude.com/docs/en/agents-and-tools/mcp-tunnels/claude-enterprise/repairs#run-setup-with-a-new-token). Either you stored another API key, or your plan or compliance configuration rules out tunnels. |
| 403 with another message | Check each restriction that your organization uses, because a new token doesn’t help. For the IP allowlist and Tenant Restrictions, use the fixes for [`HTTP 403 Forbidden`](https://platform.claude.com/docs/en/agents-and-tools/mcp-tunnels/claude-enterprise/troubleshooting#the-tunnel-client-logs-http-403-forbidden). |
| 404 with `Tunnel not found` | Compare your tunnel ID with the tunnel’s page. If the IDs differ, correct yours. If they match, the setup token belongs to another tunnel, so [run setup with a new token](https://platform.claude.com/docs/en/agents-and-tools/mcp-tunnels/claude-enterprise/repairs#run-setup-with-a-new-token). |
| 404 with another message | Use images that passed [Verify the release](https://platform.claude.com/docs/en/agents-and-tools/mcp-tunnels/claude-enterprise/setup#verify-the-release), and check that any forward proxy passes the `anthropic-beta` header. |
| 503 | Run setup again later with the same token. |
| `certificate signed by unknown authority` | Follow the forward proxy page from [Choose what the forward proxy inspects](https://platform.claude.com/docs/en/agents-and-tools/mcp-tunnels/claude-enterprise/forward-proxy#choose-what-it-inspects). At **Continue the deployment**, use the case for a failed setup. |
| `it has no credential` | [Run setup with a new token](https://platform.claude.com/docs/en/agents-and-tools/mcp-tunnels/claude-enterprise/repairs#run-setup-with-a-new-token). |
| `Each tunnel has its own domain` | Compare your tunnel ID and domain with the tunnel’s page, and correct the wrong one. If both match, setup stored a wrong value, so [correct the wrong tunnel domain or ID](https://platform.claude.com/docs/en/agents-and-tools/mcp-tunnels/claude-enterprise/correct-a-domain-or-id#correct-a-wrong-tunnel-domain-or-id). |
| `this release runs chart 2.x, and this is chart 3.x` | For chart 3 (`tunnel` in the chart address), follow [Upgrading from research preview](https://platform.claude.com/docs/en/agents-and-tools/mcp-tunnels/claude-enterprise/migration#upgrading-from-research-preview) with a new `values.yaml`. To stay on chart 2, use the address with `mcp-tunnel`, whatever your install’s name, and leave `tunnel.connectTokenSecret` out of your values. |
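
Several rows ask you to compare your tunnel ID or domain with the tunnel’s page. On Docker Compose, this sketch compares a value in `.env` with one that you copy from the page. It assumes unquoted `NAME=value` lines, and the function name is hypothetical.

```bash
# Hypothetical helper: compare a variable in .env with an expected value.
# Assumption: .env has unquoted NAME=value lines.
compare_env_value() {
  # If the name appears more than once, use the last line.
  actual=$(sed -n "s/^$1=//p" .env | tail -n 1)
  if [ "$actual" = "$2" ]; then
    echo "$1 matches"
  else
    echo "$1 differs: .env has '$actual'"
  fi
}
```

In the deployment directory, run `compare_env_value TUNNEL_ID <id>` and `compare_env_value TUNNEL_DOMAIN <domain>`.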

### Helm stops with `chart reference digest mismatch`

Don’t take the registry’s digest from the error, because it can belong to a replaced chart. Compare the chart version and the digest in your command with your records or with [MCP tunnel releases](https://platform.claude.com/docs/en/agents-and-tools/mcp-tunnels/claude-enterprise/releases). If both are correct, contact your Anthropic account team. For an urgent change meanwhile, remove `:<chart-version>` from the chart address and keep the digest that you verified.
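
This sketch shows that change to the address. It assumes the form `<repository>/<chart>:<chart-version>@<digest>`. The function name, the example repository, and the example digest are hypothetical.

```bash
# Hypothetical helper: drop the version from a chart address, keep the digest.
# Assumption: the address has the form <repository>/<chart>:<version>@<digest>.
drop_chart_version() {
  digest=${1##*@}    # text after the last @
  name=${1%@*}       # repository, chart, and version
  chart=${name##*/}  # last path segment, which holds the version
  echo "${name%/*}/${chart%%:*}@$digest"
}

# Hypothetical address; prints oci://registry.example/charts/tunnel@sha256:abc123
drop_chart_version oci://registry.example/charts/tunnel:3.0.0@sha256:abc123
```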

### Setup fails with `the CA that you supply is not usable`

Meet the requirement that the rest of the message names. If that takes a new CA and no install uses the CA that setup refused, have an Owner revoke the refused CA. Do that before you add the new one, because a tunnel holds two CAs at most.

For a new CA, match your case:

* **Your CA can’t issue a server certificate for its full 90 days:** If it’s the CA in use, revoke nothing here. [Replace your own CA](https://platform.claude.com/docs/en/agents-and-tools/mcp-tunnels/claude-enterprise/replace-the-ca#replace-your-own-ca).
* **Any other case:** [Add the CA to the tunnel](https://platform.claude.com/docs/en/agents-and-tools/mcp-tunnels/claude-enterprise/manage-your-certificates#add-a-ca-to-the-tunnel) before you supply it.

On a first install, repeat **Your own CA** in the [Helm certificate setup](https://platform.claude.com/docs/en/agents-and-tools/mcp-tunnels/claude-enterprise/setup#set-up-the-certificates) or [Docker Compose certificate setup](https://platform.claude.com/docs/en/agents-and-tools/mcp-tunnels/claude-enterprise/setup-docker-compose#set-up-the-certificates) with the new CA.
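
Before you supply a CA, you can check that it stays valid for a server certificate’s full 90 days. This minimal OpenSSL sketch checks only the expiry date, not the CA’s other requirements. It assumes a PEM file, and the function name and file name are hypothetical.

```bash
# Hypothetical helper: succeed if the CA is valid for at least 90 more days.
# Assumption: $1 is the CA certificate in PEM format.
ca_outlasts_server_cert() {
  # -checkend N fails when the certificate expires within N seconds.
  openssl x509 -in "$1" -noout -checkend $((90 * 24 * 3600)) >/dev/null
}
```

For example, run `ca_outlasts_server_cert ca.pem && echo ok`.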

### Setup fails with a maximum of 2 certificates

When a CA is revoked, requests fail immediately on any install that still uses it, until an Owner adds it again or you replace it. When the log shows `maximum of 2 non-archived certificates`, make room for the new CA:

<Steps>
  <Step title="Make room">
    With an Owner, [revoke an unused certificate](https://platform.claude.com/docs/en/agents-and-tools/mcp-tunnels/claude-enterprise/repairs#revoke-an-unused-certificate).
  </Step>

  <Step title="Continue the setup">
    If you removed the install whose setup failed, [add the cluster](https://platform.claude.com/docs/en/agents-and-tools/mcp-tunnels/claude-enterprise/several-installs#add-a-cluster) or [add the host](https://platform.claude.com/docs/en/agents-and-tools/mcp-tunnels/claude-enterprise/several-installs#add-a-host) again. Otherwise, [run setup again](https://platform.claude.com/docs/en/agents-and-tools/mcp-tunnels/claude-enterprise/repairs#run-setup-again).
  </Step>

  <Step title="Confirm the fix">
    [Test the tunnel with a tool call](https://platform.claude.com/docs/en/agents-and-tools/mcp-tunnels/claude-enterprise/check-a-tunnel#test-the-tunnel-with-a-tool-call).
  </Step>
</Steps>

## Tunnel client errors

These errors appear in the [tunnel client’s log](https://platform.claude.com/docs/en/agents-and-tools/mcp-tunnels/claude-enterprise/check-a-tunnel#find-where-a-request-failed), which calls Anthropic’s tunnel endpoints `relay`.

| Message | Fix |
| ----- | ----- |
| `certificate signed by unknown authority` | Follow the forward proxy page from [Choose what the forward proxy inspects](https://platform.claude.com/docs/en/agents-and-tools/mcp-tunnels/claude-enterprise/forward-proxy#choose-what-it-inspects). At **Continue the deployment**, use the case for a running stack. |
| `HTTP 403 Forbidden` | Check each restriction that your organization uses, because a new token doesn’t help. Ask an Owner to add a missing egress address to the [IP allowlist](https://platform.claude.com/docs/en/agents-and-tools/mcp-tunnels/claude-enterprise/network-requirements#ip-allowlist). On a forward proxy, allow WebSocket upgrades, and include the tunnel’s organization in any [Tenant Restrictions](https://support.claude.com/en/articles/13198485-enforce-network-level-access-control-with-tenant-restrictions) list. |
| `HTTP 503 Service Unavailable` or `authentication service unavailable` | Wait for the tunnel client to retry. A new token doesn’t help. |
| `exceeds limit 100` | Remove routes, move some to another tunnel, or ask your Anthropic account team about the [route limit](https://platform.claude.com/docs/en/agents-and-tools/mcp-tunnels/claude-enterprise/limits#tunnel-limits). |
| `is below minimum supported version` | For a research preview tunnel on a release before 3.0.0, follow [Upgrading from research preview](https://platform.claude.com/docs/en/agents-and-tools/mcp-tunnels/claude-enterprise/migration#upgrading-from-research-preview). Otherwise, [upgrade to the latest release](https://platform.claude.com/docs/en/agents-and-tools/mcp-tunnels/claude-enterprise/migration#upgrade-to-a-new-release). |
| `relay disconnected, reconnecting` | This line is expected, because Anthropic can close a connection at any time, such as during its own deployments. The tunnel client reconnects by itself, and new requests use another open connection. If the `attempt` value keeps rising, all connections stay down for more than 1 minute, or a pod stops being Ready, follow [The tunnel client never connects](https://platform.claude.com/docs/en/agents-and-tools/mcp-tunnels/claude-enterprise/troubleshooting#the-tunnel-client-never-connects). |

### The tunnel client logs `HTTP 401 Unauthorized`

Check the token’s status on the tunnel’s page, then [replace the connect token](https://platform.claude.com/docs/en/agents-and-tools/mcp-tunnels/claude-enterprise/replace-a-connect-token). If you stored a setup token or another kind of key instead of a connect token, that key stays valid. Revoking it cuts off anything else that uses it, so check for other uses first, then revoke it.

### The tunnel client logs `invalid credential`

Correct the cause that applies:

* **The connect token belongs to another tunnel:** [Replace the connect token](https://platform.claude.com/docs/en/agents-and-tools/mcp-tunnels/claude-enterprise/replace-a-connect-token). The old token is on the other tunnel’s page; revoke it only if no install there uses it.
* **Your tunnel ID differs from the tunnel’s page:** [Correct the wrong tunnel domain or ID](https://platform.claude.com/docs/en/agents-and-tools/mcp-tunnels/claude-enterprise/correct-a-domain-or-id#correct-a-wrong-tunnel-domain-or-id).
* **The tunnel is archived:** Archiving is permanent, so create a new tunnel with the [Helm setup](https://platform.claude.com/docs/en/agents-and-tools/mcp-tunnels/claude-enterprise/setup) or [Docker Compose setup](https://platform.claude.com/docs/en/agents-and-tools/mcp-tunnels/claude-enterprise/setup-docker-compose).
* **It’s a research preview tunnel for chart 2 or earlier, marked “This is a beta tunnel”:** Follow [Upgrading from research preview](https://platform.claude.com/docs/en/agents-and-tools/mcp-tunnels/claude-enterprise/migration#upgrading-from-research-preview).
* **Your plan or compliance configuration rules out tunnels:** Contact your Anthropic account team.

## Proxy errors

These errors appear in the [proxy’s log](https://platform.claude.com/docs/en/agents-and-tools/mcp-tunnels/claude-enterprise/check-a-tunnel#find-where-a-request-failed). On Helm, a new pod logs startup errors in its `check` container. After you edit a setting, [apply the change](https://platform.claude.com/docs/en/agents-and-tools/mcp-tunnels/claude-enterprise/apply-a-change#apply-a-change).

| Message | Fix |
| ----- | ----- |
| `no route for host` | On Docker Compose, add a route to `config/mcp-proxy.yaml` for each name under `servers` in `config/tunnel-client.yaml`. |
| `refused inner TLS handshake` | Compare `tunnel_domain` in the log line with the tunnel’s page. If they differ, [correct the wrong tunnel domain or ID](https://platform.claude.com/docs/en/agents-and-tools/mcp-tunnels/claude-enterprise/correct-a-domain-or-id#correct-a-wrong-tunnel-domain-or-id). |
| `connection from a non-loopback address` | On Helm, something other than the pod’s tunnel client connected to the proxy, so check that `networkPolicy.ingress.enabled` is `true` and that your cluster’s network plugin enforces NetworkPolicy. On Docker Compose, the warning appears for each request and is expected when `peer_addr` is the address of the `tunnel-client` container. |
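
On Docker Compose, this sketch checks whether a `peer_addr` value belongs to the `tunnel-client` container. It assumes an IPv4 address with an optional port and one running container. The function name and example address are hypothetical.

```bash
# Hypothetical helper: succeed if $1 is an address of the tunnel-client container.
# Assumptions: IPv4 with an optional :port, and one running container.
is_tunnel_client_peer() {
  container=$(docker compose ps -q tunnel-client)
  # Print the container's address on each of its networks, one per line.
  docker inspect \
    --format '{{range .NetworkSettings.Networks}}{{.IPAddress}}{{"\n"}}{{end}}' \
    "$container" |
    grep -qxF -- "${1%:*}"
}
```

For example, run `is_tunnel_client_peer 172.18.0.3:51234 && echo expected`. A container’s address can change when it’s recreated, so use a recent log line.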

### Proxy logs `upstream connection failed` or `DNS lookup failed`

From the proxy’s pod or container, check that the route’s host and port are correct, that the hostname resolves, and that no firewall or network policy blocks the connection.
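
Testing DNS before TCP separates a name problem from a blocked connection. This is a minimal sketch with a hypothetical helper, `check_upstream`. It assumes `getent`, `timeout`, and `bash` are available, which might not be true inside the proxy’s image, so you might need a debug container on the same network.

```bash
# check_upstream is a hypothetical helper: it tests DNS first, then TCP.
# Assumes getent, timeout, and bash are installed where you run it.
check_upstream() {
  host="$1"
  port="$2"

  # Resolve the name with the system resolver.
  if ! getent hosts "$host" >/dev/null; then
    echo "DNS: $host does not resolve"
    return 1
  fi

  # Open a TCP connection through bash's /dev/tcp, and give up after 5 seconds.
  if ! timeout 5 bash -c 'exec 3<>"/dev/tcp/$1/$2"' _ "$host" "$port" 2>/dev/null; then
    echo "TCP: cannot connect to $host:$port"
    return 2
  fi

  echo "OK: $host:$port accepts connections"
}
```

For example, run `check_upstream docs-mcp.example.corp 8080` with the host and port from your route. A `TCP` result points to the port, a firewall, a network policy, or a server that isn’t running.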

If the Helm chart’s [egress policy](https://platform.claude.com/docs/en/agents-and-tools/mcp-tunnels/claude-enterprise/configuration#egress-policy) is on, also add the server to the top-level value `networkPolicy.egress.mcpServers`. Adding the first entry removes the default rule that allows all pods in the release’s namespace, so if the list is empty, add your other servers at the same time.
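
To see whether the list is empty before you edit it, you can print the `networkPolicy` values the release is running with. This sketch assumes the release was installed with `helm` itself, not Argo CD or `kubectl apply`. The helper `show_network_policy` is hypothetical.

```bash
# show_network_policy is a hypothetical helper.
# Arguments: release name, then namespace. Assumes a release installed by helm.
show_network_policy() {
  # --all includes chart defaults as well as your overrides.
  helm get values "$1" --namespace "$2" --all --output yaml |
    # Print from the top-level networkPolicy key up to the next top-level key.
    awk '/^[^ ]/ { show = ($0 ~ /^networkPolicy:/) } show'
}
```

For example, run `show_network_policy mcp-tunnel mcp-tunnel`. For an install with another install name, use that name in place of `mcp-tunnel` in both arguments.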

### Proxy logs `IP validation failed`

Check which address the MCP server’s hostname resolves to. Run the lookup on the proxy’s host or, on Helm, from a pod in the cluster.

```bash
dig +short docs-mcp.example.corp
```
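
On Helm, cluster DNS can return a different address than your workstation does, so a short-lived pod is one way to run the lookup. This sketch assumes your cluster can pull the `busybox:1.36` image and that you can create pods in the namespace. The helper `resolve_in_cluster` and the pod name `dns-check` are hypothetical.

```bash
# resolve_in_cluster is a hypothetical helper.
# Arguments: namespace, then hostname.
# Assumes the cluster can pull busybox:1.36.
resolve_in_cluster() {
  # --rm deletes the pod after nslookup exits.
  kubectl run dns-check --namespace "$1" --rm -i --restart=Never \
    --image=busybox:1.36 --command -- nslookup "$2"
}
```

For example, run `resolve_in_cluster mcp-tunnel docs-mcp.example.corp`, where `mcp-tunnel` stands in for the release’s namespace.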

Keep IP validation on. [Allow another address range](https://platform.claude.com/docs/en/agents-and-tools/mcp-tunnels/claude-enterprise/configuration#allowed-ips) only if the address is legitimate.

### Proxy logs `request completed` with status 421 or a redirect

The proxy returns the server’s response unchanged, so correct the server’s settings or the connector URL:

* **The server returns 421:** Add the host and port of the route’s internal URL, such as `docs-mcp.example.corp:8080`, to the server’s allowed hosts. The `Host` header holds that host and port, and the server refuses it until they’re allowed.
* **The server returns 301, 302, 307, or 308:** Put the final path in the connector URL, including any trailing slash.
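
To see which case applies, you can send a request straight to the route’s internal URL from a host that reaches the server. This is a minimal sketch that assumes the server accepts JSON-RPC over HTTP POST. The helper `check_endpoint` is hypothetical.

```bash
# check_endpoint is a hypothetical helper. It posts a JSON-RPC ping to a URL
# and reports the status. curl doesn't follow redirects without --location.
check_endpoint() {
  result=$(curl --silent --output /dev/null --max-time 10 \
    --write-out '%{http_code} %{redirect_url}' \
    --header 'Content-Type: application/json' \
    --header 'Accept: application/json, text/event-stream' \
    --data '{"jsonrpc":"2.0","id":1,"method":"ping"}' \
    "$1" || true)
  code=${result%% *}     # text before the first space
  location=${result#* }  # text after the first space (empty without a redirect)

  case "$code" in
    421) echo "421: the server refuses this Host header" ;;
    301|302|307|308) echo "$code: the server redirects to $location" ;;
    000) echo "no HTTP response" ;;
    *) echo "$code: no Host or redirect problem" ;;
  esac
}
```

For example, run `check_endpoint http://docs-mcp.example.corp:8080/mcp`, where the scheme and the `/mcp` path are assumptions. After a redirect, use the path it reports in the connector URL.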

If the server builds its public URL from `Host` or forwarding headers, set the tunnel hostname in the server’s configuration. The proxy removes `Cookie`, `Forwarded`, `X-Forwarded-*`, `X-Real-IP`, and similar request headers, and it adds no forwarding headers.

### Proxy logs `tls handshake failed`

A single line during a reconnect is expected. If the line repeats for each request, Anthropic is rejecting the proxy’s certificate. Check each of these causes:

| Cause | Fix |
| ----- | ----- |
| The CA isn’t active on the tunnel | [Print the CA fingerprint](https://platform.claude.com/docs/en/agents-and-tools/mcp-tunnels/claude-enterprise/check-a-tunnel#print-the-ca-fingerprint), and compare it with **Certificates** on the tunnel’s page. If your own CA was never added, ask an Owner to [add the CA to the tunnel](https://platform.claude.com/docs/en/agents-and-tools/mcp-tunnels/claude-enterprise/manage-your-certificates#add-a-ca-to-the-tunnel). If the CA was revoked or has expired, [replace the tunnel’s CA](https://platform.claude.com/docs/en/agents-and-tools/mcp-tunnels/claude-enterprise/replace-the-ca). |
| The route name has an underscore | Rename the route with hyphens, because a wildcard certificate doesn’t cover an underscore. The connector URL changes with the name, so [apply the change](https://platform.claude.com/docs/en/agents-and-tools/mcp-tunnels/claude-enterprise/apply-a-change#apply-a-change), and then [add the connector](https://platform.claude.com/docs/en/agents-and-tools/mcp-tunnels/claude-enterprise/add-a-server#add-the-connector) with the new URL. |
| The server certificate expired | Follow [The server certificate expired or didn’t renew](https://platform.claude.com/docs/en/agents-and-tools/mcp-tunnels/claude-enterprise/troubleshooting#the-server-certificate-expired). |
| Your own certificate misses a requirement | [Check the server certificate](https://platform.claude.com/docs/en/agents-and-tools/mcp-tunnels/claude-enterprise/manage-your-certificates#check-a-server-certificate), and [renew your server certificate](https://platform.claude.com/docs/en/agents-and-tools/mcp-tunnels/claude-enterprise/manage-your-certificates#renew-your-server-certificate) with one that passes. |
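
Two of these causes, an underscore in the route name and an expired server certificate, are quick to rule out locally. This sketch assumes `openssl` is installed and that you have a PEM copy of the server certificate. Both helpers and the sample route name are hypothetical.

```bash
# check_route_name is a hypothetical helper: it suggests a hyphenated name.
check_route_name() {
  case "$1" in
    *_*) echo "Rename $1 to $(printf '%s' "$1" | tr '_' '-')" ;;
    *) echo "$1 has no underscore" ;;
  esac
}

# check_cert_expiry is a hypothetical helper. Assumes a PEM certificate file.
check_cert_expiry() {
  # Print the expiry date, and stop if the file can't be read.
  openssl x509 -in "$1" -noout -enddate || return 2

  # -checkend 0 succeeds only if the certificate hasn't expired yet.
  if openssl x509 -in "$1" -noout -checkend 0 >/dev/null; then
    echo "not expired"
  else
    echo "expired"
  fi
}

check_route_name docs_mcp  # prints "Rename docs_mcp to docs-mcp"
```

Run `check_cert_expiry server.pem` with the path to your own copy of the certificate. These checks don’t cover the CA or the other certificate requirements.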

## Debugging tips

If a fix doesn’t work, send your Anthropic account team the tunnel ID and domain, the time of the failure, the [`doctor` output](https://platform.claude.com/docs/en/agents-and-tools/mcp-tunnels/claude-enterprise/troubleshooting#the-tunnel-client-never-connects), and the log lines. Logs can hold sensitive data, so review the log lines before you send them.
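
A simple filter can mask common secret formats before you read through the lines. This is a minimal sketch, and the patterns are assumptions about what a log might hold. The helper `redact_log` is hypothetical, and the sample line isn’t real proxy output.

```bash
# redact_log is a hypothetical helper that reads log lines on standard input.
# The patterns are assumptions: bearer tokens and key=value secrets.
redact_log() {
  sed -E \
    -e 's#([Bb]earer )[A-Za-z0-9._~+/=-]+#\1[REDACTED]#g' \
    -e 's#((token|secret|password)=)[^&[:space:]"]+#\1[REDACTED]#g'
}

# Made-up sample line, not real proxy output.
echo '/cb?access_token=abc123&state=1 Authorization: Bearer eyJ.x.y' | redact_log
# prints "/cb?access_token=[REDACTED]&state=1 Authorization: Bearer [REDACTED]"
```

The filter misses any secret in another format, such as a JSON field, so it doesn’t replace your own review.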

## More on MCP tunnels

<CardGroup cols={2}>
  <Card title="How MCP tunnels work" icon="link" href="https://platform.claude.com/docs/en/agents-and-tools/mcp-tunnels/claude-enterprise/overview">
    Get access and follow a request’s path.
  </Card>

  <Card title="Set up with Helm" icon="rocket" href="https://platform.claude.com/docs/en/agents-and-tools/mcp-tunnels/claude-enterprise/setup">
    Deploy on Kubernetes and test a tool call.
  </Card>

  <Card title="Set up with Docker Compose" icon="rocket" href="https://platform.claude.com/docs/en/agents-and-tools/mcp-tunnels/claude-enterprise/setup-docker-compose">
    Deploy on a Linux host and test a tool call.
  </Card>

  <Card title="Migration" icon="code" href="https://platform.claude.com/docs/en/agents-and-tools/mcp-tunnels/claude-enterprise/migration">
    Upgrade a release or leave research preview.
  </Card>
</CardGroup>

## Reference

<CardGroup cols={2}>
  <Card title="Configuration" icon="settings" href="https://platform.claude.com/docs/en/agents-and-tools/mcp-tunnels/claude-enterprise/configuration">
    Proxy settings and chart values.
  </Card>

  <Card title="Network requirements" icon="link" href="https://platform.claude.com/docs/en/agents-and-tools/mcp-tunnels/claude-enterprise/network-requirements">
    Hostnames, ports, and forward proxy settings.
  </Card>

  <Card title="Limits and credentials" icon="list" href="https://platform.claude.com/docs/en/agents-and-tools/mcp-tunnels/claude-enterprise/limits">
    Credential lifetimes and maximums.
  </Card>

  <Card title="Security model" icon="shield" href="https://platform.claude.com/docs/en/agents-and-tools/mcp-tunnels/claude-enterprise/security">
    What a tunnel protects and what remains.
  </Card>

  <Card title="Setup repairs" icon="tool" href="https://platform.claude.com/docs/en/agents-and-tools/mcp-tunnels/claude-enterprise/repairs">
    Run setup again or revoke an unused CA.
  </Card>

  <Card title="Releases" icon="list" href="https://platform.claude.com/docs/en/agents-and-tools/mcp-tunnels/claude-enterprise/releases">
    Versions and digests.
  </Card>

  <Card title="Wrong domain or ID" icon="tool" href="https://platform.claude.com/docs/en/agents-and-tools/mcp-tunnels/claude-enterprise/correct-a-domain-or-id">
    Correct the value that setup stored.
  </Card>

  <Card title="Certificate requirements" icon="lock" href="https://platform.claude.com/docs/en/agents-and-tools/mcp-tunnels/claude-enterprise/certificate-requirements">
    Rules for your CA and server certificate.
  </Card>
</CardGroup>
