---
title: MCP tunnel certificate requirements in Claude Enterprise
url: https://platform.claude.com/docs/en/agents-and-tools/mcp-tunnels/claude-enterprise/certificate-requirements
description: The requirements that your own CA and server certificate must meet.
---

These requirements apply to [your own certificates](https://platform.claude.com/docs/en/agents-and-tools/mcp-tunnels/claude-enterprise/certificates). A successful upload doesn’t prove that your certificate authority (CA) meets every requirement, so also [check any server certificate](https://platform.claude.com/docs/en/agents-and-tools/mcp-tunnels/claude-enterprise/manage-your-certificates#check-a-server-certificate) that you issue from it.

## CA certificate requirements

Rows that name a [certificate option](https://platform.claude.com/docs/en/agents-and-tools/mcp-tunnels/claude-enterprise/certificates#choose-who-creates-the-certificates) apply only to that option. All other rows apply to every CA you provide. For a new CA, use ECDSA P-384.

| Item | Requirement |
| ----- | ----- |
| File | One PEM-encoded certificate of at most 8 kB |
| Type | A private, self-signed root |
| Use | Dedicated to the tunnel |
| Validity | Within its validity period |
| Validity, **Your own CA** | More than 90 days remain (see [Replace your own CA](https://platform.claude.com/docs/en/agents-and-tools/mcp-tunnels/claude-enterprise/replace-the-ca#replace-your-own-ca)) |
| Signature | SHA-256 or stronger |
| Key, **Your own CA** | ECDSA only (no passphrase) |
| Key, **Your own server certificate** | RSA (2,048 bits or larger) or ECDSA |
| ECDSA curve | Named curve P-256, P-384, or P-521 |
| `BasicConstraints` | `CA:TRUE`, marked critical |
| `KeyUsage` | Includes `keyCertSign` |
| `SubjectKeyIdentifier` | Present |
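
The following minimal sketch shows one way to create a CA that matches the rows above. It assumes the third-party Python `cryptography` package. The function name, common name, five-year lifetime, PKCS#8 key format, and the `cRLSign` bit are illustrative choices, not tunnel requirements.

```python
import datetime

from cryptography import x509
from cryptography.hazmat.primitives import hashes, serialization
from cryptography.hazmat.primitives.asymmetric import ec
from cryptography.x509.oid import NameOID


# Hypothetical helper; the name, common name, and lifetime are assumptions.
def create_tunnel_ca(common_name="Example MCP Tunnel CA", days=1825):
    """Return (certificate PEM, private key PEM) for a self-signed root."""
    key = ec.generate_private_key(ec.SECP384R1())  # ECDSA on named curve P-384
    name = x509.Name([x509.NameAttribute(NameOID.COMMON_NAME, common_name)])
    now = datetime.datetime.now(datetime.timezone.utc)
    key_usage = x509.KeyUsage(
        digital_signature=False,
        content_commitment=False,
        key_encipherment=False,
        data_encipherment=False,
        key_agreement=False,
        key_cert_sign=True,  # required: keyCertSign
        crl_sign=True,  # assumption: optional, common for a CA
        encipher_only=False,
        decipher_only=False,
    )
    cert = (
        x509.CertificateBuilder()
        .subject_name(name)
        .issuer_name(name)  # the issuer equals the subject for a self-signed root
        .public_key(key.public_key())
        .serial_number(x509.random_serial_number())
        # Backdate slightly to tolerate clock skew (assumption).
        .not_valid_before(now - datetime.timedelta(minutes=5))
        .not_valid_after(now + datetime.timedelta(days=days))
        .add_extension(x509.BasicConstraints(ca=True, path_length=None), critical=True)
        .add_extension(key_usage, critical=True)
        .add_extension(
            x509.SubjectKeyIdentifier.from_public_key(key.public_key()),
            critical=False,
        )
        .sign(key, hashes.SHA384())  # stronger than the SHA-256 minimum
    )
    cert_pem = cert.public_bytes(serialization.Encoding.PEM)
    key_pem = key.private_bytes(
        serialization.Encoding.PEM,
        serialization.PrivateFormat.PKCS8,  # assumption: key container format
        serialization.NoEncryption(),  # no passphrase
    )
    return cert_pem, key_pem


ca_cert_pem, ca_key_pem = create_tunnel_ca()
print(f"CA certificate size: {len(ca_cert_pem)} bytes")
```

The private key has no passphrase, so restrict access to wherever you store it.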

Two kinds of CA don’t meet the type requirement:

* **Intermediate CA:** It uploads without an error, but every request fails if the tunnel has no other CA.
* **Publicly trusted root:** Anthropic rejects it.

## Server certificate requirements

These requirements apply only when you issue the server certificate yourself.

| Item | Requirement |
| ----- | ----- |
| Files | `tls.crt` and `tls.key`, both PEM-encoded |
| Issuer | Signed directly by a CA that is active on the tunnel (added and not revoked or expired) |
| Validity | Within its validity period |
| Signature | SHA-256 or stronger |
| Key | RSA (2,048 bits or larger) or ECDSA on the named curve P-256, P-384, or P-521 |
| Key passphrase | None |
| `AuthorityKeyIdentifier` | Present and matches the CA’s `SubjectKeyIdentifier` |
| Subject Alternative Name | Either a DNS name for each [route’s hostname](https://platform.claude.com/docs/en/agents-and-tools/mcp-tunnels/claude-enterprise/overview#how-it-works) or the wildcard `*.<your-tunnel-domain>`, which covers all routes |
| `ExtendedKeyUsage` | Includes `serverAuth`, if the extension is present |
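
As a minimal sketch, assuming the Python `cryptography` package, the following code issues a server certificate that matches the rows above and tests whether its names cover a route. The function names, the domain `tunnel.example.com`, the common names, the lifetimes, and the PKCS#8 key format are assumptions. The throwaway CA stands in for a CA that is active on your tunnel.

```python
import datetime

from cryptography import x509
from cryptography.hazmat.primitives import hashes, serialization
from cryptography.hazmat.primitives.asymmetric import ec
from cryptography.x509.oid import ExtendedKeyUsageOID, NameOID


def _name(common_name):
    return x509.Name([x509.NameAttribute(NameOID.COMMON_NAME, common_name)])


# Hypothetical helper; the 90-day lifetime and common name are assumptions.
def issue_server_cert(ca_cert, ca_key, dns_names, days=90):
    """Return (tls.crt contents, tls.key contents) as PEM bytes."""
    key = ec.generate_private_key(ec.SECP256R1())  # ECDSA on named curve P-256
    now = datetime.datetime.now(datetime.timezone.utc)
    ca_ski = ca_cert.extensions.get_extension_for_class(x509.SubjectKeyIdentifier).value
    cert = (
        x509.CertificateBuilder()
        .subject_name(_name("MCP tunnel server"))
        .issuer_name(ca_cert.subject)
        .public_key(key.public_key())
        .serial_number(x509.random_serial_number())
        .not_valid_before(now - datetime.timedelta(minutes=5))
        .not_valid_after(now + datetime.timedelta(days=days))
        # Copy the CA's SubjectKeyIdentifier so the two values match.
        .add_extension(
            x509.AuthorityKeyIdentifier.from_issuer_subject_key_identifier(ca_ski),
            critical=False,
        )
        .add_extension(
            x509.SubjectAlternativeName([x509.DNSName(n) for n in dns_names]),
            critical=False,
        )
        .add_extension(
            x509.ExtendedKeyUsage([ExtendedKeyUsageOID.SERVER_AUTH]), critical=False
        )
        .sign(ca_key, hashes.SHA256())  # signed directly by the CA key
    )
    key_pem = key.private_bytes(
        serialization.Encoding.PEM,
        serialization.PrivateFormat.PKCS8,  # assumption: key container format
        serialization.NoEncryption(),  # no passphrase
    )
    return cert.public_bytes(serialization.Encoding.PEM), key_pem


# Hypothetical helper: exact match, or a wildcard for the leftmost label only.
def covers_route(cert, hostname):
    san = cert.extensions.get_extension_for_class(x509.SubjectAlternativeName).value
    names = {n.lower() for n in san.get_values_for_type(x509.DNSName)}
    host = hostname.lower()
    return host in names or "*." + host.partition(".")[2] in names


# Throwaway CA for the demonstration only; load your real CA instead.
ca_key = ec.generate_private_key(ec.SECP384R1())
start = datetime.datetime.now(datetime.timezone.utc) - datetime.timedelta(minutes=5)
ca_cert = (
    x509.CertificateBuilder()
    .subject_name(_name("Demo CA"))
    .issuer_name(_name("Demo CA"))
    .public_key(ca_key.public_key())
    .serial_number(x509.random_serial_number())
    .not_valid_before(start)
    .not_valid_after(start + datetime.timedelta(days=365))
    .add_extension(x509.BasicConstraints(ca=True, path_length=None), critical=True)
    .add_extension(
        x509.SubjectKeyIdentifier.from_public_key(ca_key.public_key()), critical=False
    )
    .sign(ca_key, hashes.SHA384())
)

# Hypothetical tunnel domain.
tls_crt, tls_key = issue_server_cert(ca_cert, ca_key, ["*.tunnel.example.com"])
server = x509.load_pem_x509_certificate(tls_crt)
print(covers_route(server, "docs.tunnel.example.com"))  # True
print(covers_route(server, "docs.other.example.com"))  # False
```

Save the two returned values as `tls.crt` and `tls.key`. To avoid the wildcard, pass one DNS name for each route’s hostname instead.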

## More on MCP tunnels

<CardGroup cols={2}>
  <Card title="How MCP tunnels work" icon="link" href="https://platform.claude.com/docs/en/agents-and-tools/mcp-tunnels/claude-enterprise/overview">
    Get access and follow a request’s path.
  </Card>

  <Card title="Set up with Helm" icon="rocket" href="https://platform.claude.com/docs/en/agents-and-tools/mcp-tunnels/claude-enterprise/setup">
    Deploy on Kubernetes and test a tool call.
  </Card>

  <Card title="Set up with Docker Compose" icon="rocket" href="https://platform.claude.com/docs/en/agents-and-tools/mcp-tunnels/claude-enterprise/setup-docker-compose">
    Deploy on a Linux host and test a tool call.
  </Card>

  <Card title="Expiry and renewal" icon="clock" href="https://platform.claude.com/docs/en/agents-and-tools/mcp-tunnels/claude-enterprise/maintain">
    Track when tokens and certificates expire.
  </Card>

  <Card title="Migration" icon="code" href="https://platform.claude.com/docs/en/agents-and-tools/mcp-tunnels/claude-enterprise/migration">
    Upgrade a release or leave research preview.
  </Card>

  <Card title="Troubleshooting" icon="tool" href="https://platform.claude.com/docs/en/agents-and-tools/mcp-tunnels/claude-enterprise/troubleshooting">
    Match a symptom or an error to its fix.
  </Card>
</CardGroup>

## More reference

<CardGroup cols={2}>
  <Card title="Configuration" icon="settings" href="https://platform.claude.com/docs/en/agents-and-tools/mcp-tunnels/claude-enterprise/configuration">
    Proxy settings and chart values.
  </Card>

  <Card title="Network requirements" icon="link" href="https://platform.claude.com/docs/en/agents-and-tools/mcp-tunnels/claude-enterprise/network-requirements">
    Hostnames, ports, and forward proxy settings.
  </Card>

  <Card title="Limits and credentials" icon="list" href="https://platform.claude.com/docs/en/agents-and-tools/mcp-tunnels/claude-enterprise/limits">
    Credential lifetimes and maximums.
  </Card>

  <Card title="Security model" icon="shield" href="https://platform.claude.com/docs/en/agents-and-tools/mcp-tunnels/claude-enterprise/security">
    What a tunnel protects and what remains.
  </Card>

  <Card title="Setup repairs" icon="tool" href="https://platform.claude.com/docs/en/agents-and-tools/mcp-tunnels/claude-enterprise/repairs">
    Run setup again or revoke an unused CA.
  </Card>

  <Card title="Releases" icon="list" href="https://platform.claude.com/docs/en/agents-and-tools/mcp-tunnels/claude-enterprise/releases">
    Versions and digests.
  </Card>
</CardGroup>