---
title: MCP tunnel limits and credentials in Claude Enterprise
url: https://platform.claude.com/docs/en/agents-and-tools/mcp-tunnels/claude-enterprise/limits
description: The credentials that a tunnel uses, the tunnel maximums, and the limits that MCP servers must stay within.
---

## Tunnel credentials

An Owner (a member with the Owner or Primary Owner role) creates connect tokens and setup tokens in claude.ai and selects their lifetimes. Each token works for only one tunnel. This table assumes that the setup component of the [tunnel stack](https://platform.claude.com/docs/en/agents-and-tools/mcp-tunnels/claude-enterprise/overview#how-it-works) creates the certificates:

| Credential | What it does | Lifetime | Upkeep |
| ----- | ----- | ----- | ----- |
| Connect token | Lets a tunnel client connect to the tunnel and receive its requests | 90, 180, or 365 days | An Owner creates a new one, and you [replace the connect token](https://platform.claude.com/docs/en/agents-and-tools/mcp-tunnels/claude-enterprise/replace-a-connect-token). |
| Server certificate | Identifies your proxy to Anthropic | 90 days | **Helm:** The chart schedules renewal. **Docker Compose:** You [schedule renewal](https://platform.claude.com/docs/en/agents-and-tools/mcp-tunnels/claude-enterprise/setup-docker-compose#schedule-certificate-renewal). |
| Certificate authority (CA) | Signs the server certificate | 5 years | You [replace the CA](https://platform.claude.com/docs/en/agents-and-tools/mcp-tunnels/claude-enterprise/replace-the-ca), with a new setup token from an Owner. |
| Setup token | Lets the setup component add, view, and revoke the tunnel’s CAs | 1 or 7 days | An Owner revokes it after setup. A running install doesn’t need it. |

Requests fail when the connect token, the server certificate, or the CA expires. With [your own certificates](https://platform.claude.com/docs/en/agents-and-tools/mcp-tunnels/claude-enterprise/certificates), you need no setup token, and the upkeep differs. [Track expiry dates](https://platform.claude.com/docs/en/agents-and-tools/mcp-tunnels/claude-enterprise/maintain#track-expiry-dates) covers each case.
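
Because any one of these three credentials can stop requests, it helps to check all of them together. The following is a minimal sketch, assuming that you record each expiry date yourself. The `Credential` type, the `due_for_renewal` function, the 30-day warning window, and the dates are hypothetical and aren’t part of the tunnel stack.

```python
from dataclasses import dataclass
from datetime import date, timedelta


@dataclass(frozen=True)
class Credential:
    """Hypothetical record of one credential that requests depend on."""

    name: str
    expires_on: date


def due_for_renewal(
    credentials: list[Credential], today: date, warn_days: int = 30
) -> list[Credential]:
    """Return credentials that expire within warn_days, soonest first.

    Credentials that have already expired are included. The 30-day default
    is an assumption; choose a window that fits your renewal process.
    """
    cutoff = today + timedelta(days=warn_days)
    due = [c for c in credentials if c.expires_on <= cutoff]
    return sorted(due, key=lambda c: c.expires_on)


# Hypothetical install date, with lifetimes taken from the table.
installed = date(2026, 1, 1)
credentials = [
    Credential("Connect token", installed + timedelta(days=180)),
    Credential("Server certificate", installed + timedelta(days=90)),
    Credential("CA", installed.replace(year=installed.year + 5)),
]

for credential in due_for_renewal(credentials, today=date(2026, 3, 15)):
    print(f"{credential.name} expires on {credential.expires_on}")
# Server certificate expires on 2026-04-01
```

The setup token is left out because a running install doesn’t need it.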

### Tunnel certificate API

The setup component adds its CA through Anthropic’s tunnel certificate API, which is in beta. If your code calls the API with a setup token, send the required `anthropic-beta: mcp-tunnels-2026-06-22` header.
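
The following minimal sketch shows where the beta header goes on a request. The request also sends the `Authorization: Bearer` and `anthropic-version` headers, which the Tunnels API requires on every request. The URL is a placeholder, and the `TUNNEL_SETUP_TOKEN` variable and the `build_request` function are this example's own names, so confirm the endpoint before you send anything.

```python
import os
import urllib.request

# Required beta header value for the tunnel certificate API.
TUNNEL_BETA = "mcp-tunnels-2026-06-22"


def build_request(url: str, setup_token: str) -> urllib.request.Request:
    """Hypothetical helper: build, but don't send, a GET request."""
    return urllib.request.Request(
        url,
        headers={
            "anthropic-beta": TUNNEL_BETA,
            "anthropic-version": "2026-10-21",
            "Authorization": f"Bearer {setup_token}",
        },
        method="GET",
    )


# Placeholder URL and hypothetical environment variable name.
request = build_request(
    "https://example.invalid/replace-with-the-real-endpoint",
    os.environ.get("TUNNEL_SETUP_TOKEN", "placeholder-token"),
)
```

Reading the token from the environment keeps it out of source control.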

## Tunnel maximums

| Limit | Value | What counts | At the limit |
| ----- | ----- | ----- | ----- |
| Tunnels in an organization | 10 | Tunnels that aren’t archived, including each [research preview tunnel in claude.ai](https://platform.claude.com/docs/en/agents-and-tools/mcp-tunnels/claude-enterprise/migration#upgrading-from-research-preview) | claude.ai shows [Limit of 10 tunnels reached](https://platform.claude.com/docs/en/agents-and-tools/mcp-tunnels/claude-enterprise/troubleshooting#limit-of-10-tunnels-reached). |
| Routes on a tunnel | 100 | Every route, including any for an OAuth authorization server | Above 100, the stack’s tunnel client can’t connect, and none of its routes work. |
| Tunnel clients on a tunnel | 4 at a time (run 3 at most) | Each pod or host that runs the tunnel stack | Above 4, a tunnel client might connect at first but be refused when it reconnects later. |
| CAs on a tunnel | 2 | CA certificates that aren’t revoked, including expired ones | claude.ai shows [Limit of 2 certificates reached](https://platform.claude.com/docs/en/agents-and-tools/mcp-tunnels/claude-enterprise/troubleshooting#limit-of-2-certificates-reached), or [setup fails at the limit](https://platform.claude.com/docs/en/agents-and-tools/mcp-tunnels/claude-enterprise/troubleshooting#setup-fails-with-a-maximum-of-2-certificates). |

Run at most three tunnel clients across all clusters and hosts. A change can add one more client, and starting from three keeps the tunnel within the limit of four.
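
You can check a planned deployment against the per-tunnel maximums before you roll it out. This is a minimal sketch, assuming that you supply the counts yourself. The `TunnelPlan` type, its fields, the `find_problems` function, and the cluster and host names are hypothetical; the limits come from the table.

```python
from dataclasses import dataclass

MAX_ROUTES = 100
MAX_PLANNED_CLIENTS = 3  # One below the limit of 4, so a change can add one.
MAX_CAS = 2


@dataclass(frozen=True)
class TunnelPlan:
    """Hypothetical summary of what one tunnel will run."""

    mcp_routes: int
    oauth_routes: int
    clients_by_location: dict[str, int]
    unrevoked_cas: int  # Include expired CAs that aren't revoked.


def find_problems(plan: TunnelPlan) -> list[str]:
    """Return one message for each maximum that the plan exceeds."""
    problems = []
    # Routes for an OAuth authorization server count toward the same limit.
    routes = plan.mcp_routes + plan.oauth_routes
    if routes > MAX_ROUTES:
        problems.append(f"{routes} routes (maximum {MAX_ROUTES})")
    # Clients count across every cluster and host, not per location.
    clients = sum(plan.clients_by_location.values())
    if clients > MAX_PLANNED_CLIENTS:
        problems.append(f"{clients} clients (run {MAX_PLANNED_CLIENTS} at most)")
    if plan.unrevoked_cas > MAX_CAS:
        problems.append(f"{plan.unrevoked_cas} CAs (maximum {MAX_CAS})")
    return problems


# Hypothetical plan that exceeds two of the three maximums.
plan = TunnelPlan(
    mcp_routes=98,
    oauth_routes=3,
    clients_by_location={"cluster-a": 2, "host-b": 2},
    unrevoked_cas=2,
)
print(find_problems(plan))
# ['101 routes (maximum 100)', '4 clients (run 3 at most)']
```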

A tunnel can have at most 20 connect tokens and 20 setup tokens. A token counts toward its maximum until it’s revoked, even after it expires.
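
The counting rule can be sketched as follows, assuming that you keep your own list of a tunnel’s tokens. The `Token` type, both functions, and the sample data are hypothetical.

```python
from dataclasses import dataclass
from datetime import date

MAX_TOKENS_PER_KIND = 20  # Applies separately to connect and setup tokens.


@dataclass(frozen=True)
class Token:
    """Hypothetical record of one token on a tunnel."""

    kind: str  # "connect" or "setup"
    expires_on: date
    revoked: bool = False


def slots_left(tokens: list[Token], kind: str) -> int:
    """Return the remaining slots. Only revocation frees a slot, not expiry."""
    counted = sum(1 for t in tokens if t.kind == kind and not t.revoked)
    return MAX_TOKENS_PER_KIND - counted


def expired_but_counted(tokens: list[Token], today: date) -> list[Token]:
    """Return expired tokens that still hold a slot."""
    return [t for t in tokens if not t.revoked and t.expires_on < today]


# Hypothetical tokens: one revoked, one expired, one active.
tokens = [
    Token("connect", date(2026, 3, 1), revoked=True),
    Token("connect", date(2026, 5, 1)),
    Token("connect", date(2026, 12, 1)),
]
print(slots_left(tokens, "connect"))  # 18
print(len(expired_but_counted(tokens, today=date(2026, 6, 1))))  # 1
```

The expired token no longer works, but it uses a slot until it’s revoked.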

## Limits for MCP servers

| Limit | Details |
| ----- | ----- |
| IP version | The proxy connects to MCP servers over IPv4 only. |
| Allowed address ranges | The proxy connects only to addresses in an allowed range and logs `IP validation failed` for any other. By default, it allows only the [RFC 1918 private ranges](https://platform.claude.com/docs/en/agents-and-tools/mcp-tunnels/claude-enterprise/configuration#proxy-settings), and you can [allow another address range](https://platform.claude.com/docs/en/agents-and-tools/mcp-tunnels/claude-enterprise/configuration#allowed-ips). |
| Call length | A tool call can run for up to 240 seconds under the [size and timeout limits for connectors](https://claude.com/docs/connectors/building/index#design-within-the-size-and-timeout-limits). |
| Interrupted calls | Any call in progress can fail when the tunnel client’s connections close, which happens routinely at any time of day. The member or Claude has to send a failed call again. A longer call is more likely to be interrupted, so make long-running tools safe to call more than once. |
| OAuth sign-in | Each member signs in to the MCP server, because auto-connect with [Enterprise Managed Auth](https://claude.com/docs/connectors/building/enterprise-managed-auth) doesn’t work through a tunnel. |
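
The IP version and address range limits can be checked before you add a route. This minimal sketch approximates the two rules from the table and isn’t the proxy’s own validation code. The `is_allowed` function and the sample addresses are hypothetical, and the sketch assumes that you pass the full list of ranges that your proxy allows.

```python
import ipaddress
from collections.abc import Iterable

# The RFC 1918 private ranges, which the proxy allows by default.
RFC_1918 = ("10.0.0.0/8", "172.16.0.0/12", "192.168.0.0/16")


def is_allowed(address: str, allowed_ranges: Iterable[str] = RFC_1918) -> bool:
    """Hypothetical check: is this an IPv4 address in an allowed range?"""
    ip = ipaddress.ip_address(address)
    if ip.version != 4:
        return False  # The proxy connects over IPv4 only.
    return any(ip in ipaddress.ip_network(cidr) for cidr in allowed_ranges)


# Hypothetical MCP server addresses.
print(is_allowed("10.1.2.3"))  # True
print(is_allowed("fd00::1"))  # False
print(is_allowed("100.64.0.5"))  # False
print(is_allowed("100.64.0.5", (*RFC_1918, "100.64.0.0/10")))  # True
```

The sketch lists the ranges explicitly instead of using `is_private` from Python’s `ipaddress` module, because `is_private` also accepts addresses outside RFC 1918, such as `127.0.0.1`.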

## More on MCP tunnels

<CardGroup cols={2}>
  <Card title="How MCP tunnels work" icon="link" href="https://platform.claude.com/docs/en/agents-and-tools/mcp-tunnels/claude-enterprise/overview">
    Get access and follow a request’s path.
  </Card>

  <Card title="Set up with Helm" icon="rocket" href="https://platform.claude.com/docs/en/agents-and-tools/mcp-tunnels/claude-enterprise/setup">
    Deploy on Kubernetes and test a tool call.
  </Card>

  <Card title="Set up with Docker Compose" icon="rocket" href="https://platform.claude.com/docs/en/agents-and-tools/mcp-tunnels/claude-enterprise/setup-docker-compose">
    Deploy on a Linux host and test a tool call.
  </Card>

  <Card title="Expiry and renewal" icon="clock" href="https://platform.claude.com/docs/en/agents-and-tools/mcp-tunnels/claude-enterprise/maintain">
    Track when tokens and certificates expire.
  </Card>

  <Card title="Migration" icon="code" href="https://platform.claude.com/docs/en/agents-and-tools/mcp-tunnels/claude-enterprise/migration">
    Upgrade a release or leave research preview.
  </Card>

  <Card title="Troubleshooting" icon="tool" href="https://platform.claude.com/docs/en/agents-and-tools/mcp-tunnels/claude-enterprise/troubleshooting">
    Match a symptom or an error to its fix.
  </Card>
</CardGroup>

## More reference

<CardGroup cols={2}>
  <Card title="Configuration" icon="settings" href="https://platform.claude.com/docs/en/agents-and-tools/mcp-tunnels/claude-enterprise/configuration">
    Proxy settings and chart values.
  </Card>

  <Card title="Network requirements" icon="link" href="https://platform.claude.com/docs/en/agents-and-tools/mcp-tunnels/claude-enterprise/network-requirements">
    Hostnames, ports, and forward proxy settings.
  </Card>

  <Card title="Security model" icon="shield" href="https://platform.claude.com/docs/en/agents-and-tools/mcp-tunnels/claude-enterprise/security">
    What a tunnel protects and what remains.
  </Card>

  <Card title="Setup repairs" icon="tool" href="https://platform.claude.com/docs/en/agents-and-tools/mcp-tunnels/claude-enterprise/repairs">
    Run setup again or revoke an unused CA.
  </Card>

  <Card title="Releases" icon="list" href="https://platform.claude.com/docs/en/agents-and-tools/mcp-tunnels/claude-enterprise/releases">
    Versions and digests.
  </Card>

  <Card title="Wrong domain or ID" icon="tool" href="https://platform.claude.com/docs/en/agents-and-tools/mcp-tunnels/claude-enterprise/correct-a-domain-or-id">
    Correct the value that setup stored.
  </Card>
</CardGroup>