---
title: MCP tunnel network requirements in Claude Enterprise
url: https://platform.claude.com/docs/en/agents-and-tools/mcp-tunnels/claude-enterprise/network-requirements
description: The outbound connections, IP allowlist behavior, and forward proxy settings that the tunnel stack needs.
---

## Outbound connections

The [tunnel stack](https://platform.claude.com/docs/en/agents-and-tools/mcp-tunnels/claude-enterprise/overview#how-it-works) needs DNS resolution and the outbound connections in the following table. It needs no inbound firewall rules.

| Component | Destination | Port and protocol | Used during |
| ----- | ----- | ----- | ----- |
| `tunnel-client`, the tunnel client | `elm.relay.anthropic.com` and `maple.relay.anthropic.com` | 443 TCP | Runtime (long-lived connections) |
| `setup`, the setup component | `api.anthropic.com` | 443 TCP | Each run with a [setup token](https://platform.claude.com/docs/en/agents-and-tools/mcp-tunnels/claude-enterprise/limits#tunnel-credentials), including a later CA replacement |
| `mcp-proxy`, the stack’s proxy | Your MCP servers | As configured in your routes | Runtime |
| Helm, cluster nodes, and Docker | `us-docker.pkg.dev` or your own registry mirror | 443 TCP | Install and upgrade |
| cosign | `us-docker.pkg.dev` and `tuf-repo-cdn.sigstore.dev` | 443 TCP | Verification before an install or upgrade |
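
You can test these destinations from a host or pod before you install. The following script is a minimal sketch, assuming the machine connects directly rather than through a forward proxy. The hostnames and port come from the table. The `probe` function, the `images` label, and the 5-second timeout are illustrative assumptions.

```python
import socket
import sys

# 443 TCP destinations from the table. MCP servers are left out because
# their ports depend on your routes.
DESTINATIONS = {
    "tunnel-client": ["elm.relay.anthropic.com", "maple.relay.anthropic.com"],
    "setup": ["api.anthropic.com"],
    # "images" is a hypothetical label. Use your registry mirror if you have one.
    "images": ["us-docker.pkg.dev"],
    "cosign": ["us-docker.pkg.dev", "tuf-repo-cdn.sigstore.dev"],
}


def probe(host: str, port: int = 443, timeout: float = 5.0) -> str:
    """Hypothetical helper: resolve the host and open one TCP connection."""
    try:
        with socket.create_connection((host, port), timeout=timeout):
            return "open"
    except socket.gaierror:
        # The name did not resolve, so look at DNS before the firewall.
        return "dns-failed"
    except OSError:
        # Refused, timed out, or no route.
        return "unreachable"


if __name__ == "__main__":
    # Pass component names as arguments, for example: tunnel-client setup
    for component in sys.argv[1:]:
        for destination in DESTINATIONS[component]:
            print(component, destination, probe(destination))
```

An `open` result shows only that the TCP handshake succeeded. It does not test TLS, tokens, or long-lived connections.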

The rules you need depend on how your network filters outbound traffic:

* **By hostname:** Allow the hostnames that your deployment uses. Anthropic gives notice before it adds a hostname.
* **By wildcard:** You can allow `*.relay.anthropic.com` in place of the two tunnel client hostnames, so that an added hostname needs no firewall change.
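* **By IP address:** For the connections to Anthropic, allow outbound TCP 443 to the ranges that the [IP addresses](https://platform.claude.com/docs/en/api/ip-addresses) page lists as inbound. Those ranges are inbound from Anthropic’s side, so they are the destinations of your outbound connections.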
* **Through a forward proxy:** [Set up a forward proxy for the tunnel](https://platform.claude.com/docs/en/agents-and-tools/mcp-tunnels/claude-enterprise/forward-proxy). Only the stack’s connections to Anthropic use it.
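
The difference between hostname rules and a wildcard rule can be sketched as follows. The sketch assumes that a leading `*.` matches any subdomain, but firewalls differ, so check how yours treats wildcards. The `allows` and `uncovered` helpers and the hostname `new.relay.anthropic.com` are hypothetical.

```python
def allows(rule: str, host: str) -> bool:
    """Hypothetical helper: return True if one rule covers the host."""
    rule, host = rule.lower(), host.lower().rstrip(".")
    if rule.startswith("*."):
        # Assumption: "*.example.com" covers subdomains but not "example.com".
        return host.endswith(rule[1:])
    return host == rule


def uncovered(rules: list[str], hosts: list[str]) -> list[str]:
    """Hypothetical helper: list the hosts that no rule covers."""
    return [host for host in hosts if not any(allows(r, host) for r in rules)]


by_hostname = [
    "elm.relay.anthropic.com",
    "maple.relay.anthropic.com",
    "api.anthropic.com",
]
by_wildcard = ["*.relay.anthropic.com", "api.anthropic.com"]

# Hypothetical hostname that stands in for one added later.
needed = by_hostname + ["new.relay.anthropic.com"]

print(uncovered(by_hostname, needed))  # ['new.relay.anthropic.com']
print(uncovered(by_wildcard, needed))  # []
```

The wildcard does not cover `api.anthropic.com`, so that hostname keeps its own rule in both lists.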

## IP allowlist

If your organization has a [Claude IP allowlist](https://support.claude.com/en/articles/13200993-restrict-access-to-claude-with-ip-allowlisting), it applies to connect tokens and setup tokens. An Owner or Primary Owner adds the egress address of each cluster, host, or forward proxy to the allowlist.

Anthropic checks the egress address when setup runs and each time a tunnel client connects. For a tunnel client that is already connected, an allowlist change takes effect at its next connection, which happens within 24 hours. If an address is missing from the allowlist, [setup fails with 403](https://platform.claude.com/docs/en/agents-and-tools/mcp-tunnels/claude-enterprise/troubleshooting#setup-fails-with-403) or the [tunnel client logs `HTTP 403 Forbidden`](https://platform.claude.com/docs/en/agents-and-tools/mcp-tunnels/claude-enterprise/troubleshooting#the-tunnel-client-logs-http-403-forbidden).
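
Before you edit the allowlist, you can compare a local copy of its entries with your egress addresses. This is a minimal sketch, assuming you can write each entry as a CIDR range. The `missing_egress` helper and the location names are hypothetical, and the addresses come from ranges reserved for documentation.

```python
from ipaddress import ip_address, ip_network


def missing_egress(allowlist: list[str], egress: dict[str, str]) -> dict[str, str]:
    """Hypothetical helper: return the egress addresses no entry covers."""
    networks = [ip_network(entry) for entry in allowlist]
    return {
        name: address
        for name, address in egress.items()
        if not any(ip_address(address) in network for network in networks)
    }


# Assumption: entries are CIDR ranges. These values are placeholders.
allowlist = ["203.0.113.0/28", "198.51.100.7/32"]
egress = {"cluster-a": "203.0.113.5", "forward-proxy": "198.51.100.8"}

print(missing_egress(allowlist, egress))  # {'forward-proxy': '198.51.100.8'}
```

Running this check before you remove an entry is useful because a connected tunnel client might not fail until it reconnects.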

## Forward proxy settings

For any forward proxy, ask your network team to allow the stack’s [connections to Anthropic](https://platform.claude.com/docs/en/agents-and-tools/mcp-tunnels/claude-enterprise/network-requirements#outbound-connections). Also ask them to set no time or size limit on the tunnel client’s connections, because closing a connection ends the calls that it carries.
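
One way to confirm that the forward proxy allows those hostnames is to send it an HTTP `CONNECT` request for each one. This is a minimal sketch, assuming an explicit HTTP proxy that accepts plaintext `CONNECT` requests without authentication. The `connect_status` and `check_proxy` helpers and the 5-second timeout are illustrative assumptions.

```python
import socket
import sys

ANTHROPIC_HOSTS = [
    "elm.relay.anthropic.com",
    "maple.relay.anthropic.com",
    "api.anthropic.com",
]


def connect_status(sock: socket.socket, host: str, port: int = 443) -> int:
    """Hypothetical helper: send CONNECT and return the proxy's status code."""
    target = f"{host}:{port}"
    request = f"CONNECT {target} HTTP/1.1\r\nHost: {target}\r\n\r\n"
    sock.sendall(request.encode("ascii"))
    with sock.makefile("rb") as reader:
        # A status line looks like "HTTP/1.1 200 Connection established".
        fields = reader.readline().split()
    if len(fields) < 2:
        raise ConnectionError("the proxy sent no status line")
    return int(fields[1])


def check_proxy(proxy_host: str, proxy_port: int) -> dict[str, int]:
    """Hypothetical helper: open one proxy connection per hostname."""
    results = {}
    for host in ANTHROPIC_HOSTS:
        # Assumption: the proxy needs no credentials.
        with socket.create_connection((proxy_host, proxy_port), timeout=5.0) as sock:
            results[host] = connect_status(sock, host)
    return results


if __name__ == "__main__" and len(sys.argv) == 3:
    # Arguments: the proxy hostname and the proxy port.
    print(check_proxy(sys.argv[1], int(sys.argv[2])))
```

A 2xx status means the proxy accepted the request, and 407 means it requires credentials. A short check like this does not reveal time or size limits, so confirm those with your network team.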

If the forward proxy intercepts TLS, [choose what the forward proxy inspects](https://platform.claude.com/docs/en/agents-and-tools/mcp-tunnels/claude-enterprise/forward-proxy#choose-what-it-inspects). Then ask for the settings under the heading that matches your choice, and for the following settings, which apply to both choices:

* Pass the `anthropic-beta` header unchanged in the setup component’s requests to `api.anthropic.com`.
* Keep the `Authorization` header out of the forward proxy’s logs.
* If you use [Tenant Restrictions](https://support.claude.com/en/articles/13198485-enforce-network-level-access-control-with-tenant-restrictions), keep `api.anthropic.com` under interception, and include the organization that owns the tunnel in the Tenant Restrictions list.
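
The two header settings apply to different copies of a request: the forwarded request keeps its headers, and only the logged copy drops the credential. The following sketch shows that separation. The `headers_for_log` helper and the header values are hypothetical, and a real proxy product exposes this through its own configuration.

```python
def headers_for_log(headers: list[tuple[str, str]]) -> list[tuple[str, str]]:
    """Hypothetical helper: copy the headers without Authorization."""
    # HTTP header names are case-insensitive, so compare in lowercase.
    return [(name, value) for name, value in headers if name.lower() != "authorization"]


# Placeholder values, not a real token or beta name.
request_headers = [
    ("Host", "api.anthropic.com"),
    ("anthropic-beta", "example-beta"),
    ("Authorization", "Bearer example-token"),
]

forwarded = list(request_headers)  # Sent upstream with every header unchanged.
logged = headers_for_log(request_headers)  # Written to the log.

print([name for name, _ in logged])  # ['Host', 'anthropic-beta']
```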

### If you exempt the tunnel client

Exempt `elm.relay.anthropic.com` and `maple.relay.anthropic.com` from interception. Apply the exemption only to the tunnel stack’s egress addresses, so that inspection and Tenant Restrictions still cover other machines.
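
The exemption depends on both the destination and the source. The following sketch expresses that rule as a decision function. The `should_intercept` helper is hypothetical, and the egress range is a placeholder from a range reserved for documentation.

```python
from ipaddress import ip_address, ip_network

RELAY_HOSTS = {"elm.relay.anthropic.com", "maple.relay.anthropic.com"}
# Assumption: placeholder for the tunnel stack's egress addresses.
STACK_EGRESS = [ip_network("192.0.2.16/30")]


def should_intercept(source_ip: str, host: str) -> bool:
    """Hypothetical helper: skip interception only for stack-to-relay traffic."""
    from_stack = any(ip_address(source_ip) in network for network in STACK_EGRESS)
    return not (from_stack and host.lower() in RELAY_HOSTS)


print(should_intercept("192.0.2.17", "elm.relay.anthropic.com"))  # False
print(should_intercept("192.0.2.99", "elm.relay.anthropic.com"))  # True
print(should_intercept("192.0.2.17", "api.anthropic.com"))  # True
```

In this sketch, `api.anthropic.com` stays under interception even for the tunnel stack, which matches the Tenant Restrictions setting.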

### If you inspect all connections

With this choice, the forward proxy can read both the connect token and the setup token, and it can send its own requests to your MCP servers.

The tunnel client connects over WebSocket to `elm.relay.anthropic.com` and `maple.relay.anthropic.com`, and all calls share the connection. For those hostnames, the forward proxy must do the following:

* Allow the WebSocket upgrade over HTTP/1.1.
* Pass the `Authorization` and `X-Relay-*` headers unchanged.
* Allow binary messages of up to 128 KiB.
* Forward each binary message, ping, and pong with no added delay.
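
The first three requirements can be sketched as an audit that compares a test upgrade request before and after the proxy. This sketch assumes you can capture both header sets and know the proxy’s message size limit in bytes. The `audit` helper, the `X-Relay-Example` header, and all values are hypothetical.

```python
REQUIRED_MESSAGE_BYTES = 128 * 1024  # 128 KiB is 131,072 bytes.


def audit(
    sent: dict[str, str],
    forwarded: dict[str, str],
    http_version: str,
    message_limit: int,
) -> list[str]:
    """Hypothetical helper: list the requirements the proxy does not meet."""
    # Header names are case-insensitive, so normalize them first.
    sent = {name.lower(): value for name, value in sent.items()}
    forwarded = {name.lower(): value for name, value in forwarded.items()}
    problems = []
    if http_version != "HTTP/1.1" or forwarded.get("upgrade", "").lower() != "websocket":
        problems.append("no WebSocket upgrade over HTTP/1.1")
    for name, value in sent.items():
        protected = name == "authorization" or name.startswith("x-relay-")
        if protected and forwarded.get(name) != value:
            problems.append(f"header changed: {name}")
    if message_limit < REQUIRED_MESSAGE_BYTES:
        problems.append("message limit below 128 KiB")
    return problems


# Placeholder values. X-Relay-Example is not a real header name.
sent_headers = {
    "Upgrade": "websocket",
    "Authorization": "Bearer example-token",
    "X-Relay-Example": "1",
}
forwarded_headers = {"Upgrade": "websocket", "Authorization": "Bearer example-token"}

print(audit(sent_headers, forwarded_headers, "HTTP/1.1", 64 * 1024))
# ['header changed: x-relay-example', 'message limit below 128 KiB']
```

The audit does not cover forwarding delay, which you can observe only on a live connection.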

## More on MCP tunnels

<CardGroup cols={2}>
  <Card title="How MCP tunnels work" icon="link" href="https://platform.claude.com/docs/en/agents-and-tools/mcp-tunnels/claude-enterprise/overview">
    Get access and follow a request’s path.
  </Card>

  <Card title="Set up with Helm" icon="rocket" href="https://platform.claude.com/docs/en/agents-and-tools/mcp-tunnels/claude-enterprise/setup">
    Deploy on Kubernetes and test a tool call.
  </Card>

  <Card title="Set up with Docker Compose" icon="rocket" href="https://platform.claude.com/docs/en/agents-and-tools/mcp-tunnels/claude-enterprise/setup-docker-compose">
    Deploy on a Linux host and test a tool call.
  </Card>

  <Card title="Expiry and renewal" icon="clock" href="https://platform.claude.com/docs/en/agents-and-tools/mcp-tunnels/claude-enterprise/maintain">
    Track when tokens and certificates expire.
  </Card>

  <Card title="Migration" icon="code" href="https://platform.claude.com/docs/en/agents-and-tools/mcp-tunnels/claude-enterprise/migration">
    Upgrade a release or leave research preview.
  </Card>

  <Card title="Troubleshooting" icon="tool" href="https://platform.claude.com/docs/en/agents-and-tools/mcp-tunnels/claude-enterprise/troubleshooting">
    Match a symptom or an error to its fix.
  </Card>
</CardGroup>

## More reference

<CardGroup cols={2}>
  <Card title="Configuration" icon="settings" href="https://platform.claude.com/docs/en/agents-and-tools/mcp-tunnels/claude-enterprise/configuration">
    Proxy settings and chart values.
  </Card>

  <Card title="Limits and credentials" icon="list" href="https://platform.claude.com/docs/en/agents-and-tools/mcp-tunnels/claude-enterprise/limits">
    Credential lifetimes and maximums.
  </Card>

  <Card title="Security model" icon="shield" href="https://platform.claude.com/docs/en/agents-and-tools/mcp-tunnels/claude-enterprise/security">
    What a tunnel protects and what remains.
  </Card>

  <Card title="Setup repairs" icon="tool" href="https://platform.claude.com/docs/en/agents-and-tools/mcp-tunnels/claude-enterprise/repairs">
    Run setup again or revoke an unused CA.
  </Card>

  <Card title="Releases" icon="list" href="https://platform.claude.com/docs/en/agents-and-tools/mcp-tunnels/claude-enterprise/releases">
    Versions and digests.
  </Card>

  <Card title="Wrong domain or ID" icon="tool" href="https://platform.claude.com/docs/en/agents-and-tools/mcp-tunnels/claude-enterprise/correct-a-domain-or-id">
    Correct the value that setup stored.
  </Card>
</CardGroup>