---
title: MCP tunnel releases in Claude Enterprise
url: https://platform.claude.com/docs/en/agents-and-tools/mcp-tunnels/claude-enterprise/releases
description: Supported releases, with the version and digest of the Helm chart, the tunnel client image, and the proxy image.
---

Each release of the [tunnel stack](https://platform.claude.com/docs/en/agents-and-tools/mcp-tunnels/claude-enterprise/overview#how-it-works) is listed under its chart version. For an install made with `helm`, run `helm list -n mcp-tunnel` to see that version. On Docker Compose, find your release by matching the image digests in the deployment directory’s `.env` file to the digests on this page.
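
The following minimal sketch pulls out both identifiers. It assumes the `CHART` column of `helm list` reads `tunnel-<version>` with a plain `major.minor.patch` version, and that `.env` holds full `sha256:` digests. The function names `chart_version` and `env_digests` are hypothetical.

```shell
# Hypothetical helper: read `helm list` output on stdin and print the first
# chart version found. Assumes the CHART column reads tunnel-<major.minor.patch>.
chart_version() {
  grep -oE 'tunnel-[0-9]+\.[0-9]+\.[0-9]+' | sed 's/^tunnel-//' | head -n 1
}

# Hypothetical helper: print each distinct sha256 digest in the file named by $1.
# It matches digests by shape, so it needs no variable names from .env.
env_digests() {
  grep -oE 'sha256:[0-9a-f]{64}' "$1" | sort -u
}
```

On Helm, run `helm list -n mcp-tunnel | chart_version`. On Docker Compose, run `env_digests .env` from the deployment directory.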

Before you deploy, [verify the release](https://platform.claude.com/docs/en/agents-and-tools/mcp-tunnels/claude-enterprise/setup#verify-the-release). That step is the same on Helm and Docker Compose. To move an install to a later release, follow [Upgrade to a new release](https://platform.claude.com/docs/en/agents-and-tools/mcp-tunnels/claude-enterprise/migration#upgrade-to-a-new-release).

If you already have a research preview tunnel in claude.ai, first read [Upgrading from research preview](https://platform.claude.com/docs/en/agents-and-tools/mcp-tunnels/claude-enterprise/migration#upgrading-from-research-preview). You can recognize a research preview tunnel by its page, which shows a **Beta** badge or **Beta token**, or has no **Connect tokens** section.

## Supported releases

Anthropic supports Helm chart 3.0.0 and later, along with the images of those releases. Anthropic gives notice before it raises this minimum version.
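
One way to compare a chart version with this minimum in a script is sketched here. It assumes plain `major.minor.patch` versions with no pre-release suffix, and the function name `is_supported` is hypothetical.

```shell
# Hypothetical helper: succeed when the version in $1 is 3.0.0 or later.
# Assumes plain major.minor.patch versions with no pre-release suffix.
is_supported() {
  min=3.0.0
  # Sort both versions field by field as numbers and keep the lower one.
  lowest=$(printf '%s\n%s\n' "$min" "$1" | sort -t. -k1,1n -k2,2n -k3,3n | head -n 1)
  # If the minimum sorts first, $1 is equal to it or later.
  [ "$lowest" = "$min" ]
}
```

Sorting each field as a number keeps a version such as `10.0.0` after `3.0.0`, which a plain text comparison would get wrong. Update `min` when the minimum changes.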

## 3.0.0

Released December 15, 2026. This is the first published release of Helm chart 3 and of the [reference Docker Compose file](https://platform.claude.com/docs/en/agents-and-tools/mcp-tunnels/claude-enterprise/setup-docker-compose#write-docker-compose-yaml).

| Component | Name | Version | Digest |
| ----- | ----- | ----- | ----- |
| Helm chart | `tunnel` | `3.0.0` | `sha256:0a37c8cdadc366611c92db24d0c13bb616484d036acf7454b1d275fe9d92aa17` |
| Proxy image, which also runs the setup component | `tunnel-gateway` | `v1.0.0` | `sha256:c146ff0fe686494319ef97252d598165e0ae04f75ab0be15b1639bb4db176593` |
| Tunnel client image | `tunnel-client` | `v0.4.9` | `sha256:c2c8d7e0b49f5cd892d76e9912d87a7c543d929425637d7d2fa7a57d1444f94b` |
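
To check whether a Docker Compose install uses these images, a script can look for both image digests in `.env`. This is a minimal sketch that assumes the digests appear in full on uncommented lines. The function name `env_matches_3_0_0` is hypothetical.

```shell
# Hypothetical helper: succeed when the file named by $1 contains both
# 3.0.0 image digests. Assumes full digests on uncommented lines.
env_matches_3_0_0() {
  # Drop comment lines so an old, commented-out digest does not count.
  active=$(grep -v '^[[:space:]]*#' "$1") || return 1
  # The tunnel-gateway digest, then the tunnel-client digest.
  for digest in \
    sha256:c146ff0fe686494319ef97252d598165e0ae04f75ab0be15b1639bb4db176593 \
    sha256:c2c8d7e0b49f5cd892d76e9912d87a7c543d929425637d7d2fa7a57d1444f94b
  do
    case "$active" in
      *"$digest"*) ;;   # Found: check the next digest.
      *) return 1 ;;    # Missing: the file does not match 3.0.0.
    esac
  done
}
```

Run `env_matches_3_0_0 .env` from the deployment directory. The check only identifies the release, so it does not replace verifying the release before you deploy.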

The images are built for `linux/amd64` and `linux/arm64`. Any certificate authority (CA) that the setup component creates uses ECDSA P-384.
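
Both properties can be checked from a shell, as in this sketch. It assumes a Linux host and a PEM copy of the CA certificate that OpenSSL can read. The function names `image_platform` and `is_p384_cert` are hypothetical.

```shell
# Hypothetical helper: map a `uname -m` value in $1 to an image platform.
# Assumes a Linux host. Fails for any other architecture.
image_platform() {
  case "$1" in
    x86_64|amd64) echo linux/amd64 ;;
    aarch64|arm64) echo linux/arm64 ;;
    *) return 1 ;;
  esac
}

# Hypothetical helper: succeed when the PEM certificate named by $1 has a
# P-384 key. OpenSSL reports that curve as secp384r1.
is_p384_cert() {
  openssl x509 -in "$1" -noout -text | grep -q 'ASN1 OID: secp384r1'
}
```

Run `image_platform "$(uname -m)"` on the Docker Compose host. On Kubernetes, the architecture that matters is that of the nodes that run the pods.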

## More on MCP tunnels

<CardGroup cols={2}>
  <Card title="How MCP tunnels work" icon="link" href="https://platform.claude.com/docs/en/agents-and-tools/mcp-tunnels/claude-enterprise/overview">
    Get access and follow a request’s path.
  </Card>

  <Card title="Set up with Helm" icon="rocket" href="https://platform.claude.com/docs/en/agents-and-tools/mcp-tunnels/claude-enterprise/setup">
    Deploy on Kubernetes and test a tool call.
  </Card>

  <Card title="Set up with Docker Compose" icon="rocket" href="https://platform.claude.com/docs/en/agents-and-tools/mcp-tunnels/claude-enterprise/setup-docker-compose">
    Deploy on a Linux host and test a tool call.
  </Card>

  <Card title="Expiry and renewal" icon="clock" href="https://platform.claude.com/docs/en/agents-and-tools/mcp-tunnels/claude-enterprise/maintain">
    Track when tokens and certificates expire.
  </Card>

  <Card title="Migration" icon="code" href="https://platform.claude.com/docs/en/agents-and-tools/mcp-tunnels/claude-enterprise/migration">
    Upgrade a release or leave research preview.
  </Card>

  <Card title="Troubleshooting" icon="tool" href="https://platform.claude.com/docs/en/agents-and-tools/mcp-tunnels/claude-enterprise/troubleshooting">
    Match a symptom or an error to its fix.
  </Card>
</CardGroup>

## More reference

<CardGroup cols={2}>
  <Card title="Configuration" icon="settings" href="https://platform.claude.com/docs/en/agents-and-tools/mcp-tunnels/claude-enterprise/configuration">
    Proxy settings and chart values.
  </Card>

  <Card title="Network requirements" icon="link" href="https://platform.claude.com/docs/en/agents-and-tools/mcp-tunnels/claude-enterprise/network-requirements">
    Hostnames, ports, and forward proxy settings.
  </Card>

  <Card title="Limits and credentials" icon="list" href="https://platform.claude.com/docs/en/agents-and-tools/mcp-tunnels/claude-enterprise/limits">
    Credential lifetimes and maximums.
  </Card>

  <Card title="Security model" icon="shield" href="https://platform.claude.com/docs/en/agents-and-tools/mcp-tunnels/claude-enterprise/security">
    What a tunnel protects and what remains.
  </Card>

  <Card title="Setup repairs" icon="tool" href="https://platform.claude.com/docs/en/agents-and-tools/mcp-tunnels/claude-enterprise/repairs">
    Run setup again or revoke an unused CA.
  </Card>

  <Card title="Wrong domain or ID" icon="tool" href="https://platform.claude.com/docs/en/agents-and-tools/mcp-tunnels/claude-enterprise/correct-a-domain-or-id">
    Correct the value that setup stored.
  </Card>
</CardGroup>