---
title: MCP tunnel security model in Claude Enterprise
url: https://platform.claude.com/docs/en/agents-and-tools/mcp-tunnels/claude-enterprise/security
description: What protects a request through an MCP tunnel, which threats remain, and what your organization is responsible for.
---

An MCP tunnel protects traffic between Anthropic and the [tunnel stack](https://platform.claude.com/docs/en/agents-and-tools/mcp-tunnels/claude-enterprise/overview#how-it-works) in your network.

## Data path and protection layers

When a member uses an MCP server from Claude, the data makes three hops:

1. **Between the member’s app and Anthropic:** Tool arguments and results travel through Anthropic’s content delivery network (CDN) like any other Claude request or response.
2. **Between Anthropic and your proxy:** The request crosses the CDN and reaches your proxy through the tunnel client’s connection.
3. **Between your proxy and the MCP server:** The proxy decrypts the request and forwards it along a route. An `http://` route leaves this hop unencrypted.

These layers protect a request:

| Layer | What it is | Protects against |
| ----- | ----- | ----- |
| Outbound connection | TLS from the tunnel client, authenticated with a connect token | Clients without a valid token receiving your tunnel’s requests |
| TLS session | Encryption from Anthropic to your proxy through the tunnel | Networks and systems between Anthropic and your proxy reading or changing MCP payloads |
| OAuth | Sign-in on each MCP server | Unauthorized use of MCP tools by traffic that has reached the server |

Anthropic also restricts access to the tunnel, which stops callers on the internet. Even with these protections, [impersonation threats](https://platform.claude.com/docs/en/agents-and-tools/mcp-tunnels/claude-enterprise/security#impersonation-threats-that-remain) and [other threats](https://platform.claude.com/docs/en/agents-and-tools/mcp-tunnels/claude-enterprise/security#other-threats-that-remain) remain.

In the TLS session, Anthropic verifies your proxy’s server certificate against the tunnel’s certificate authority (CA) certificates, ignoring any that are revoked or expired. Anthropic doesn’t connect to a tunnel that has no CA certificate. The private keys of the CA and the server certificate stay with you.
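
This trust rule can be modeled with Python’s `ssl` module. The following is a minimal sketch for illustration, not Anthropic’s implementation. The `TunnelCA` record and both function names are hypothetical.

```python
import ssl
from dataclasses import dataclass
from datetime import datetime


@dataclass(frozen=True)
class TunnelCA:
    """Hypothetical record for one CA certificate added to a tunnel."""

    pem: str
    not_after: datetime
    revoked: bool = False


def usable_cas(cas: list[TunnelCA], now: datetime) -> list[TunnelCA]:
    """Keep only the CAs that are neither revoked nor expired."""
    return [ca for ca in cas if not ca.revoked and now < ca.not_after]


def client_context(cas: list[TunnelCA], now: datetime) -> ssl.SSLContext:
    """Build a client context that trusts only the tunnel's usable CAs."""
    trusted = usable_cas(cas, now)
    if not trusted:
        # With no usable CA, no server certificate can pass verification.
        raise ConnectionError("no usable CA certificate, so don't connect")
    # PROTOCOL_TLS_CLIENT requires a valid server certificate and loads no
    # system roots, so only the CAs passed below are trusted.
    context = ssl.SSLContext(ssl.PROTOCOL_TLS_CLIENT)
    context.load_verify_locations(cadata="\n".join(ca.pem for ca in trusted))
    return context
```

In this model, a server certificate passes if it chains to any usable CA, so each CA on the tunnel matters, not only the newest one.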

After setup, revoke the setup token ([revocation on Helm](https://platform.claude.com/docs/en/agents-and-tools/mcp-tunnels/claude-enterprise/setup#revoke-the-setup-token) or [revocation on Docker Compose](https://platform.claude.com/docs/en/agents-and-tools/mcp-tunnels/claude-enterprise/setup-docker-compose#revoke-the-setup-token)). [Tunnel credentials](https://platform.claude.com/docs/en/agents-and-tools/mcp-tunnels/claude-enterprise/limits#tunnel-credentials) lists what a connect token and a setup token each allow and the upkeep that each needs.

## Authentication on each server

Require OAuth on each MCP server, as the [MCP authorization specification](https://modelcontextprotocol.io/specification/2025-11-25/basic/authorization) describes. Check whether you also need to [set up OAuth sign-in](https://platform.claude.com/docs/en/agents-and-tools/mcp-tunnels/claude-enterprise/oauth) through the tunnel.

The tunnel doesn’t authenticate to your MCP servers, and Claude can call a route on behalf of any member. To limit which members use a server, restrict access on that server. The proxy doesn’t authenticate its caller, so any process that can reach it can reach your MCP servers.
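
One way to restrict access on the server is to check the caller’s identity on each request. The following minimal sketch assumes JWT access tokens whose signature and expiry an OAuth library has already validated, and it assumes that the `sub` claim identifies the member. The server URL, the allowlist, and the `authorize` function are hypothetical.

```python
from http import HTTPStatus
from typing import Optional

# Hypothetical values: replace them with your server's URL and member IDs.
MCP_SERVER_URL = "https://mcp.example.com/mcp"
ALLOWED_SUBJECTS = {"user-123", "user-456"}


def authorize(claims: Optional[dict]) -> HTTPStatus:
    """Decide on a request from its already validated token claims.

    `claims` is None when the token is missing or failed validation.
    """
    if claims is None:
        return HTTPStatus.UNAUTHORIZED

    # A JWT `aud` claim can be a single string or a list of strings.
    audience = claims.get("aud", [])
    audiences = [audience] if isinstance(audience, str) else audience
    if MCP_SERVER_URL not in audiences:
        # The token was issued for a different server.
        return HTTPStatus.UNAUTHORIZED

    # Assumption: `sub` identifies the member who signed in.
    if claims.get("sub") not in ALLOWED_SUBJECTS:
        return HTTPStatus.FORBIDDEN
    return HTTPStatus.OK
```

The decision depends only on the token, never on the fact that the request arrived through the proxy.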

A route exposes every path on its internal host and port, so require authentication on every path. If an endpoint must work without authentication, place it according to its kind:

* **OAuth metadata, token, or registration endpoint:** It can stay open on the route’s port.
* **Any other endpoint, such as health, metrics, or an MCP server with no sign-in:** Keep it on a port that has no route.
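
To spot-check these rules, you can request each known path on a routed port without credentials and see which ones answer. The following is a rough sketch. The two `/.well-known/` paths are the standard OAuth metadata locations, while `/token`, `/register`, and both function names are assumptions to adapt to your server.

```python
import urllib.error
import urllib.request

# Paths that can stay open on the route's port.
OPEN_OAUTH_PATHS = {
    "/.well-known/oauth-protected-resource",
    "/.well-known/oauth-authorization-server",
    "/token",  # Assumption: use your server's token path.
    "/register",  # Assumption: use your server's registration path.
}


def unauthenticated_status(base_url: str, path: str) -> int:
    """Send a GET request with no credentials and return the status code."""
    try:
        with urllib.request.urlopen(base_url + path, timeout=5) as response:
            return response.status
    except urllib.error.HTTPError as error:
        # urlopen raises for 4xx and 5xx responses.
        return error.code


def exposed_paths(statuses: dict[str, int]) -> list[str]:
    """Return non-OAuth paths that neither refused the caller nor were absent."""
    return sorted(
        path
        for path, status in statuses.items()
        if path not in OPEN_OAUTH_PATHS and status not in (401, 403, 404)
    )
```

Build `statuses` by calling `unauthenticated_status` for each path that you know about, such as `/mcp`, `/health`, and `/metrics`. The check covers only those paths and only `GET`, so treat an empty result as a starting point rather than proof.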

## What the TLS session protects

The TLS session protects only the hop between Anthropic and your proxy, which carries the MCP requests and the credentials in them. On that hop, it prevents these threats:

* **Reading with a stolen connect token:** Someone who has only a connect token can’t read your requests but can divert them.
* **Reading in transit:** A system that only forwards or logs this hop, such as the CDN, can’t read the requests or their credentials there. The CDN can still [read tool data on the first hop](https://platform.claude.com/docs/en/agents-and-tools/mcp-tunnels/claude-enterprise/security#other-threats-that-remain).
* **Delivery to another customer:** A routing fault can’t send a request to another customer’s proxy.

### Impersonation threats that remain

The TLS session doesn’t stop an attacker who impersonates your proxy. With any of these sets of credentials, an attacker can run a proxy that Anthropic trusts and read your requests, including OAuth tokens:

| Credentials | Why they’re enough |
| ----- | ----- |
| A connect token and a setup token | The attacker can add their own CA. |
| A connect token and a private key | The key can be your CA’s or your server certificate’s. |
| An Owner’s account | An Owner (Owner or Primary Owner) can create both tokens, so their claude.ai session alone is enough. |

A compromised CDN can steal both tokens in transit or steal an Owner’s claude.ai session. The TLS session doesn’t stop that CDN from adding its own CA and receiving your requests.

<Warning>
  If only one kind of token might be exposed, [respond to the leak](https://platform.claude.com/docs/en/agents-and-tools/mcp-tunnels/claude-enterprise/respond-to-a-leak). If both tokens, a private key, or an Owner’s account might be exposed, [respond to a compromise](https://platform.claude.com/docs/en/agents-and-tools/mcp-tunnels/claude-enterprise/respond-to-a-compromise).
</Warning>
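
The credential sets and the warning can be combined into one triage rule. The following is a minimal sketch for an incident runbook. The enum and function names are hypothetical, and the returned strings are the last path segments of the two response pages.

```python
from enum import Enum, auto
from typing import Optional


class Credential(Enum):
    """Hypothetical labels for the credentials that might be exposed."""

    CONNECT_TOKEN = auto()
    SETUP_TOKEN = auto()
    PRIVATE_KEY = auto()  # The CA's key or the server certificate's key.
    OWNER_ACCOUNT = auto()


# Each set is enough on its own to run a proxy that Anthropic trusts.
IMPERSONATION_SETS = [
    {Credential.CONNECT_TOKEN, Credential.SETUP_TOKEN},
    {Credential.CONNECT_TOKEN, Credential.PRIVATE_KEY},
    {Credential.OWNER_ACCOUNT},
]


def can_impersonate(exposed: set[Credential]) -> bool:
    """Return True if the exposed credentials include a sufficient set."""
    return any(required <= exposed for required in IMPERSONATION_SETS)


def response_page(exposed: set[Credential]) -> Optional[str]:
    """Pick the response procedure, or None if nothing is exposed."""
    if not exposed:
        return None
    # A private key counts as a compromise even without a connect token.
    if can_impersonate(exposed) or Credential.PRIVATE_KEY in exposed:
        return "respond-to-a-compromise"
    return "respond-to-a-leak"
```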

### Other threats that remain

The TLS session doesn’t prevent these threats:

| Threat | Details |
| ----- | ----- |
| Reading tool data | The CDN can read tool arguments and results between a member’s app and Anthropic. |
| Reading credentials | The CDN can also read a credential that you send to Anthropic, such as a token for your MCP server or an OAuth client secret. |
| Dropped requests | A system between Anthropic and your proxy can drop traffic. |
| Diverted requests | Someone who has only a connect token can divert requests to their own tunnel client, and the requests can fail. |
| Injected requests | A system between Anthropic and your proxy can send its own requests to the proxy, despite the restriction on tunnel access. The TLS session doesn’t prove that a request comes from Anthropic, so each MCP server must authenticate its callers. |
| Callers in your network | The proxy [doesn’t authenticate its caller](https://platform.claude.com/docs/en/agents-and-tools/mcp-tunnels/claude-enterprise/security#require-authentication). |
| Unencrypted routes | If your network needs encryption past the proxy, use `https://` routes, which need a CA setting in the [proxy settings](https://platform.claude.com/docs/en/agents-and-tools/mcp-tunnels/claude-enterprise/configuration#proxy-settings). |
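
To find unencrypted routes, check the scheme of each route’s URL. The following minimal sketch assumes that you’ve already read your routes into a mapping of name to URL. The `tickets` route, the hostnames, the ports, and the function name are hypothetical.

```python
from urllib.parse import urlsplit


def unencrypted_routes(routes: dict[str, str]) -> list[str]:
    """Return the names of routes whose last hop doesn't use TLS."""
    # urlsplit lowercases the scheme, so "HTTPS://" also counts as encrypted.
    return sorted(
        name for name, url in routes.items() if urlsplit(url).scheme != "https"
    )


# Hypothetical routes: name -> internal URL of the MCP server.
routes = {
    "docs": "http://docs-mcp.internal:8080",
    "tickets": "https://tickets-mcp.internal:8443",
}
print(unencrypted_routes(routes))  # ['docs']
```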

## Tunnel change monitoring

Watch for a CA that you didn’t add, because Anthropic sends no email about a CA change. A CA stays trusted after you revoke the token that added it, until an Owner revokes the CA.

An added CA appears on the tunnel’s page in [**Organization settings > Tunnels**](https://claude.ai/admin-settings/tunnels), and in the [Compliance API](https://platform.claude.com/docs/en/manage-claude/compliance-api) if that’s turned on. Both records reach you through the CDN.

With the Compliance API, alert on these activities:

| Activity | Change |
| ----- | ----- |
| `tunnel_certificate_added`, `tunnel_certificate_revoked` | A CA was added or revoked |
| `tunnel_token_minted`, `tunnel_token_revoked` | A token of either kind was created or revoked |
| `tunnel_archived` | A tunnel was archived |
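
An alert rule can filter fetched activities on these names. The following is a minimal sketch that assumes each activity is a dictionary with its name in a `type` field. That field and the `tunnel_alerts` function are assumptions, so check the Compliance API documentation for the actual response shape.

```python
# Activity names to alert on, with a short description for the alert text.
WATCHED_ACTIVITIES = {
    "tunnel_certificate_added": "A CA was added",
    "tunnel_certificate_revoked": "A CA was revoked",
    "tunnel_token_minted": "A token was created",
    "tunnel_token_revoked": "A token was revoked",
    "tunnel_archived": "A tunnel was archived",
}


def tunnel_alerts(activities: list[dict]) -> list[tuple[str, dict]]:
    """Pair each watched activity with its description, keeping the order."""
    alerts = []
    for activity in activities:
        # Assumption: the activity name is in a field called "type".
        description = WATCHED_ACTIVITIES.get(activity.get("type"))
        if description is not None:
            alerts.append((description, activity))
    return alerts
```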

Don’t rely on alerts alone. After setup and on a schedule, check the tunnel’s CAs:

<Steps>
  <Step title="List the CAs in use">
    [Print the CA fingerprint](https://platform.claude.com/docs/en/agents-and-tools/mcp-tunnels/claude-enterprise/check-a-tunnel#print-the-ca-fingerprint) of each install of the tunnel, including stopped ones and any that share a cluster or host. Use each install’s own name and cluster context on Helm or its own deployment directory on Docker Compose. An added host uses its first host’s CA.
  </Step>

  <Step title="Compare the list with the tunnel’s page">
    Compare the fingerprints with **Certificates** on the tunnel’s page.
  </Step>

  <Step title="Resolve any CA that nobody can account for">
    If nobody can account for a listed CA, work with an Owner to follow [Revoke an unused certificate](https://platform.claude.com/docs/en/agents-and-tools/mcp-tunnels/claude-enterprise/repairs#revoke-an-unused-certificate), which first rules out an old CA that an install still serves. If the CA is still unexplained after that check, also [respond to a compromised MCP tunnel](https://platform.claude.com/docs/en/agents-and-tools/mcp-tunnels/claude-enterprise/respond-to-a-compromise), even if the Owner revoked it.
  </Step>
</Steps>
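
The comparison step is a set difference. The following minimal sketch assumes that both sources use the same hash algorithm and show hexadecimal fingerprints that might differ in case, separators, or a `Fingerprint=` label. The function names, install names, and shortened fingerprints are hypothetical.

```python
def normalize(fingerprint: str) -> str:
    """Drop any label before "=", colons, and whitespace, then lowercase."""
    value = fingerprint.rsplit("=", 1)[-1]
    return "".join(value.replace(":", "").split()).lower()


def unaccounted_cas(installs: dict[str, str], listed: list[str]) -> list[str]:
    """Return listed fingerprints that match no install's CA.

    Assumption: both inputs use the same hash algorithm.
    """
    in_use = {normalize(fingerprint) for fingerprint in installs.values()}
    return [entry for entry in listed if normalize(entry) not in in_use]


# Hypothetical, shortened values. Include stopped installs too.
installs = {"prod": "SHA256 Fingerprint=AB:CD:01", "stopped": "ef:02:03"}
listed = ["abcd01", "EF0203", "99aa77"]
print(unaccounted_cas(installs, listed))  # ['99aa77']
```

A fingerprint in the result isn’t proof of a compromise. It’s the input to the last step, which first rules out an old CA that an install still serves.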

## Shared responsibility

Anthropic is responsible for these tasks:

* Restricting tunnel access so that only Anthropic can send requests
* Validating your server certificate against your CA before sending requests to your proxy
* Sending Claude’s requests only to tunnels that your organization owns

Your organization is responsible for all content and traffic that transits your tunnel and for these tasks:

* Securing the connect token, the setup token, and the TLS private keys with your secrets-management controls
* Replacing the connect token, the server certificate, and the CA before they expire, as [Track expiry dates](https://platform.claude.com/docs/en/agents-and-tools/mcp-tunnels/claude-enterprise/maintain#track-expiry-dates) describes
* Requiring OAuth on each MCP server
* Limiting each MCP server to the tools that its purpose requires
* Restricting network access to the proxy and the MCP servers
* Notifying your Anthropic account team if you suspect a compromise

## Tunnel data and encryption keys

When a tunnel client connects, it sends Anthropic this data:

* The tunnel ID
* The names that you gave your routes, such as `docs`
* The versions of the tunnel client and the proxy
* The version of the chart, if you deploy with Helm

If you use [customer-managed encryption keys](https://platform.claude.com/docs/en/manage-claude/cmek), your key encrypts the tunnel names and CA certificates that you add while the key is active. Anthropic’s key, not yours, encrypts this data:

* The names of your tokens
* Certificate fingerprints
* [Connector URLs](https://claude.com/docs/connectors/custom/add-unlisted#add-a-connector-by-url)

MCP requests and responses follow the [key coverage of the Claude product](https://platform.claude.com/docs/en/manage-claude/cmek-coverage-claude-enterprise) that sends them.

## More on MCP tunnels

<CardGroup cols={2}>
  <Card title="How MCP tunnels work" icon="link" href="https://platform.claude.com/docs/en/agents-and-tools/mcp-tunnels/claude-enterprise/overview">
    Get access and follow a request’s path.
  </Card>

  <Card title="Set up with Helm" icon="rocket" href="https://platform.claude.com/docs/en/agents-and-tools/mcp-tunnels/claude-enterprise/setup">
    Deploy on Kubernetes and test a tool call.
  </Card>

  <Card title="Set up with Docker Compose" icon="rocket" href="https://platform.claude.com/docs/en/agents-and-tools/mcp-tunnels/claude-enterprise/setup-docker-compose">
    Deploy on a Linux host and test a tool call.
  </Card>

  <Card title="Expiry and renewal" icon="clock" href="https://platform.claude.com/docs/en/agents-and-tools/mcp-tunnels/claude-enterprise/maintain">
    Track when tokens and certificates expire.
  </Card>

  <Card title="Migration" icon="code" href="https://platform.claude.com/docs/en/agents-and-tools/mcp-tunnels/claude-enterprise/migration">
    Upgrade a release or leave research preview.
  </Card>

  <Card title="Troubleshooting" icon="tool" href="https://platform.claude.com/docs/en/agents-and-tools/mcp-tunnels/claude-enterprise/troubleshooting">
    Match a symptom or an error to its fix.
  </Card>
</CardGroup>

## More reference

<CardGroup cols={2}>
  <Card title="Configuration" icon="settings" href="https://platform.claude.com/docs/en/agents-and-tools/mcp-tunnels/claude-enterprise/configuration">
    Proxy settings and chart values.
  </Card>

  <Card title="Network requirements" icon="link" href="https://platform.claude.com/docs/en/agents-and-tools/mcp-tunnels/claude-enterprise/network-requirements">
    Hostnames, ports, and forward proxy settings.
  </Card>

  <Card title="Limits and credentials" icon="list" href="https://platform.claude.com/docs/en/agents-and-tools/mcp-tunnels/claude-enterprise/limits">
    Credential lifetimes and maximums.
  </Card>

  <Card title="Setup repairs" icon="tool" href="https://platform.claude.com/docs/en/agents-and-tools/mcp-tunnels/claude-enterprise/repairs">
    Run setup again or revoke an unused CA.
  </Card>

  <Card title="Releases" icon="list" href="https://platform.claude.com/docs/en/agents-and-tools/mcp-tunnels/claude-enterprise/releases">
    Versions and digests.
  </Card>

  <Card title="Wrong domain or ID" icon="tool" href="https://platform.claude.com/docs/en/agents-and-tools/mcp-tunnels/claude-enterprise/correct-a-domain-or-id">
    Correct the value that setup stored.
  </Card>
</CardGroup>