---
title: MCP tunnel setup repairs in Claude Enterprise
url: https://platform.claude.com/docs/en/agents-and-tools/mcp-tunnels/claude-enterprise/repairs
description: Steps to run setup again or with a new token, revoke an unused CA, and switch to a CA that setup added.
---

Run setup or revoke a certificate authority (CA) only when a step or fix sends you here. On this page, an Owner is someone with the Owner or Primary Owner role. An Owner opens the tunnel’s page from [**Organization settings > Tunnels**](https://claude.ai/admin-settings/tunnels) in claude.ai.

For a research preview tunnel in claude.ai (its page shows a **Beta** badge or **Beta token**, or has no **Connect tokens** section), these instructions apply only on release 3.0.0 or later. On an earlier release, follow [Upgrading from research preview](https://platform.claude.com/docs/en/agents-and-tools/mcp-tunnels/claude-enterprise/migration#upgrading-from-research-preview) or contact your Anthropic account team.

Unless a step says otherwise, these rules apply:

* **Helm:** Commands use `values.yaml` and the name `mcp-tunnel`.
* **Docker Compose:** Commands run in the install’s deployment directory.
* **An install with [another install name](https://platform.claude.com/docs/en/agents-and-tools/mcp-tunnels/claude-enterprise/configuration#use-another-name):** Use that name in place of `mcp-tunnel` in every step and command for that install, including on linked pages.
* **Argo CD or `kubectl apply` (including Kustomize):** Follow the Helm instructions wherever your tool has none of its own.
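
As a minimal sketch of the install name rule, the function below takes the name as an argument and falls back to `mcp-tunnel`. The function name `show_release_history` and the example name `mcp-tunnel-b` are hypothetical, and the sketch assumes that the release and its namespace share the install name.

```bash
# Hypothetical helper: show the Helm history of one install.
show_release_history() {
  # Use the install's own name, or mcp-tunnel when none is given.
  name="${1:-mcp-tunnel}"
  # Assumption: the release and the namespace both use the install name.
  helm history "$name" -n "$name"
}
```

For example, `show_release_history mcp-tunnel-b` runs `helm history mcp-tunnel-b -n mcp-tunnel-b`.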

## Create a lost Docker Compose data directory again

If all of `data/` was lost, how you get it back depends on whether you have a current backup.

### Restore a backup

If you have a current [backup of `data/`](https://platform.claude.com/docs/en/agents-and-tools/mcp-tunnels/claude-enterprise/setup-docker-compose#protect-the-data-directory), follow these steps:

<Steps>
  <Step title="Restore the directory">
    Restore `data/` with the same owner and mode.
  </Step>

  <Step title="Update the server certificate">
    The restored server certificate might have expired, so use the first case that matches:

    * **Your own server certificate:** Copy the current one with the copy command in [Set up the certificates](https://platform.claude.com/docs/en/agents-and-tools/mcp-tunnels/claude-enterprise/setup-docker-compose#set-up-the-certificates).
    * **An added host:** [Copy the certificate](https://platform.claude.com/docs/en/agents-and-tools/mcp-tunnels/claude-enterprise/several-installs#copy-a-new-certificate) from the first host.
    * **The first host:** From the deployment directory, run the [renewal command](https://platform.claude.com/docs/en/agents-and-tools/mcp-tunnels/claude-enterprise/setup-docker-compose#schedule-certificate-renewal), `docker compose run --rm -T setup renew-cert --output=dir:/data --renew-before=720h`.
  </Step>

  <Step title="Create the containers again">
    [Create both containers again](https://platform.claude.com/docs/en/agents-and-tools/mcp-tunnels/claude-enterprise/apply-a-change#apply-a-change).
  </Step>
</Steps>
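
The restore step can be sketched as follows. The sketch assumes that the backup is a tar archive with `data/` at its top level, that the host has GNU `tar` and `stat`, and that `data/` should have owner `65532:65532` and mode `0700`, as when you create it. The function name `restore_data` is hypothetical.

```bash
# Hypothetical helper: run it from the deployment directory.
restore_data() {
  # Assumption: the backup is a tar archive that contains data/.
  # -p keeps modes, and --numeric-owner keeps the numeric owner and group.
  sudo tar --numeric-owner -xpf "$1" || return 1

  # Stop if the directory came back with another owner or mode.
  perms=$(sudo stat -c '%u:%g %a' data) || return 1
  if [ "$perms" != '65532:65532 700' ]; then
    echo "Unexpected owner or mode on data/: $perms" >&2
    return 1
  fi

  # -checkend 0 succeeds only if the certificate has not expired yet.
  if sudo openssl x509 -checkend 0 -noout -in data/tls.crt >/dev/null; then
    echo 'Server certificate has not expired'
  else
    echo 'Server certificate is expired or unreadable'
  fi
}
```

Pass the archive’s path as the only argument. The expiry message is only informational, so update the server certificate either way.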

### Rebuild without a backup

Without a current backup, follow these steps to rebuild `data/`:

<Steps>
  <Step title="Create the directory">
    Run `sudo install -d -m 0700 -o 65532 -g 65532 data`.
  </Step>

  <Step title="Store the connect token">
    [Store your connect token again](https://platform.claude.com/docs/en/agents-and-tools/mcp-tunnels/claude-enterprise/setup-docker-compose#start-the-stack), but don’t start the stack.
  </Step>

  <Step title="Put the certificates back">
    Use the case that fits:

    * **Your own CA, on the first host:** Copy your CA with the command in [Set up the certificates](https://platform.claude.com/docs/en/agents-and-tools/mcp-tunnels/claude-enterprise/setup-docker-compose#set-up-the-certificates).
    * **Your own server certificate, on any host:** Use the copy command in [Set up the certificates](https://platform.claude.com/docs/en/agents-and-tools/mcp-tunnels/claude-enterprise/setup-docker-compose#set-up-the-certificates).
    * **A CA that setup created, on the first host:** [Run setup with a new token](https://platform.claude.com/docs/en/agents-and-tools/mcp-tunnels/claude-enterprise/repairs#run-setup-with-a-new-token).
    * **An added host, unless you use your own server certificate:** [Copy the certificate](https://platform.claude.com/docs/en/agents-and-tools/mcp-tunnels/claude-enterprise/several-installs#copy-a-new-certificate) from the first host.
  </Step>

  <Step title="Create the containers again">
    Skip this step if [Switch to a CA that setup added](https://platform.claude.com/docs/en/agents-and-tools/mcp-tunnels/claude-enterprise/repairs#switch-to-a-new-ca) already did it. Otherwise, after setup passes or after the copy, [create both containers again](https://platform.claude.com/docs/en/agents-and-tools/mcp-tunnels/claude-enterprise/apply-a-change#apply-a-change).
  </Step>

  <Step title="Revoke a replaced connect token">
    If the token is new, have an Owner [revoke the old token](https://platform.claude.com/docs/en/agents-and-tools/mcp-tunnels/claude-enterprise/replace-a-connect-token#revoke-the-old-token).
  </Step>
</Steps>
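
The cases for putting the certificates back depend on two inputs: the certificate option and the kind of host. The sketch below only prints the matching action. The function name `cert_action` and its argument values are hypothetical labels, not settings that the tunnel reads.

```bash
# Hypothetical helper. All argument values are labels made up for this sketch.
# $1: own-cert, own-ca, or setup-ca
# $2: first or added
cert_action() {
  case "$1:$2" in
    # Your own server certificate is copied the same way on any host.
    own-cert:first | own-cert:added) echo 'Copy your own server certificate' ;;
    # Otherwise, an added host gets its certificate from the first host.
    own-ca:added | setup-ca:added) echo 'Copy the certificate from the first host' ;;
    own-ca:first) echo 'Copy your own CA' ;;
    setup-ca:first) echo 'Run setup with a new token' ;;
    *) echo "Unknown case: $1 $2" >&2; return 1 ;;
  esac
}
```

For example, `cert_action setup-ca added` prints `Copy the certificate from the first host`.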

## Run setup again

Setup doesn’t run if your [certificate option](https://platform.claude.com/docs/en/agents-and-tools/mcp-tunnels/claude-enterprise/certificates#choose-who-creates-the-certificates) is your own server certificate (the option that `kubectl apply` requires). If setup needs a token, for example to add its CA to the tunnel, and has no valid one, [run setup with a new token](https://platform.claude.com/docs/en/agents-and-tools/mcp-tunnels/claude-enterprise/repairs#run-setup-with-a-new-token) instead.

<Warning>
  Keep the `mcp-tunnel` Secret on Helm and Argo CD, and keep `data/` on Docker Compose. They can hold a CA that is already on the tunnel, and setup keeps that CA.
</Warning>

To run setup again, follow the tab for your deployment tool.

<Tabs>
  <Tab title="Helm">
    * **The first install failed:** If `helm history mcp-tunnel -n mcp-tunnel` shows only a failed revision 1, run `helm uninstall mcp-tunnel -n mcp-tunnel`, which keeps the `mcp-tunnel` Secret. Then, [install the chart](https://platform.claude.com/docs/en/agents-and-tools/mcp-tunnels/claude-enterprise/setup#install-the-chart) again.
    * **An upgrade failed:** Leave the release installed, and run the same `helm upgrade` again.
    * **Any other case:** Leave the release installed, and [apply the change](https://platform.claude.com/docs/en/agents-and-tools/mcp-tunnels/claude-enterprise/apply-a-change#apply-a-change). With your own CA, add `--set setup.force=true` after `-f values.yaml` to run setup.
  </Tab>

  <Tab title="Argo CD">
    1. Set `setup.skip: false`.
    2. Start a full sync. If the last sync failed, start it as described in [An Argo CD sync fails at setup](https://platform.claude.com/docs/en/agents-and-tools/mcp-tunnels/claude-enterprise/troubleshooting#an-argo-cd-sync-fails-at-setup).
    3. With your own CA, set `setup.skip` back to `true`.
  </Tab>

  <Tab title="Docker Compose">
    Run setup only on the [first host](https://platform.claude.com/docs/en/agents-and-tools/mcp-tunnels/claude-enterprise/several-installs#first-host). On an added host, setup can add a second CA to the tunnel and replace that host’s certificate.

    If setup needs no token, as with your own CA, run only `docker compose run --rm -T setup`. Otherwise, or if you got a new setup token, use the following command.

    From the deployment directory, run the setup component, which writes its CA and the proxy’s server certificate to `data/` and keeps a CA that it finds there. Paste the setup token at the prompt.

    ```bash
    (
      printf 'Setup token: '; read -rs API_TOKEN; echo
      export API_TOKEN
      docker compose run --rm -T -e API_TOKEN setup </dev/null
    )
    ```

    When setup passes, the log ends with `init completed successfully`.
  </Tab>
</Tabs>
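
On Helm, only a failed first install calls for an uninstall. A minimal sketch of that check follows. It assumes Helm’s default table output, where the update time takes five words and the status is therefore the seventh word of each row. The function name `uninstall_if_first_install_failed` is hypothetical.

```bash
# Hypothetical helper: uninstall only when revision 1 is the sole, failed revision.
uninstall_if_first_install_failed() {
  hist=$(helm history mcp-tunnel -n mcp-tunnel) || return 1

  # Assumption: after the header row, word 1 is the revision and word 7 is the status.
  revisions=$(printf '%s\n' "$hist" | awk 'NR > 1 { print $1, $7 }')

  if [ "$revisions" = '1 failed' ]; then
    helm uninstall mcp-tunnel -n mcp-tunnel
  else
    echo 'Leave the release installed'
  fi
}
```

The comparison is exact, so a second revision or an unexpected table layout leaves the release installed.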

When setup passes, finish any install or procedure that it interrupted. If it interrupted nothing, check whether to [switch to a CA that setup added](https://platform.claude.com/docs/en/agents-and-tools/mcp-tunnels/claude-enterprise/repairs#switch-to-a-new-ca).
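
To tell in a script whether setup passed on Docker Compose, one option is to check the final log message. This sketch covers the case that needs no token. The function name `run_setup_without_token` is hypothetical.

```bash
# Hypothetical helper: run it from the deployment directory on the first host.
run_setup_without_token() {
  # Capture standard output and standard error, then show them.
  log=$(docker compose run --rm -T setup 2>&1)
  printf '%s\n' "$log"

  printf '%s\n' "$log" | grep -q 'init completed successfully'
}
```

The function succeeds only when the log contains that message, so a follow-up command can go after `run_setup_without_token &&`.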

## Run setup with a new token

To replace a setup token that is missing or that setup failed with, follow these steps:

<Steps>
  <Step title="Get a setup token">
    Ask an Owner to create a [setup token](https://platform.claude.com/docs/en/agents-and-tools/mcp-tunnels/claude-enterprise/limits#tunnel-credentials) for this tunnel under **Setup tokens**.
  </Step>

  <Step title="Store the token on Helm">
    Skip this step on Docker Compose, where setup prompts for the token. If the old Secret holds the wrong credential, first record which credential it is, because it stays valid after you delete the Secret.

    Delete any old `tunnel-setup` Secret and create a new one. Paste the setup token at the prompt.

    ```bash
    kubectl -n mcp-tunnel delete secret tunnel-setup --ignore-not-found
    (
      printf 'Setup token: '; read -rs TOKEN; echo
      [ -n "$TOKEN" ] && printf %s "$TOKEN" |
        kubectl -n mcp-tunnel create secret generic tunnel-setup \
          --from-file=setup-token=/dev/stdin
    )
    ```

    `kubectl` prints `secret/tunnel-setup created`.
  </Step>

  <Step title="Run setup">
    Setup doesn’t run if your [certificate option](https://platform.claude.com/docs/en/agents-and-tools/mcp-tunnels/claude-enterprise/certificates#choose-who-creates-the-certificates) is your own server certificate (the option that `kubectl apply` requires). If the new token fails the same way, contact your Anthropic account team.

    <Warning>
      Keep the `mcp-tunnel` Secret on Helm and Argo CD, and keep `data/` on Docker Compose. They can hold a CA that is already on the tunnel, and setup keeps that CA.
    </Warning>

    To run setup again, follow the tab for your deployment tool.

    <Tabs>
      <Tab title="Helm">
        * **The first install failed:** If `helm history mcp-tunnel -n mcp-tunnel` shows only a failed revision 1, run `helm uninstall mcp-tunnel -n mcp-tunnel`, which keeps the `mcp-tunnel` Secret. Then, [install the chart](https://platform.claude.com/docs/en/agents-and-tools/mcp-tunnels/claude-enterprise/setup#install-the-chart) again.
        * **An upgrade failed:** Leave the release installed, and run the same `helm upgrade` again.
        * **Any other case:** Leave the release installed, and [apply the change](https://platform.claude.com/docs/en/agents-and-tools/mcp-tunnels/claude-enterprise/apply-a-change#apply-a-change). With your own CA, add `--set setup.force=true` after `-f values.yaml` to run setup.
      </Tab>

      <Tab title="Argo CD">
        1. Set `setup.skip: false`.
        2. Start a full sync. If the last sync failed, start it as described in [An Argo CD sync fails at setup](https://platform.claude.com/docs/en/agents-and-tools/mcp-tunnels/claude-enterprise/troubleshooting#an-argo-cd-sync-fails-at-setup).
        3. With your own CA, set `setup.skip` back to `true`.
      </Tab>

      <Tab title="Docker Compose">
        Run setup only on the [first host](https://platform.claude.com/docs/en/agents-and-tools/mcp-tunnels/claude-enterprise/several-installs#first-host). On an added host, setup can add a second CA to the tunnel and replace that host’s certificate.

        If setup needs no token, as with your own CA, run only `docker compose run --rm -T setup`. Otherwise, or if you got a new setup token, use the following command.

        From the deployment directory, run the setup component, which writes its CA and the proxy’s server certificate to `data/` and keeps a CA that it finds there. Paste the setup token at the prompt.

        ```bash
        (
          printf 'Setup token: '; read -rs API_TOKEN; echo
          export API_TOKEN
          docker compose run --rm -T -e API_TOKEN setup </dev/null
        )
        ```

        When setup passes, the log ends with `init completed successfully`.
      </Tab>
    </Tabs>

    When setup passes, finish any install or procedure that it interrupted. Then, do the next step.
  </Step>

  <Step title="Revoke the token">
    Do this step when setup passes.

    Under **Setup tokens**, have an Owner revoke each setup token that you got for this install and that isn’t already revoked. On Helm, delete any `tunnel-setup` Secret.

    If setup added a CA, or the procedure that sent you here goes on to serve a new certificate, [check the tunnel’s CAs](https://platform.claude.com/docs/en/agents-and-tools/mcp-tunnels/claude-enterprise/security#monitor-changes) after that certificate is served. Otherwise, check them now.
  </Step>
</Steps>
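
On Helm, the cleanup in the last step can be sketched as follows. It deletes only the `tunnel-setup` Secret, then confirms that the `mcp-tunnel` Secret is still there, assuming that the install has one after setup passes. The function name `clean_up_setup_secret` is hypothetical.

```bash
# Hypothetical helper: run it after setup passes.
clean_up_setup_secret() {
  # Succeeds even if the Secret is already gone.
  kubectl -n mcp-tunnel delete secret tunnel-setup --ignore-not-found || return 1

  # Assumption: the mcp-tunnel Secret exists. This command fails if it doesn't.
  kubectl -n mcp-tunnel get secret mcp-tunnel -o name
}
```

Deleting the Secret removes only the stored copy of the token, so an Owner still has to revoke the token itself.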

An API key or token that you stored by mistake stays valid. If it’s a connect token that an install uses, [replace the connect token](https://platform.claude.com/docs/en/agents-and-tools/mcp-tunnels/claude-enterprise/replace-a-connect-token) instead of revoking it. Otherwise, have it revoked, but first check where else it’s used, because revoking it cuts off those uses. A setup token that belongs to another tunnel is listed on that tunnel’s page.

Then, unless setup interrupted a CA replacement, check whether to [switch to a CA that setup added](https://platform.claude.com/docs/en/agents-and-tools/mcp-tunnels/claude-enterprise/repairs#switch-to-a-new-ca).

## Revoke an unused certificate

Revoke a CA only after you find that no install uses it:

<Steps>
  <Step title="List the CAs in use">
    [Print the CA fingerprint](https://platform.claude.com/docs/en/agents-and-tools/mcp-tunnels/claude-enterprise/check-a-tunnel#print-the-ca-fingerprint) of each install of the tunnel, including stopped ones and any that share a cluster or host. Use each install’s own name and cluster context on Helm or its own deployment directory on Docker Compose. An added host uses its first host’s CA.
  </Step>

  <Step title="Add an old CA that is still served">
    The proxy can use an old CA that the fingerprint command doesn’t print. Add the old fingerprint from your records in either of these cases:

    * A CA replacement failed or isn’t finished, or a CA was lost, and a proxy, including one on an added host, might still serve the old server certificate.
    * An install that has ever connected to this tunnel prints either nothing or a fingerprint that an Owner doesn’t find under **Certificates**.

    If you went back to the old CA, and a proxy, including one on an added host, might still serve a certificate from the new one, add the new CA’s fingerprint. Alternatively, first finish going back to the old CA on each host.

    If a case applies and you have no record, revoke nothing and contact your Anthropic account team.
  </Step>

  <Step title="Compare and revoke">
    <Warning>
      When a CA is revoked, requests fail immediately on any install that still uses it, until an Owner adds it again or you replace it.
    </Warning>

    Revoke a CA only when no replacement is under way and each install passes a [tool call test](https://platform.claude.com/docs/en/agents-and-tools/mcp-tunnels/claude-enterprise/check-a-tunnel#test-the-tunnel-with-a-tool-call) on the CA that stays. If an install’s CA is revoked or expired, or the install serves no requests, it needs no test, but its CA stays on your list. A replacement that stopped at the [limit of two CAs](https://platform.claude.com/docs/en/agents-and-tools/mcp-tunnels/claude-enterprise/limits#tunnel-limits) isn’t under way.

    Have an Owner compare your list with the CAs under **Certificates** that aren’t revoked:

    * **A CA isn’t on your list:** The Owner revokes it.
    * **Every CA is on your list:** Revoke nothing.

    To make room when every CA is on your list, [remove a cluster or host](https://platform.claude.com/docs/en/agents-and-tools/mcp-tunnels/claude-enterprise/several-installs#remove-one-cluster-or-host) whose CA no other install shares. If none fits, or the tunnel has only one install, contact your Anthropic account team.
  </Step>
</Steps>
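
The comparison in the last step is a set difference: the CAs that aren’t revoked, minus the CAs on your list. A minimal sketch follows, assuming that you keep each list in a text file with one hexadecimal fingerprint per line and that both lists use the same hash. The function name `unused_cas` and the file names are hypothetical.

```bash
# Hypothetical helper.
# $1: file with your list of CAs in use
# $2: file with the CAs under Certificates that aren't revoked
unused_cas() {
  # An empty list would make every CA look unused, so stop instead.
  if ! grep -q '[0-9A-Fa-f]' "$1"; then
    echo 'The list of CAs in use is empty. Revoke nothing.' >&2
    return 1
  fi

  # Assumption: one fingerprint per line. Colons, whitespace, and case are ignored.
  awk '
    { gsub(/[: \t\r]/, ""); $0 = tolower($0) }
    $0 == "" { next }
    NR == FNR { used[$0] = 1; next }
    !($0 in used)
  ' "$1" "$2"
}
```

For example, `unused_cas in-use.txt not-revoked.txt` prints each fingerprint that is missing from your list, in lowercase without colons. If it prints nothing, revoke nothing.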

If nobody can account for a CA under **Certificates**, also [respond to a compromised tunnel](https://platform.claude.com/docs/en/agents-and-tools/mcp-tunnels/claude-enterprise/respond-to-a-compromise), even if the Owner revoked it. A single entry for a CA that an install lost counts as accounted for, unless its key might have been exposed.

## Switch to a CA that setup added

If the install worked before and an Owner finds that setup added a new CA under **Certificates**, the stored CA was lost. The commands need OpenSSL 3. Switch to the new CA in the cluster or on the [first host](https://platform.claude.com/docs/en/agents-and-tools/mcp-tunnels/claude-enterprise/several-installs#first-host):

<Steps>
  <Step title="Serve the new certificate">
    Check that the stored CA signed the stored server certificate. Continue only if the check prints `OK`. Otherwise, revoke nothing.

    <Tabs>
      <Tab title="Helm">
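        The first command overwrites any `ca.crt` in the current directory. The second runs the check and, only if it passes, restarts the deployment and waits for the rollout.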

        ```bash
        kubectl -n mcp-tunnel get secret mcp-tunnel -o jsonpath='{.data.ca\.crt}' | base64 -d > ca.crt
        kubectl -n mcp-tunnel get secret mcp-tunnel -o jsonpath='{.data.tls\.crt}' | base64 -d |
          openssl verify -no-CApath -no-CAstore -CAfile ca.crt &&
          kubectl -n mcp-tunnel rollout restart deployment/mcp-tunnel &&
          kubectl -n mcp-tunnel rollout status deployment/mcp-tunnel
        ```
      </Tab>

      <Tab title="Docker Compose">
        Run the check.

        ```bash
        sudo openssl verify -no-CApath -no-CAstore -CAfile data/ca.crt data/tls.crt
        ```

        From the deployment directory, rerun `docker compose logs --since 1h mcp-proxy` until it shows `TLS certificate reloaded` with a time after setup ran. If that line is missing after 2 minutes, [create the proxy and tunnel client containers again](https://platform.claude.com/docs/en/agents-and-tools/mcp-tunnels/claude-enterprise/apply-a-change#apply-a-change) instead.

        If you added hosts, [copy the new certificate to each one](https://platform.claude.com/docs/en/agents-and-tools/mcp-tunnels/claude-enterprise/several-installs#copy-a-new-certificate).
      </Tab>
    </Tabs>
  </Step>

  <Step title="Check the new CA">
    [Print the CA fingerprint](https://platform.claude.com/docs/en/agents-and-tools/mcp-tunnels/claude-enterprise/check-a-tunnel#print-the-ca-fingerprint), and have an Owner compare it with the CA that setup added. If they don’t match, revoke nothing, and [replace the CA that setup created](https://platform.claude.com/docs/en/agents-and-tools/mcp-tunnels/claude-enterprise/replace-the-ca#replace-the-ca-that-setup-created).

    Otherwise, wait until no old pod is left (Helm) and each added host has the new server certificate (Docker Compose). Then, [test the tunnel with a tool call](https://platform.claude.com/docs/en/agents-and-tools/mcp-tunnels/claude-enterprise/check-a-tunnel#test-the-tunnel-with-a-tool-call).
  </Step>

  <Step title="Revoke the old CA and the setup token">
    When the test passes, follow [Revoke an unused certificate](https://platform.claude.com/docs/en/agents-and-tools/mcp-tunnels/claude-enterprise/repairs#revoke-an-unused-certificate), where the old CA is the one missing from your list.

    Under **Setup tokens**, have an Owner revoke each setup token that you got for this install and that isn’t already revoked. On Helm, delete any `tunnel-setup` Secret.
  </Step>
</Steps>
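
On Docker Compose, the check and the wait in the first step can be sketched as one polling loop. Instead of `--since 1h`, it passes the time that setup ran to `--since`, so an older reload message doesn’t count. The function name `wait_for_reload`, the 10-second interval, and the example timestamp are assumptions.

```bash
# Hypothetical helper: run it from the deployment directory on the first host.
# $1: UTC time that setup ran, such as 2025-01-06T10:00:00Z (example value)
wait_for_reload() {
  # Stop unless the stored CA signed the stored server certificate.
  sudo openssl verify -no-CApath -no-CAstore -CAfile data/ca.crt data/tls.crt || return 1

  # Assumption: 12 tries, 10 seconds apart, cover about 2 minutes.
  tries=0
  while [ "$tries" -lt 12 ]; do
    if docker compose logs --since "$1" mcp-proxy | grep -q 'TLS certificate reloaded'; then
      echo 'The proxy reloaded its certificate'
      return 0
    fi
    tries=$((tries + 1))
    sleep 10
  done

  echo 'No reload seen. Create the containers again.' >&2
  return 1
}
```

The function covers the first host only, so added hosts still need the new certificate copied to them.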

## More on MCP tunnels

<CardGroup cols={2}>
  <Card title="How MCP tunnels work" icon="link" href="https://platform.claude.com/docs/en/agents-and-tools/mcp-tunnels/claude-enterprise/overview">
    Get access and follow a request’s path.
  </Card>

  <Card title="Set up with Helm" icon="rocket" href="https://platform.claude.com/docs/en/agents-and-tools/mcp-tunnels/claude-enterprise/setup">
    Deploy on Kubernetes and test a tool call.
  </Card>

  <Card title="Set up with Docker Compose" icon="rocket" href="https://platform.claude.com/docs/en/agents-and-tools/mcp-tunnels/claude-enterprise/setup-docker-compose">
    Deploy on a Linux host and test a tool call.
  </Card>

  <Card title="Expiry and renewal" icon="clock" href="https://platform.claude.com/docs/en/agents-and-tools/mcp-tunnels/claude-enterprise/maintain">
    Track when tokens and certificates expire.
  </Card>

  <Card title="Migration" icon="code" href="https://platform.claude.com/docs/en/agents-and-tools/mcp-tunnels/claude-enterprise/migration">
    Upgrade a release or leave research preview.
  </Card>

  <Card title="Troubleshooting" icon="tool" href="https://platform.claude.com/docs/en/agents-and-tools/mcp-tunnels/claude-enterprise/troubleshooting">
    Match a symptom or an error to its fix.
  </Card>
</CardGroup>

## More reference

<CardGroup cols={2}>
  <Card title="Configuration" icon="settings" href="https://platform.claude.com/docs/en/agents-and-tools/mcp-tunnels/claude-enterprise/configuration">
    Proxy settings and chart values.
  </Card>

  <Card title="Network requirements" icon="link" href="https://platform.claude.com/docs/en/agents-and-tools/mcp-tunnels/claude-enterprise/network-requirements">
    Hostnames, ports, and forward proxy settings.
  </Card>

  <Card title="Limits and credentials" icon="list" href="https://platform.claude.com/docs/en/agents-and-tools/mcp-tunnels/claude-enterprise/limits">
    Credential lifetimes and maximums.
  </Card>

  <Card title="Security model" icon="shield" href="https://platform.claude.com/docs/en/agents-and-tools/mcp-tunnels/claude-enterprise/security">
    What a tunnel protects and what remains.
  </Card>

  <Card title="Releases" icon="list" href="https://platform.claude.com/docs/en/agents-and-tools/mcp-tunnels/claude-enterprise/releases">
    Versions and digests.
  </Card>

  <Card title="Wrong domain or ID" icon="tool" href="https://platform.claude.com/docs/en/agents-and-tools/mcp-tunnels/claude-enterprise/correct-a-domain-or-id">
    Correct the value that setup stored.
  </Card>
</CardGroup>