---
title: MCP tunnel stack configuration in Claude Enterprise
url: https://platform.claude.com/docs/en/agents-and-tools/mcp-tunnels/claude-enterprise/configuration
description: Proxy settings, Helm chart values, upgrade options, registries and images, install names, and Argo CD behavior for the tunnel stack.
---

After you edit a setting on a running install of the [tunnel stack](https://platform.claude.com/docs/en/agents-and-tools/mcp-tunnels/claude-enterprise/overview#how-it-works), [apply the change](https://platform.claude.com/docs/en/agents-and-tools/mcp-tunnels/claude-enterprise/apply-a-change#apply-a-change). If you deploy with Argo CD or `kubectl apply`, follow the Helm instructions unless a section or tab names your tool.

If you already have a research preview tunnel in claude.ai, first read [Upgrading from research preview](https://platform.claude.com/docs/en/agents-and-tools/mcp-tunnels/claude-enterprise/migration#upgrading-from-research-preview). You can recognize a research preview tunnel by its page, which shows a **Beta** badge or **Beta token**, or has no **Connect tokens** section.

## Proxy settings

These fields configure `mcp-proxy`, not a [forward proxy](https://platform.claude.com/docs/en/agents-and-tools/mcp-tunnels/claude-enterprise/forward-proxy). Only `routes` is required. A dot in a field name marks a nested key. The proxy doesn’t start if its configuration contains an unrecognized key.

| Field | Default | Description |
| ----- | ----- | ----- |
| `routes` | None | A map from route name to `scheme://host:port` with no path |
| `upstream.allowed_ips` | `10.0.0.0/8`, `172.16.0.0/12`, `192.168.0.0/16` | The IPv4 addresses or ranges that the proxy can connect to. A list that you set replaces the whole default list. |
| `upstream.tls.ca_file` | None | The path of a CA bundle that verifies `https://` routes |
| `upstream.tls.include_system_cas` | `false` | For `https://` routes, whether the proxy trusts public CAs and any CA that you added to the image |
| `log_level` | `info` | `debug`, `info`, `warn`, or `error` |
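
The following minimal sketch shows how the dotted field names nest in a Docker Compose configuration. The route names and hosts are hypothetical, and the sketch assumes that both hosts resolve to addresses in the default `upstream.allowed_ips` ranges.

```yaml config/mcp-proxy.yaml
routes:
  # Hypothetical names and hosts, in the form scheme://host:port with no path
  docs: http://docs-mcp.example.com:8080
  tickets: https://tickets-mcp.example.com:8443
upstream:
  tls:
    # upstream.tls.include_system_cas: assumes a public CA signed the https:// route's certificate
    include_system_cas: true
log_level: info
```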

An `https://` route needs either `include_system_cas: true` or a `ca_file`. If you use `ca_file`, mount the bundle in the proxy’s container.

| Deployment | Where to set the fields | How to mount the bundle |
| ----- | ----- | ----- |
| Helm | Under `gateway.config` in `values.yaml` | `gateway.extraVolumes` and `gateway.extraVolumeMounts` |
| Docker Compose | In `config/mcp-proxy.yaml` | A read-only bind mount on the `mcp-proxy` service |
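
As a sketch, a Helm install might mount a private CA bundle as follows. The route, the `upstream-ca` ConfigMap (with a `ca.crt` key), and the mount path are hypothetical. The sketch also assumes that `extraVolumes` and `extraVolumeMounts` accept standard Kubernetes volume and volume mount entries, which you can check with `helm show values`.

```yaml values.yaml
gateway:
  config:
    routes:
      tickets: https://tickets-mcp.example.com:8443   # hypothetical route
    upstream:
      tls:
        ca_file: /etc/upstream-ca/ca.crt   # mountPath plus the ConfigMap key
  # Assumption: standard Kubernetes volume and volumeMount entries
  extraVolumes:
    - name: upstream-ca
      configMap:
        name: upstream-ca   # hypothetical ConfigMap that holds ca.crt
  extraVolumeMounts:
    - name: upstream-ca
      mountPath: /etc/upstream-ca
      readOnly: true
```

On Docker Compose, the equivalent is one more entry in the service’s `volumes` list, with `ca_file` set to the same container path. Both paths are hypothetical.

```yaml docker-compose.yaml
services:
  mcp-proxy:
    volumes:
      # Add to the existing entries. The :ro suffix makes the bind mount read-only.
      - ./config/upstream-ca.crt:/etc/upstream-ca/ca.crt:ro   # hypothetical paths
```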

### Allow another address range

If the proxy logs [`IP validation failed`](https://platform.claude.com/docs/en/agents-and-tools/mcp-tunnels/claude-enterprise/troubleshooting#proxy-logs-ip-validation-failed) for an MCP server, allow the address only if it’s legitimate, such as one in a Kubernetes Service range outside RFC 1918.

<Warning>
  IP validation is the proxy’s protection against server-side request forgery, and `0.0.0.0/0` or `disable_ip_validation` removes it.
</Warning>

Keep IP validation on, and allow the address in `upstream.allowed_ips`:

<Steps>
  <Step title="List the ranges">
    List the narrowest range that covers the address. Also list each private range that your other servers use, such as `10.0.0.0/8`, because the list replaces the default ranges.

    ```yaml
    upstream:
      allowed_ips:
        - 10.0.0.0/8
        - 100.64.12.0/22   # example: a cluster Service range outside RFC 1918
    ```
  </Step>

  <Step title="Add the lines to your configuration">
    Merge the lines without adding a second `upstream` key:

    * **Helm:** Indented under `gateway.config` in `values.yaml`
    * **Docker Compose:** At the top level of `config/mcp-proxy.yaml`
  </Step>

  <Step title="Put the ranges in use">
    [Apply the change](https://platform.claude.com/docs/en/agents-and-tools/mcp-tunnels/claude-enterprise/apply-a-change#apply-a-change).
  </Step>
</Steps>
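
For example, if your Helm values already set `upstream.tls`, the merged result might look like this sketch. The existing `tls` setting is an assumption, included only to show that both settings share one `upstream` key.

```yaml values.yaml
gateway:
  config:
    upstream:   # one upstream key holds both settings
      tls:
        include_system_cas: true   # assumption: a setting that you already had
      allowed_ips:
        - 10.0.0.0/8       # a default range that other servers still use
        - 100.64.12.0/22   # example: a cluster Service range outside RFC 1918
```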

## Helm chart values

To list all values, run `helm show values` with the chart address from [Install the chart](https://platform.claude.com/docs/en/agents-and-tools/mcp-tunnels/claude-enterprise/setup#install-the-chart). Don’t repeat a key in `values.yaml`, because Helm keeps only the key’s last block and gives no warning.
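
For example, settings that belong to `gateway` go under a single `gateway` key, as in this sketch with illustrative values. A second top-level `gateway` key later in the file would silently discard this block.

```yaml values.yaml
gateway:   # appears once in the file
  config:
    log_level: debug   # illustrative value
  drainSeconds: 90     # illustrative value, added here instead of under a second gateway key
```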

| Case | Values |
| ----- | ----- |
| Tainted nodes | `tolerations` and, to keep the pods on those nodes, `nodeSelector` |
| Limited or default-deny egress | [Egress policy](https://platform.claude.com/docs/en/agents-and-tools/mcp-tunnels/claude-enterprise/configuration#egress-policy) |
| Your own registry | [Private registry](https://platform.claude.com/docs/en/agents-and-tools/mcp-tunnels/claude-enterprise/configuration#use-your-own-registry) |
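
For tainted nodes, the values might look like this sketch. The `dedicated=mcp` taint and the matching node label are hypothetical, and the sketch assumes that both values are top-level keys in the standard Kubernetes format.

```yaml values.yaml
# Assumption: nodes have the taint dedicated=mcp:NoSchedule and the label dedicated=mcp
tolerations:
  - key: dedicated
    operator: Equal
    value: mcp
    effect: NoSchedule   # allows the pods onto the tainted nodes
nodeSelector:
  dedicated: mcp         # keeps the pods on those nodes
```

A toleration only permits scheduling on the tainted nodes. Without `nodeSelector`, the pods can still run on other nodes.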

### Egress policy

To limit the tunnel pods’ egress, set `networkPolicy.egress.enabled: true`. An empty `networkPolicy.egress.mcpServers` list allows connections to all pods in the release’s namespace. Adding the first entry removes that default, so list each server that you route to, including those in that namespace. The policy takes effect only if your network plugin enforces NetworkPolicy.
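
A minimal sketch, assuming that every MCP server runs in the release’s namespace:

```yaml values.yaml
networkPolicy:
  egress:
    enabled: true
    # Assumption: all servers are in this namespace, so the empty-list default covers them
    mcpServers: []
```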

The sample in [Set the forward proxy’s address](https://platform.claude.com/docs/en/agents-and-tools/mcp-tunnels/claude-enterprise/forward-proxy#set-the-address) shows `mcpServers` entries. Copy its other values only behind a forward proxy.

If the cluster denies egress by default, also write your own rules for the chart’s other pods. Select them by their `app.kubernetes.io/component` label:

| Label | Connections to allow |
| ----- | ----- |
| `setup` | DNS, the Kubernetes API server, and either `api.anthropic.com` on port 443 or your forward proxy |
| `cert-renew` | DNS and the Kubernetes API server |
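
As a sketch, a standard NetworkPolicy for the `cert-renew` pods might look like this. The policy name and the API server address and port are hypothetical. The sketch also assumes that the release’s namespace is `mcp-tunnel` and that cluster DNS runs in `kube-system` with the label `k8s-app: kube-dns`.

```yaml
apiVersion: networking.k8s.io/v1
kind: NetworkPolicy
metadata:
  name: cert-renew-egress   # hypothetical name
  namespace: mcp-tunnel     # assumption: the release's namespace
spec:
  podSelector:
    matchLabels:
      app.kubernetes.io/component: cert-renew
  policyTypes:
    - Egress
  egress:
    # DNS. Assumption: cluster DNS pods are in kube-system with this label.
    - to:
        - namespaceSelector:
            matchLabels:
              kubernetes.io/metadata.name: kube-system
          podSelector:
            matchLabels:
              k8s-app: kube-dns
      ports:
        - protocol: UDP
          port: 53
        - protocol: TCP
          port: 53
    # Kubernetes API server. Hypothetical address and port: use your cluster's endpoint.
    - to:
        - ipBlock:
            cidr: 10.0.0.10/32
      ports:
        - protocol: TCP
          port: 6443
```

A standard NetworkPolicy matches addresses and labels, not hostnames. A rule for the `setup` pods therefore can’t name `api.anthropic.com` directly unless your network plugin offers hostname-based policies.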

## Helm upgrade options

`gateway.drainSeconds` sets how long a stopping tunnel client waits for open calls to finish: 60 seconds by default, 300 at most.
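
For example, if your tool calls can run longer than the default, you might raise the value under the existing `gateway` key. The value `120` is only an illustration.

```yaml values.yaml
gateway:
  drainSeconds: 120   # illustrative value; the default is 60 and the maximum is 300
```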

If you lost the chart digest, look up the installed version and its digest in [MCP tunnel releases](https://platform.claude.com/docs/en/agents-and-tools/mcp-tunnels/claude-enterprise/releases), or [upgrade to a new release](https://platform.claude.com/docs/en/agents-and-tools/mcp-tunnels/claude-enterprise/migration#upgrade-to-a-new-release).

### Rollout strategy at the tunnel client limit

If you must run at the [tunnel client limit](https://platform.claude.com/docs/en/agents-and-tools/mcp-tunnels/claude-enterprise/limits#tunnel-limits) on Helm, use a strategy that stops an old pod before it starts a new one.

<Warning>
  With this strategy and one replica, the cluster has no tunnel connection during a rollout, and the connection stays down if the new pod can’t connect.
</Warning>

Add `strategy` under the existing `gateway` key, and [apply the change](https://platform.claude.com/docs/en/agents-and-tools/mcp-tunnels/claude-enterprise/apply-a-change#apply-a-change).

```yaml values.yaml
gateway:
  strategy:
    type: RollingUpdate
    # maxSurge: 0 starts no extra pod; maxUnavailable: 1 lets one old pod stop first
    rollingUpdate: {maxSurge: 0, maxUnavailable: 1}
```

## Private registry

To run the tunnel stack from your own registry, follow these steps:

<Steps>
  <Step title="Verify before you copy">
    [Verify the release](https://platform.claude.com/docs/en/agents-and-tools/mcp-tunnels/claude-enterprise/setup#verify-the-release) at the public addresses.
  </Step>

  <Step title="Copy the release">
    Copy the release by digest with a tool that keeps the digest, such as `crane copy`.
  </Step>

  <Step title="Use the copies">
    Point your deployment at the copies:

    * **Docker Compose:** Set `PROXY_IMAGE` and `TUNNEL_CLIENT_IMAGE` in `.env`.
    * **Helm:** List your pull Secret under `imagePullSecrets`. Under `gateway.image` and `tunnel.client.image`, set only `repository`, so that the chart’s digests apply. For images that you [built for a forward proxy](https://platform.claude.com/docs/en/agents-and-tools/mcp-tunnels/claude-enterprise/forward-proxy#add-the-ca-to-the-images), also set `digest`.
  </Step>
</Steps>
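
On Helm, the image values for the last step might look like this sketch. The registry paths are hypothetical. Also list your pull Secret under `imagePullSecrets`.

```yaml values.yaml
gateway:
  image:
    # No digest here, so the chart's digest applies
    repository: registry.example.com/mcp/proxy   # hypothetical path
tunnel:
  client:
    image:
      repository: registry.example.com/mcp/tunnel-client   # hypothetical path
```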

Copy the new images before each upgrade.

## Keep forward proxy images current

If you built images for a forward proxy, repeat only the five steps in [Add the forward proxy’s CA to the images](https://platform.claude.com/docs/en/agents-and-tools/mcp-tunnels/claude-enterprise/forward-proxy#add-the-ca-to-the-images), including pinning the digests, at these times:

* **Before each upgrade:** Build on the new release, because an upgrade keeps the digests that you pinned.
* **Before the forward proxy’s CA changes:** Put both the old and the new certificate in `forward-proxy-ca.crt`. This is the only time that the file holds two CAs. After you pin the digests, [apply the change](https://platform.claude.com/docs/en/agents-and-tools/mcp-tunnels/claude-enterprise/apply-a-change#apply-a-change).
* **After the forward proxy’s CA changes:** Build, pin, and apply again with only the new certificate.
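
On Helm, these are the values that each rebuild changes, shown as a sketch. The registry paths are hypothetical, the digests are placeholders, and each digest starts with `sha256:`.

```yaml values.yaml
gateway:
  image:
    repository: registry.example.com/mcp/proxy   # hypothetical path
    digest: "sha256:<proxy-image-digest>"        # placeholder
tunnel:
  client:
    image:
      repository: registry.example.com/mcp/tunnel-client   # hypothetical path
      digest: "sha256:<client-image-digest>"               # placeholder
```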

## Install names

If an existing install is named `mcp-tunnel`, leave it alone, because reusing its name can replace the running stack. Give the new install a name such as `mcp-tunnel-3`.

Keep `mcp-tunnel` in a Helm release name. Otherwise, the Deployment, Secret, and Job names start with `<release-name>-mcp-tunnel`, and these pages’ commands don’t find them.

For the new install only, use its name in place of `mcp-tunnel` in each step and command (in setup and later):

* **Helm:** Use it for the release and the namespace. The certificates’ Secret takes the same name. Work in a new directory, so that the existing install keeps its `values.yaml` and `rendered.yaml`.
* **Argo CD:** Use it for the Application and its namespace.
* **Docker Compose:** Use it for the deployment directory, which holds `docker-compose.yaml`, because Compose names a project after its directory.
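
On Argo CD, the name-related fields of the new Application might look like this sketch. It omits `project` and `source`, and it assumes that Argo CD runs in the `argocd` namespace and deploys to its own cluster.

```yaml
apiVersion: argoproj.io/v1alpha1
kind: Application
metadata:
  name: mcp-tunnel-3   # the new install's name
  namespace: argocd    # assumption: the namespace where Argo CD runs
spec:
  # project and source are omitted from this sketch
  destination:
    server: https://kubernetes.default.svc   # assumption: the cluster that runs Argo CD
    namespace: mcp-tunnel-3                  # the same name as the Application
```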

## Setup runs on Argo CD

Each full sync runs the setup component, unless `setup.skip` is `true` or you use your own server certificate. The component stores the certificates in a Secret with the Application’s name.

Later syncs depend on [who creates the certificates](https://platform.claude.com/docs/en/agents-and-tools/mcp-tunnels/claude-enterprise/certificates#choose-who-creates-the-certificates):

* **Setup token:** After its first successful run, the component makes no API call, so syncs work without the token.
* **Your own CA:** Keep the CA’s Secret out of the Application’s manifests, where a prune or cascading delete could remove it. After the first sync, set `setup.skip: true` in your chart values, and sync again. The component can’t check your CA or domain against the tunnel. As a result, a run after a change to the CA’s Secret or `tunnel.domain` can give running pods a certificate that the tunnel doesn’t trust.

With your own CA, run one full sync with `setup.skip: false` in each of these cases, then set it back to `true`:

* A new CA (at the sync in [Replace your own CA](https://platform.claude.com/docs/en/agents-and-tools/mcp-tunnels/claude-enterprise/replace-the-ca#replace-your-own-ca))
* A new cluster
* The loss of the Secret that the component created
* A new tunnel ID or domain (at the sync that corrects a [wrong MCP tunnel domain or ID](https://platform.claude.com/docs/en/agents-and-tools/mcp-tunnels/claude-enterprise/correct-a-domain-or-id#correct-a-wrong-tunnel-domain-or-id))
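
A minimal sketch of the steady-state setting with your own CA, with your chart values under `helm.valuesObject` in the `source` block:

```yaml
source:
  helm:
    valuesObject:
      setup:
        # Steady state after the first sync. Set to false for one full sync
        # in the listed cases, then set it back to true.
        skip: true
```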

## More on MCP tunnels

<CardGroup cols={2}>
  <Card title="How MCP tunnels work" icon="link" href="https://platform.claude.com/docs/en/agents-and-tools/mcp-tunnels/claude-enterprise/overview">
    Get access and follow a request’s path.
  </Card>

  <Card title="Set up with Helm" icon="rocket" href="https://platform.claude.com/docs/en/agents-and-tools/mcp-tunnels/claude-enterprise/setup">
    Deploy on Kubernetes and test a tool call.
  </Card>

  <Card title="Set up with Docker Compose" icon="rocket" href="https://platform.claude.com/docs/en/agents-and-tools/mcp-tunnels/claude-enterprise/setup-docker-compose">
    Deploy on a Linux host and test a tool call.
  </Card>

  <Card title="Expiry and renewal" icon="clock" href="https://platform.claude.com/docs/en/agents-and-tools/mcp-tunnels/claude-enterprise/maintain">
    Track when tokens and certificates expire.
  </Card>

  <Card title="Migration" icon="code" href="https://platform.claude.com/docs/en/agents-and-tools/mcp-tunnels/claude-enterprise/migration">
    Upgrade a release or leave research preview.
  </Card>

  <Card title="Troubleshooting" icon="tool" href="https://platform.claude.com/docs/en/agents-and-tools/mcp-tunnels/claude-enterprise/troubleshooting">
    Match a symptom or an error to its fix.
  </Card>
</CardGroup>

## More reference

<CardGroup cols={2}>
  <Card title="Network requirements" icon="link" href="https://platform.claude.com/docs/en/agents-and-tools/mcp-tunnels/claude-enterprise/network-requirements">
    Hostnames, ports, and forward proxy settings.
  </Card>

  <Card title="Limits and credentials" icon="list" href="https://platform.claude.com/docs/en/agents-and-tools/mcp-tunnels/claude-enterprise/limits">
    Credential lifetimes and maximums.
  </Card>

  <Card title="Security model" icon="shield" href="https://platform.claude.com/docs/en/agents-and-tools/mcp-tunnels/claude-enterprise/security">
    What a tunnel protects and what remains.
  </Card>

  <Card title="Setup repairs" icon="tool" href="https://platform.claude.com/docs/en/agents-and-tools/mcp-tunnels/claude-enterprise/repairs">
    Run setup again or revoke an unused CA.
  </Card>

  <Card title="Releases" icon="list" href="https://platform.claude.com/docs/en/agents-and-tools/mcp-tunnels/claude-enterprise/releases">
    Versions and digests.
  </Card>

  <Card title="Wrong domain or ID" icon="tool" href="https://platform.claude.com/docs/en/agents-and-tools/mcp-tunnels/claude-enterprise/correct-a-domain-or-id">
    Correct the value that setup stored.
  </Card>
</CardGroup>