---
title: Wrong MCP tunnel domain or ID in Claude Enterprise
url: https://platform.claude.com/docs/en/agents-and-tools/mcp-tunnels/claude-enterprise/correct-a-domain-or-id
description: Steps to correct a tunnel domain or ID that setup stored.
---

The setup component stores the tunnel domain and ID the first time it runs, and it can’t check whether the domain is correct. When a troubleshooting fix sends you here, follow these steps in order.

For a research preview tunnel in claude.ai (its page shows a **Beta** badge or **Beta token**, or has no **Connect tokens** section), these instructions apply only on release 3.0.0 or later. On an earlier release, follow [Upgrading from research preview](https://platform.claude.com/docs/en/agents-and-tools/mcp-tunnels/claude-enterprise/migration#upgrading-from-research-preview) or contact your Anthropic account team.

For steps that need an Owner (a user with the Owner or Primary Owner role), the Owner opens the tunnel’s page from [**Organization settings > Tunnels**](https://claude.ai/admin-settings/tunnels) in claude.ai.

Unless a step says otherwise, these rules apply:

* **Helm:** Commands use `values.yaml` and the name `mcp-tunnel`.
* **Docker Compose:** Commands run in the install’s deployment directory.
* **An install with [another install name](https://platform.claude.com/docs/en/agents-and-tools/mcp-tunnels/claude-enterprise/configuration#use-another-name):** Use that name in place of `mcp-tunnel` in every step and command for that install, including on linked pages.
* **Argo CD or `kubectl apply` (including Kustomize):** Follow the Helm instructions wherever your tool has none of its own.

## Edit the value

With Argo CD, turn off automated sync first, because it deploys each edit immediately. Also record the current value of `setup.skip`, and then set it to `false`.
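
One way to turn off automated sync is the `argocd` CLI. This minimal sketch assumes that the Application is named `mcp-tunnel`, that you’re logged in to the CLI, and that no parent Application or Git source resets the sync policy. The function name `pause_auto_sync` and the backup file name are hypothetical.

```bash
# Hypothetical helper. Assumption: the Argo CD Application is named mcp-tunnel.
pause_auto_sync() {
  app="${1:-mcp-tunnel}"
  # Save the Application, including its sync policy, so you can restore it later.
  argocd app get "$app" -o yaml > "argocd-$app-before.yaml" || return 1
  # Switch to manual sync so that edits stay undeployed until you start a sync.
  argocd app set "$app" --sync-policy none
}
```

Run `pause_auto_sync`, or pass the Application’s name if it differs. The function doesn’t change `setup.skip`, so edit that value wherever you keep your values.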

Then, have an Owner read the domain and ID on the correct tunnel’s page. Edit each wrong value, but don’t deploy the change yet:

* **Helm:** `tunnel.domain` or `tunnel.id` in your values
* **Docker Compose:** `TUNNEL_DOMAIN` or `TUNNEL_ID` in the [first host](https://platform.claude.com/docs/en/agents-and-tools/mcp-tunnels/claude-enterprise/several-installs#first-host)’s `.env`
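
On Docker Compose, the edit can be sketched as a small function that prints the old line before it replaces it, so that you keep a record of the wrong value. It assumes GNU `sed`, plain `KEY=value` lines in `.env`, and a value with no `|`, `&`, or backslash. The name `set_env_value` is hypothetical.

```bash
# Hypothetical helper. Assumptions: GNU sed, and KEY=value lines in ./.env.
set_env_value() {
  key="$1"
  value="$2"
  # Print the current line, and stop if the key is missing.
  grep "^${key}=" .env || { echo "No $key in .env" >&2; return 1; }
  # Replace only the line that sets this key.
  sed -i "s|^${key}=.*|${key}=${value}|" .env
}
```

For example, run `set_env_value TUNNEL_DOMAIN <correct-domain>` from the deployment directory. The function edits only the file and doesn’t restart any container.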

## Get credentials for the correct tunnel

If only the domain was wrong, skip to [Deploy the correct value](https://platform.claude.com/docs/en/agents-and-tools/mcp-tunnels/claude-enterprise/correct-a-domain-or-id#deploy-the-correct-value). Also skip to that section if all of these are true:

* This install’s connect token is on the correct tunnel’s page.
* This install’s [certificate authority (CA) fingerprint](https://platform.claude.com/docs/en/agents-and-tools/mcp-tunnels/claude-enterprise/check-a-tunnel#print-the-ca-fingerprint) is on that page and isn’t revoked.
* Setup never succeeded with another tunnel’s setup token.

### Store a connect token

Skip this section if the connect token is already on the correct tunnel’s page. Otherwise, ask an Owner for a connect token from that page. On an added host, don’t follow this section until a later step links to it.

<Tabs>
  <Tab title="Helm">
    <Steps>
      <Step title="Record the old Secret’s name">
        Record the current value of `tunnel.connectTokenSecret`. It names the old Secret, which you delete after you deploy the correct value.
      </Step>

      <Step title="Create the new Secret">
        Store the new connect token in a new Secret.

        ```bash
        (
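          # Read the token without echoing it to the terminal.
          printf 'Connect token: '; read -rs TOKEN; echo
          # Create a timestamped Secret, but only if the token isn't empty.
          [ -n "$TOKEN" ] && printf %s "$TOKEN" |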
            kubectl -n mcp-tunnel create secret generic "tunnel-connect-$(date +%Y%m%d%H%M)" \
              --from-file=connect-token=/dev/stdin
        )
        ```

        `kubectl` prints the new Secret’s name.
      </Step>

      <Step title="Switch to the new Secret">
        Set `tunnel.connectTokenSecret` to the new name.
      </Step>
    </Steps>
  </Tab>

  <Tab title="Docker Compose">
    From the deployment directory, store the connect token in `data/connect-token`.

    ```bash
    (
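      # Authenticate sudo first, then read the token without echoing it.
      sudo -v && printf 'Connect token: ' && read -rs TOKEN; echo
      # Write the file read-only for UID and GID 65532, but only if the token isn't empty.
      [ -n "$TOKEN" ] && printf %s "$TOKEN" |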
        sudo install -m 0400 -o 65532 -g 65532 /dev/stdin data/connect-token &&
        sudo ls -l data/connect-token
    )
    ```

    The listing shows the current time and a size above zero.
  </Tab>
</Tabs>
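
On Helm, recording the old name and switching to the new one can be sketched as a single function. It assumes that `values.yaml` sets `connectTokenSecret` once, on its own line under `tunnel`. The name `switch_connect_secret` is hypothetical.

```bash
# Hypothetical helper. Assumption: one "connectTokenSecret:" line in ./values.yaml.
switch_connect_secret() {
  new="$1"
  # Read the current name, and drop any surrounding quotes.
  old=$(awk '$1 == "connectTokenSecret:" { print $2 }' values.yaml | tr -d "\"'")
  if [ -z "$new" ] || [ -z "$old" ]; then
    echo "Need a new name and an existing connectTokenSecret value" >&2
    return 1
  fi
  # Keep the indentation, replace the value, and leave a values.yaml.bak copy.
  sed -i.bak "s|^\( *connectTokenSecret:\).*|\1 ${new}|" values.yaml || return 1
  echo "Old Secret: $old"
}
```

Pass the name that `kubectl` printed, without the `secret/` prefix, and keep the old name that the function prints.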

### Let the correct tunnel trust your CA

Follow only the steps for your CA.

#### With your own CA or server certificate

If you [supplied the CA or the server certificate](https://platform.claude.com/docs/en/agents-and-tools/mcp-tunnels/claude-enterprise/certificates), have an Owner look for the CA on the correct tunnel’s page:

* **The CA is revoked there:** Don’t add it. [Replace the revoked CA](https://platform.claude.com/docs/en/agents-and-tools/mcp-tunnels/claude-enterprise/replace-the-ca#if-the-ca-was-revoked), and use the old fingerprint in steps 2 and 3 of [Revoke the unused credentials](https://platform.claude.com/docs/en/agents-and-tools/mcp-tunnels/claude-enterprise/correct-a-domain-or-id#revoke-the-unused-credentials).
* **The CA isn’t there:** Ask the Owner to [add the CA](https://platform.claude.com/docs/en/agents-and-tools/mcp-tunnels/claude-enterprise/manage-your-certificates#add-a-ca-to-the-tunnel).

Then, [deploy the correct value](https://platform.claude.com/docs/en/agents-and-tools/mcp-tunnels/claude-enterprise/correct-a-domain-or-id#deploy-the-correct-value).

#### With a CA that setup created

If setup created the CA, the correct tunnel needs room for it under the [tunnel maximums](https://platform.claude.com/docs/en/agents-and-tools/mcp-tunnels/claude-enterprise/limits#tunnel-limits), and you need a setup token for that tunnel. To get both, follow these steps:

<Steps>
  <Step title="Make room for the CA if needed">
    If an Owner finds two other unrevoked CAs under **Certificates** on the correct tunnel, [revoke an unused certificate](https://platform.claude.com/docs/en/agents-and-tools/mcp-tunnels/claude-enterprise/repairs#revoke-an-unused-certificate) on that tunnel.
  </Step>

  <Step title="Get a setup token">
    Ask the Owner for a setup token.
  </Step>

  <Step title="On Helm, store the setup token">
    Create the setup token’s Secret, and paste the token at the prompt.

    ```bash
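    # Remove any earlier setup token Secret so that the name is free.
    kubectl -n mcp-tunnel delete secret tunnel-setup --ignore-not-found
    (
      # Read the token without echoing it, and skip the create if it's empty.
      printf 'Setup token: '; read -rs TOKEN; echo
      [ -n "$TOKEN" ] && printf %s "$TOKEN" |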
        kubectl -n mcp-tunnel create secret generic tunnel-setup \
          --from-file=setup-token=/dev/stdin
    )
    ```

    `kubectl` prints `secret/tunnel-setup created`.
  </Step>
</Steps>
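
The Helm commands delete the old `tunnel-setup` Secret before they read the token, so an empty paste leaves no Secret. As a minimal sketch, you can confirm that a token was stored without displaying it. The name `setup_token_bytes` is hypothetical, and a size above zero doesn’t prove that the token is valid.

```bash
# Hypothetical helper: print the size of the stored setup token, never its value.
setup_token_bytes() {
  # Secret data is base64-encoded, so decode it before counting bytes.
  kubectl -n mcp-tunnel get secret tunnel-setup \
    -o jsonpath='{.data.setup-token}' |
    base64 --decode | wc -c | tr -d ' '
}
```

If `setup_token_bytes` prints `0`, store the setup token again.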

## Deploy the correct value

Follow only the steps for your server certificate, then [test the tunnel with a tool call](https://platform.claude.com/docs/en/agents-and-tools/mcp-tunnels/claude-enterprise/check-a-tunnel#test-the-tunnel-with-a-tool-call).

### With your own server certificate

Setup doesn’t run when you supply the server certificate. An install made with `kubectl apply` always uses this option. To deploy the correct value, follow these steps:

<Steps>
  <Step title="Check the domain in the certificate">
    [Check the certificate](https://platform.claude.com/docs/en/agents-and-tools/mcp-tunnels/claude-enterprise/manage-your-certificates#check-a-server-certificate) against the correct domain.

    On Docker Compose, also print the names in each host’s certificate with `sudo openssl x509 -in data/tls.crt -noout -ext subjectAltName`, and compare them with that domain.
  </Step>

  <Step title="Renew the certificate if a check fails">
    If a check fails, [renew your server certificate](https://platform.claude.com/docs/en/agents-and-tools/mcp-tunnels/claude-enterprise/manage-your-certificates#renew-your-server-certificate) for that domain.
  </Step>

  <Step title="Correct any added host">
    On Docker Compose, correct `.env` on each added host that has a wrong value, because such a host still accepts calls and fails them. For a new ID, also [store a connect token](https://platform.claude.com/docs/en/agents-and-tools/mcp-tunnels/claude-enterprise/correct-a-domain-or-id#store-a-connect-token) there.
  </Step>

  <Step title="Apply the change">
    [Apply the change](https://platform.claude.com/docs/en/agents-and-tools/mcp-tunnels/claude-enterprise/apply-a-change#apply-a-change) in the cluster or, on Docker Compose, on each host whose `.env` or token changed, one at a time.
  </Step>
</Steps>
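
The Docker Compose comparison in step 1 can be sketched as a function that labels each DNS name in the certificate. As in the linked certificate check, the certificate needs each route’s hostname or the wildcard for your tunnel domain as a `DNS:` entry. The name `check_san` is hypothetical.

```bash
# Hypothetical helper: label each DNS name in data/tls.crt against a domain.
# A name matches if it is "*.<domain>" or one of the route hostnames passed after the domain.
check_san() {
  domain=$1; shift
  sudo openssl x509 -in data/tls.crt -noout -ext subjectAltName |
    tr ',' '\n' | sed -n 's/^ *DNS://p' |
    awk -v d="$domain" -v routes="$*" '
      BEGIN { n = split(routes, r, " "); for (i = 1; i <= n; i++) want[r[i]] = 1 }
      {
        wild = ($0 == ("*." d))
        ok = (wild || ($0 in want))
        label = ok ? "match" : "other"
        print label, $0
        if (wild) covered = 1
        if (($0 in want) && !seen[$0]++) found++
      }
      END { exit !(covered || (n > 0 && found == n)) }  # Fail without the wildcard or every route hostname.
    '
}
```

Run `check_san <correct-domain> <route-hostname>...` on each host. A nonzero exit status suggests that the host’s certificate needs renewal for that domain.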

### With a server certificate that setup issues

Remove the stored domain and run setup, even if only the ID is wrong. Setup needs a valid setup token only if you got one for the correct tunnel. If setup fails, [correct the setup error](https://platform.claude.com/docs/en/agents-and-tools/mcp-tunnels/claude-enterprise/troubleshooting#setup-errors) and repeat the command or sync.
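
It can help to print the stored domain before you remove it and again after setup passes. This minimal sketch assumes that the `tunnel-domain` key of the `mcp-tunnel` Secret and the `data/tunnel-domain` file hold the domain as plain text, and that setup writes the value again. The name `stored_domain` is hypothetical.

```bash
# Hypothetical helper. Assumption: setup stores the domain as plain text.
stored_domain() {
  case "$1" in
    helm)
      # Secret data is base64-encoded.
      kubectl -n mcp-tunnel get secret mcp-tunnel \
        -o jsonpath='{.data.tunnel-domain}' | base64 --decode
      ;;
    compose)
      # Run from the deployment directory on the first host.
      sudo cat data/tunnel-domain
      ;;
    *)
      echo "Usage: stored_domain helm|compose" >&2
      return 2
      ;;
  esac
  echo
}
```

Run `stored_domain helm` or `stored_domain compose`, and compare the output with the domain on the correct tunnel’s page.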

<Tabs>
  <Tab title="Helm">
    <Warning>
      After you remove the stored domain, new pods can’t start until setup passes.
    </Warning>

    To remove the stored domain and run setup, do these steps in order:

    <Steps>
      <Step title="Prepare the command">
        Unless you use Argo CD, prepare this command without running it. Use your recorded [chart version and digest](https://platform.claude.com/docs/en/agents-and-tools/mcp-tunnels/claude-enterprise/configuration#helm-upgrade-options), and add `--set setup.force=true` after `-f values.yaml`.

        ```bash
        helm upgrade mcp-tunnel \
          oci://us-docker.pkg.dev/anthropic-public-registry/charts/tunnel:<chart-version>@<chart-digest> \
          -n mcp-tunnel \
          -f values.yaml &&
          kubectl -n mcp-tunnel rollout status deployment/mcp-tunnel &&
          kubectl -n mcp-tunnel get pods -l app.kubernetes.io/component=gateway
        ```
      </Step>

      <Step title="Remove the stored domain">
        ```bash
        kubectl -n mcp-tunnel patch secret mcp-tunnel -p '{"data":{"tunnel-domain":null}}'
        ```
      </Step>

      <Step title="Run setup immediately">
        Immediately run the prepared command. With Argo CD, start a full sync instead, without `setup.force`.
      </Step>

      <Step title="Wait for the rollout">
        When setup has passed, wait until any rollout has ended and `kubectl -n mcp-tunnel get pods -l app.kubernetes.io/component=gateway` lists no `Terminating` pod.
      </Step>

      <Step title="Restart the pods">
        Run `kubectl -n mcp-tunnel rollout restart deployment/mcp-tunnel`, because the upgrade doesn’t always replace the pods.
      </Step>
    </Steps>
  </Tab>

  <Tab title="Docker Compose">
    If only an added host has the wrong value, skip these steps. On that host, correct `.env` and, for a new ID, [store a connect token](https://platform.claude.com/docs/en/agents-and-tools/mcp-tunnels/claude-enterprise/correct-a-domain-or-id#store-a-connect-token). Then, [copy the first host’s certificate](https://platform.claude.com/docs/en/agents-and-tools/mcp-tunnels/claude-enterprise/several-installs#copy-a-new-certificate) to that host only, which applies the change.

    Otherwise, to remove the stored domain and run setup, do these steps in order:

    <Steps>
      <Step title="Remove the stored domain">
        On the first host, remove the stored domain.

        ```bash
        sudo rm data/tunnel-domain
        ```
      </Step>

      <Step title="Run setup immediately">
        Immediately run setup from the deployment directory. Setup writes its CA and the proxy’s server certificate to `data/`, and it keeps a CA that it finds there.

        If you don’t have a setup token for the correct tunnel, run only `docker compose run --rm -T setup`. Otherwise, run the following command, and paste the setup token at the prompt.

        ```bash
        (
          printf 'Setup token: '; read -rs API_TOKEN; echo
          export API_TOKEN
          docker compose run --rm -T -e API_TOKEN setup </dev/null
        )
        ```

        The log ends with `init completed successfully`.
      </Step>

      <Step title="Update the first host">
        [Apply the change](https://platform.claude.com/docs/en/agents-and-tools/mcp-tunnels/claude-enterprise/apply-a-change#apply-a-change).
      </Step>

      <Step title="Correct each added host">
        On each host that you added from this one, correct `.env` and, for a new ID, [store a connect token](https://platform.claude.com/docs/en/agents-and-tools/mcp-tunnels/claude-enterprise/correct-a-domain-or-id#store-a-connect-token).
      </Step>

      <Step title="Copy the new certificate">
        [Copy the new certificate](https://platform.claude.com/docs/en/agents-and-tools/mcp-tunnels/claude-enterprise/several-installs#copy-a-new-certificate) to those hosts, which applies the change.
      </Step>
    </Steps>
  </Tab>
</Tabs>
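
On Helm, the last two steps (wait for the rollout, then restart the pods) can be sketched as a polling loop. Run it only after setup has passed. The name `wait_then_restart`, the 5-second interval, and the limit of 60 checks are assumptions for illustration.

```bash
# Hypothetical helper. The interval and the check limit are assumptions.
wait_then_restart() {
  # Block until any rollout in progress has ended.
  kubectl -n mcp-tunnel rollout status deployment/mcp-tunnel || return 1
  tries=0
  while :; do
    pods=$(kubectl -n mcp-tunnel get pods -l app.kubernetes.io/component=gateway) || return 1
    # Leave the loop once no gateway pod is listed as Terminating.
    case "$pods" in
      *Terminating*) ;;
      *) break ;;
    esac
    tries=$((tries + 1))
    if [ "$tries" -ge 60 ]; then
      echo "Pods are still terminating; not restarting" >&2
      return 1
    fi
    sleep 5
  done
  kubectl -n mcp-tunnel rollout restart deployment/mcp-tunnel
}
```

The function stops without a restart if a `kubectl` check fails or if pods are still terminating at the limit.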

If an Owner finds this install’s [CA fingerprint](https://platform.claude.com/docs/en/agents-and-tools/mcp-tunnels/claude-enterprise/check-a-tunnel#print-the-ca-fingerprint) revoked under **Certificates** on the correct tunnel, [replace the CA that setup created](https://platform.claude.com/docs/en/agents-and-tools/mcp-tunnels/claude-enterprise/replace-the-ca#replace-the-ca-that-setup-created) now. Record the old fingerprint, and use it in steps 2 and 3 of [Revoke the unused credentials](https://platform.claude.com/docs/en/agents-and-tools/mcp-tunnels/claude-enterprise/correct-a-domain-or-id#revoke-the-unused-credentials).

## Revoke the unused credentials

Always do step 1. Skip steps 2 and 3 unless another tunnel (the wrong tunnel) is involved: this install or an added host used its ID or tokens, setup ran for it, or its page lists the CA. Do steps 4 and 5 if their conditions apply.

<Warning>
  When a CA is revoked, requests fail immediately on any install that still uses it, until an Owner adds it again or you replace it.
</Warning>

Revoke a CA only on the wrong tunnel, and keep each token or CA that one of the wrong tunnel’s installs still uses.
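
The decision to keep a CA comes down to comparing fingerprints. This minimal sketch assumes hexadecimal fingerprints that use the same hash, and it ignores colons, spaces, and letter case. The names `normalize_fp` and `ca_decision` are hypothetical.

```bash
# Hypothetical helpers. Assumption: all fingerprints are hex and use the same hash.
normalize_fp() {
  printf %s "$1" | tr -d ': ' | tr 'A-F' 'a-f'
}

# Usage: ca_decision <this install's fingerprint> <other fingerprints...>
ca_decision() {
  own=$(normalize_fp "${1:-}")
  # Refuse to decide without a fingerprint to compare.
  [ -n "$own" ] || { echo "Missing fingerprint" >&2; return 2; }
  shift
  for fp in "$@"; do
    if [ "$(normalize_fp "$fp")" = "$own" ]; then
      echo keep
      return 0
    fi
  done
  echo "no match"
}
```

A `no match` result is only as complete as the list that you pass, so include the fingerprint of every install on the wrong tunnel, including stopped ones.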

<Steps>
  <Step title="Revoke the setup tokens that you got">
    Have an Owner revoke each setup token that you got for the correct tunnel (under **Setup tokens**), unless it’s already revoked. On Helm, delete any `tunnel-setup` Secret.
  </Step>

  <Step title="Compare the CA fingerprints">
    Print the CA fingerprint of this install and of each of the wrong tunnel’s installs, including stopped ones. Use each install’s own name in the command. Keep this install’s CA on the wrong tunnel if another install there prints the same fingerprint.
  </Step>

  <Step title="Revoke credentials on the wrong tunnel">
    On the wrong tunnel’s page, have an Owner revoke the tokens that this install and its added hosts used there and, unless you keep it, the CA with this install’s fingerprint.
  </Step>

  <Step title="Delete the old Secret if you replaced it">
    If you stored a new connect token on Helm, delete the old Secret that you recorded. Keep the `mcp-tunnel` Secret.
  </Step>

  <Step title="Restore your Argo CD settings">
    With Argo CD, restore `setup.skip` and automated sync.
  </Step>
</Steps>
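
On Helm, the Secret cleanup in steps 1 and 4 can be sketched as one function that refuses to delete the `mcp-tunnel` Secret. The name `clean_up_secrets` is hypothetical. It removes only cluster Secrets, so an Owner still revokes the tokens in claude.ai.

```bash
# Hypothetical helper. The argument is the old connect token Secret, if any.
clean_up_secrets() {
  old="${1:-}"
  # The mcp-tunnel Secret must stay, so check before deleting anything.
  if [ "$old" = mcp-tunnel ]; then
    echo "Keep the mcp-tunnel Secret" >&2
    return 1
  fi
  # Step 1: delete the setup token Secret if it exists.
  kubectl -n mcp-tunnel delete secret tunnel-setup --ignore-not-found || return 1
  # Step 4: delete the old connect token Secret only when a name is given.
  if [ -n "$old" ]; then
    kubectl -n mcp-tunnel delete secret "$old"
  fi
}
```

For step 5, assuming an Application named `mcp-tunnel`, `argocd app set mcp-tunnel --sync-policy automated` turns automated sync back on. Add `--auto-prune` or `--self-heal` only if you used them before.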

## More on MCP tunnels

<CardGroup cols={2}>
  <Card title="How MCP tunnels work" icon="link" href="https://platform.claude.com/docs/en/agents-and-tools/mcp-tunnels/claude-enterprise/overview">
    Get access and follow a request’s path.
  </Card>

  <Card title="Set up with Helm" icon="rocket" href="https://platform.claude.com/docs/en/agents-and-tools/mcp-tunnels/claude-enterprise/setup">
    Deploy on Kubernetes and test a tool call.
  </Card>

  <Card title="Set up with Docker Compose" icon="rocket" href="https://platform.claude.com/docs/en/agents-and-tools/mcp-tunnels/claude-enterprise/setup-docker-compose">
    Deploy on a Linux host and test a tool call.
  </Card>

  <Card title="Expiry and renewal" icon="clock" href="https://platform.claude.com/docs/en/agents-and-tools/mcp-tunnels/claude-enterprise/maintain">
    Track when tokens and certificates expire.
  </Card>

  <Card title="Migration" icon="code" href="https://platform.claude.com/docs/en/agents-and-tools/mcp-tunnels/claude-enterprise/migration">
    Upgrade a release or leave research preview.
  </Card>

  <Card title="Troubleshooting" icon="tool" href="https://platform.claude.com/docs/en/agents-and-tools/mcp-tunnels/claude-enterprise/troubleshooting">
    Match a symptom or an error to its fix.
  </Card>
</CardGroup>

## More reference

<CardGroup cols={2}>
  <Card title="Configuration" icon="settings" href="https://platform.claude.com/docs/en/agents-and-tools/mcp-tunnels/claude-enterprise/configuration">
    Proxy settings and chart values.
  </Card>

  <Card title="Network requirements" icon="link" href="https://platform.claude.com/docs/en/agents-and-tools/mcp-tunnels/claude-enterprise/network-requirements">
    Hostnames, ports, and forward proxy settings.
  </Card>

  <Card title="Limits and credentials" icon="list" href="https://platform.claude.com/docs/en/agents-and-tools/mcp-tunnels/claude-enterprise/limits">
    Credential lifetimes and maximums.
  </Card>

  <Card title="Security model" icon="shield" href="https://platform.claude.com/docs/en/agents-and-tools/mcp-tunnels/claude-enterprise/security">
    What a tunnel protects and what remains.
  </Card>

  <Card title="Setup repairs" icon="tool" href="https://platform.claude.com/docs/en/agents-and-tools/mcp-tunnels/claude-enterprise/repairs">
    Run setup again or revoke an unused CA.
  </Card>

  <Card title="Releases" icon="list" href="https://platform.claude.com/docs/en/agents-and-tools/mcp-tunnels/claude-enterprise/releases">
    Versions and digests.
  </Card>
</CardGroup>
